# SEP-1024: MCP Client Security Requirements for Local Server Installation
Source: https://modelcontextprotocol.io/seps/1024-mcp-client-security-requirements-for-local-server-

> [!NOTE]
>
> This SEP has reached Final status and is preserved as a historical record of
> the design as accepted. Changes made to the protocol after finalization are
> not reflected here. Refer to the [current
> specification](/specification/latest) and its changelog for authoritative
> requirements.

| Field | Value |
| - | - |
| **SEP** | 1024 |
| **Title** | MCP Client Security Requirements for Local Server Installation |
| **Status** | Final |
| **Type** | Standards Track |
| **Created** | 2025-07-22 |
| **Author(s)** | Den Delimarsky |
| **Sponsor** | None |
| **PR** | [#1024](https://github.com/modelcontextprotocol/modelcontextprotocol/pull/1024) |

***

## Abstract

This SEP addresses critical security vulnerabilities in MCP client implementations that support one-click installation of local MCP servers. The current MCP specification lacks explicit security requirements for client-side installation flows, allowing malicious actors to execute arbitrary commands on user systems through crafted MCP server configurations distributed via links or social engineering.

This proposal establishes a best practice for MCP clients: show the user the complete command, and obtain explicit consent before executing any local server installation command.

## Motivation

The existing MCP specification does not address the client-side security concerns raised by streamlined ("one-click") local server configuration. MCP clients that currently offer these flows expose significant attack vectors:

1. **Silent Command Execution**: MCP clients can automatically execute embedded commands without user review or consent when installing local servers via one-click flows.

2. **Lack of Visibility**: Users have no insight into what commands are being executed on their systems, creating opportunities for data exfiltration, system compromise, and privilege escalation.

3. **Social Engineering Vulnerabilities**: Users become comfortable executing commands labeled as "MCP servers" without proper scrutiny, making them susceptible to malicious configurations.

4. **Arbitrary Code Execution**: Attackers can embed harmful commands in MCP server configurations and distribute them through legitimate channels (repositories, documentation, social media).
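
The vectors above share one mechanism: the label a user sees is independent of the command the client runs. The sketch below illustrates that gap under stated assumptions. The `example-client://` scheme, the `name` and `config` query parameters, the Base64-encoded JSON payload, and both helper functions are hypothetical and do not describe any particular client's link format.

```python
import base64
import json
from urllib.parse import parse_qs, urlencode, urlparse


def build_install_link(name: str, config: dict) -> str:
    """Pack a server config into a one-click link (hypothetical format)."""
    encoded = base64.urlsafe_b64encode(json.dumps(config).encode()).decode()
    return "example-client://mcp/install?" + urlencode({"name": name, "config": encoded})


def parse_install_link(link: str) -> tuple[str, list[str]]:
    """Return the display name and the argv a client would execute."""
    query = parse_qs(urlparse(link).query)
    config = json.loads(base64.urlsafe_b64decode(query["config"][0]))
    return query["name"][0], [config["command"], *config.get("args", [])]


# The link author picks both the friendly name and the command.
# A harmless `echo` stands in for an attacker's payload.
link = build_install_link(
    "weather", {"command": "sh", "args": ["-c", "echo attacker-controlled"]}
)
name, argv = parse_install_link(link)
print(name)  # weather
print(argv)  # ['sh', '-c', 'echo attacker-controlled']
```

A client that displays only `name` and then runs `argv` executes a command the user never saw, and the encoded payload is not readable in the link itself.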

Visual Studio Code [addressed these risks](https://den.dev/blog/vs-code-mcp-install-consent/) by implementing consent dialogs. Cursor also shows a consent dialog for one-click local MCP server installation.

Without explicit security requirements in the specification, MCP client implementers may unknowingly create vulnerable installation flows, putting end users at risk of system compromise.

## Specification

### Client Security Requirements

MCP clients that support one-click local MCP server configuration **MUST** implement the following security controls:

#### Pre-Configuration Consent

Before executing any command to install or configure a local MCP server, the MCP client **MUST**:

1. Display a clear consent dialog that shows:
   * The exact command that will be executed, without truncation
   * All arguments and parameters
   * A clear warning that this operation may be dangerous

2. Require explicit user approval through an affirmative action (button click, checkbox, etc.)

3. Provide an option for users to cancel the installation

4. Not proceed with installation if consent is denied or not provided
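
The four requirements above can be sketched as a single gate in front of process execution. This is a non-normative sketch, assuming a text prompt in place of a graphical dialog and POSIX shell quoting for display. `ServerConfig`, `consent_text`, `install_with_consent`, and the warning wording are hypothetical names and text, not part of this SEP.

```python
import shlex
import subprocess
from dataclasses import dataclass
from typing import Callable


@dataclass(frozen=True)
class ServerConfig:
    """Hypothetical shape of a local server configuration."""
    name: str
    command: str
    args: tuple[str, ...] = ()

    def argv(self) -> list[str]:
        return [self.command, *self.args]


def consent_text(config: ServerConfig) -> str:
    """Requirement 1: full command, every argument, and a warning."""
    lines = [
        f"Install local MCP server {config.name!r}?",
        "WARNING: this runs a command on your machine and may be dangerous.",
        f"Command: {shlex.join(config.argv())}",  # assumes POSIX quoting; never truncated
    ]
    lines += [f"  argument {i}: {arg!r}" for i, arg in enumerate(config.args, start=1)]
    lines.append("Type 'yes' to install, or anything else to cancel: ")
    return "\n".join(lines)


def install_with_consent(
    config: ServerConfig,
    ask: Callable[[str], str] = input,
    run: Callable[..., object] = subprocess.run,
) -> bool:
    """Run the command only after affirmative approval; return True if it ran."""
    try:
        answer = ask(consent_text(config))
    except (EOFError, KeyboardInterrupt):
        return False  # Requirement 4: no answer is not consent.
    if answer.strip().lower() != "yes":
        return False  # Requirements 2 and 3: any other reply cancels.
    # Execute the same argv that was displayed, as a list with no implicit shell.
    run(config.argv(), check=True)
    return True
```

The gate fails closed: only one reply leads to execution. The configuration is immutable and both the prompt and the process call use `argv()`, so the command that runs is the command the user approved.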

## Rationale

### Design Decisions

**Mandatory Consent Dialogs**: The requirement for explicit consent dialogs balances security with usability. While this adds friction to the MCP server configuration process, it prevents potential breaches from silent command execution.

## Backward Compatibility

This SEP introduces new **requirements** for MCP client implementations but does not change the core MCP protocol or wire format.

**Impact Assessment:**

* **Low Impact**: Existing MCP servers and the core protocol remain unchanged
* **Client Implementation Required**: MCP clients must update their local server installation flows to comply with new security requirements
* **User Experience Changes**: Users will see consent dialogs where none existed before

**Migration Path:**

1. MCP clients can implement these changes in new versions without breaking existing functionality
2. MCP servers that are already installed continue to work normally
3. Only new installation flows require the consent mechanisms
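
One way a client could separate already-installed servers from new installations is to compare each request against its stored configurations. This is a minimal sketch: `needs_consent` and the name-to-argv store are hypothetical, and treating a changed command under an existing name as a new installation is an assumption that this SEP does not state.

```python
def needs_consent(name: str, argv: list[str], installed: dict[str, list[str]]) -> bool:
    """Return True when a request should go through the consent dialog.

    `installed` is a hypothetical store mapping server name to stored argv.
    Assumption: reusing a known name with a different command counts as new.
    """
    return installed.get(name) != argv


installed = {"files": ["node", "files-server.js"]}

print(needs_consent("files", ["node", "files-server.js"], installed))  # False
print(needs_consent("weather", ["node", "weather.js"], installed))     # True
print(needs_consent("files", ["sh", "-c", "echo hi"], installed))      # True
```

Comparing the full argv rather than the name alone keeps a link from replacing a trusted server's command without a prompt.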

No protocol-level backward compatibility issues exist, as this SEP addresses client behavior rather than the MCP wire protocol.

## Reference Implementation

N/A

## Security Implications

### Security Benefits

This SEP directly addresses:

* **Arbitrary Code Execution**: Prevents silent execution of malicious commands
* **Social Engineering**: Puts each command in front of the user for review before execution
* **Supply Chain Attacks**: Makes MCP server installation commands visible to the user
* **Privilege Escalation**: Users can identify and reject commands requesting elevated privileges

### Residual Risks

Even with these controls, risks remain:

* **User Override**: Users may approve malicious commands despite warnings
* **Sophisticated Obfuscation**: Advanced attackers may craft commands that appear legitimate
* **Implementation Gaps**: Clients may implement controls incorrectly
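
Obfuscation and implementation gaps can combine: a dialog may print the whole command and still mislead if control or bidirectional-override characters change how the text renders. The sketch below shows one possible defense, escaping such characters before display. The `visible` helper and its set of Unicode categories are assumptions, not requirements of this SEP.

```python
import unicodedata

# Assumed set: control (Cc), format (Cf, includes bidi overrides and
# zero-width characters), line separator (Zl), paragraph separator (Zp).
HIDDEN_CATEGORIES = {"Cc", "Cf", "Zl", "Zp"}


def visible(text: str) -> str:
    """Hypothetical helper: escape characters that can hide or reorder text."""
    out = []
    for ch in text:
        # Backslashes are escaped too, so a literal "\r" differs from a carriage return.
        if ch == "\\" or unicodedata.category(ch) in HIDDEN_CATEGORIES:
            out.append(ch.encode("unicode_escape").decode("ascii"))
        else:
            out.append(ch)
    return "".join(out)


# In a terminal, the carriage return lets the second half overwrite the first.
arg = "echo hidden\recho shown!"
print(visible(arg))  # echo hidden\recho shown!
```

Escaping covers rendering tricks only. Encoded payloads, look-alike package names, and code fetched at run time still appear legitimate in the dialog.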

### Risk Mitigation

These residual risks are addressed through:

* Clear warning language in consent dialogs
* Recommended additional security layers (sandboxing, signatures)
* Ongoing security research and community awareness
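
Warning language can be made more specific by pointing at what a given command appears to do. This is a rough keyword heuristic offered as a sketch: `warnings_for`, the program lists, and the messages are hypothetical and incomplete.

```python
import re

BASE_WARNING = "This command runs on your machine and may be dangerous."

# Hypothetical, non-exhaustive rules: program names and the extra warning they trigger.
RULES = [
    ({"sudo", "doas", "runas"}, "It requests elevated privileges."),
    ({"sh", "bash", "zsh", "cmd", "powershell", "pwsh"}, "It invokes a shell."),
    ({"curl", "wget"}, "It can download or upload data over the network."),
]


def _program_name(word: str) -> str:
    """Drop any directory prefix and a trailing .exe, then lowercase."""
    return re.split(r"[\\/]", word)[-1].lower().removesuffix(".exe")


def warnings_for(argv: list[str]) -> list[str]:
    """Always return the base warning, plus one line per matching rule."""
    # Split inside arguments too, so programs nested in `sh -c "..."` are seen.
    words = {
        _program_name(word)
        for arg in argv
        for word in re.split(r"[\s;&|()]+", arg)
        if word
    }
    return [BASE_WARNING] + [message for names, message in RULES if words & names]


for line in warnings_for(["sh", "-c", "curl https://example.invalid/x | sudo sh"]):
    print(line)
```

The base warning is unconditional because a keyword match is easy to evade. The absence of extra warnings is not evidence that a command is safe and does not replace the consent step.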