# SEP-1034: Support default values for all primitive types in elicitation schemas
Source: https://modelcontextprotocol.io/seps/1034--support-default-values-for-all-primitive-types-in

> [!NOTE]
>
> This SEP has reached Final status and is preserved as a historical record of
> the design as accepted. Changes made to the protocol after finalization are
> not reflected here. Refer to the [current
> specification](/specification/latest) and its changelog for authoritative
> requirements.

| Field | Value |
| - | - |
| **SEP** | 1034 |
| **Title** | Support default values for all primitive types in elicitation schemas |
| **Status** | Final |
| **Type** | Standards Track |
| **Created** | 2025-07-22 |
| **Author(s)** | Tapan Chugh (chugh.tapan[@gmail](https://github.com/gmail).com) |
| **Sponsor** | None |
| **PR** | [#1034](https://github.com/modelcontextprotocol/modelcontextprotocol/pull/1034) |

***

## Abstract

This SEP recommends adding default values to the remaining primitive types in the MCP elicitation schema (`StringSchema`, `NumberSchema`, and `EnumSchema`), extending support that currently covers only `BooleanSchema`.

## Motivation

Elicitations in MCP offer a way to avoid complex API designs: tools can request information on demand rather than resorting to convoluted parameter handling. The challenge, however, is that users must manually enter obvious information that could be pre-populated for a more natural interaction. Currently, only `BooleanSchema` supports default values in elicitation requests. This limitation prevents servers from providing sensible defaults for text inputs, numbers, and enum selections, which adds overhead for the user.

### Real-World Example

Consider implementing an email reply function. Without elicitation, the tool becomes unwieldy:

```python
from typing import List


def reply_to_email_thread(
    thread_id: str,
    content: str,
    recipient_list: List[str] = [],
    cc_list: List[str] = []
) -> None:
    # Ambiguity: does an empty list mean "no recipients" or "use defaults"?
    # Complex logic is needed to handle the different combinations
    ...
```

With elicitation, the tool signature itself can be much simpler:

```python
from typing import Optional


def reply_to_email_thread(
    thread_id: str,
    content: Optional[str] = ""
) -> None:
    # The tool can look up the participants from the original thread
    # and prepare an elicitation request with those values as defaults
    ...
```

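The resulting elicitation request carries the looked-up values in each field's `default`:

```typescript
// Illustrative call: `client` stands in for the server's connection to the client
const response = await client.request("elicitation/create", {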
  message: "Configure email reply",
  requestedSchema: {
    type: "object",
    properties: {
      recipients: {
        type: "string",
        title: "Recipients",
        default: "alice@company.com, bob@company.com"  // Pre-filled
      },
      cc: {
        type: "string",
        title: "CC",
        default: "john@company.com"  // Pre-filled
      },
      content: {
        type: "string",
        title: "Message"
        default: "" // If provided in the tool above
      }
    }
  }
});
```
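
The lookup step can be sketched as follows. This is a minimal example, assuming reply-all semantics (reply to the sender and other recipients, minus the current user). The helper `build_reply_elicitation`, its parameters, and the address `me@company.com` are hypothetical; only the shape of the returned parameters comes from the request above.

```python
from typing import Any, Dict, List


# Hypothetical helper: not part of MCP or any SDK
def build_reply_elicitation(
    sender: str, to: List[str], cc: List[str], me: str, content: str = ""
) -> Dict[str, Any]:
    """Build elicitation/create params with defaults taken from the thread."""
    # Assumption: reply-all. dict.fromkeys drops duplicates and keeps order.
    recipients = [addr for addr in dict.fromkeys([sender, *to]) if addr != me]
    copied = [
        addr for addr in dict.fromkeys(cc) if addr != me and addr not in recipients
    ]

    def text_field(title: str, default: str) -> Dict[str, str]:
        return {"type": "string", "title": title, "default": default}

    return {
        "message": "Configure email reply",
        "requestedSchema": {
            "type": "object",
            "properties": {
                # Address lists are joined because each field is a single string
                "recipients": text_field("Recipients", ", ".join(recipients)),
                "cc": text_field("CC", ", ".join(copied)),
                "content": text_field("Message", content),
            },
        },
    }


params = build_reply_elicitation(
    sender="alice@company.com",
    to=["me@company.com", "bob@company.com"],
    cc=["john@company.com"],
    me="me@company.com",  # hypothetical current user
)
print(params["requestedSchema"]["properties"]["recipients"]["default"])
# alice@company.com, bob@company.com
```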

### Implementation

A working implementation demonstrates that clients need only minimal changes (\~10 lines of code) to display defaults:

* Implementation PR: [https://github.com/chughtapan/fast-agent/pull/2](https://github.com/chughtapan/fast-agent/pull/2)
* A demo with the above email reply workflow: [https://asciinema.org/a/X7aQZjT2B5jVwn9dJ9sqQVkOM](https://asciinema.org/a/X7aQZjT2B5jVwn9dJ9sqQVkOM)
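
To give a sense of why the client change is small, the sketch below collects the initial values a form would display. It is not the code from the linked PR: `initial_form_values` and the sample fields are hypothetical, and the schema is assumed to be already parsed into a dictionary.

```python
from typing import Any, Dict


# Hypothetical helper: not taken from the linked implementation
def initial_form_values(requested_schema: Dict[str, Any]) -> Dict[str, Any]:
    """Return the values to pre-populate, keyed by property name."""
    properties = requested_schema.get("properties", {})
    # Check key presence, not truthiness: "", 0, and False are valid defaults
    return {
        field: prop["default"]
        for field, prop in properties.items()
        if "default" in prop
    }


# Hypothetical schema; "subject" has no default, so it starts blank
schema = {
    "type": "object",
    "properties": {
        "cc": {"type": "string", "default": "john@company.com"},
        "retries": {"type": "integer", "default": 0},
        "subject": {"type": "string"},
    },
}
print(initial_form_values(schema))
# {'cc': 'john@company.com', 'retries': 0}
```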

## Specification

### Schema Changes

Extend the elicitation primitive schemas to include optional default values:

```typescript
export interface StringSchema {
  type: "string";
  title?: string;
  description?: string;
  minLength?: number;
  maxLength?: number;
  format?: "email" | "uri" | "date" | "date-time";
  default?: string; // NEW
}

export interface NumberSchema {
  type: "number" | "integer";
  title?: string;
  description?: string;
  minimum?: number;
  maximum?: number;
  default?: number; // NEW
}

export interface EnumSchema {
  type: "string";
  title?: string;
  description?: string;
  enum: string[];
  enumNames?: string[];
  default?: string; // NEW - must be one of enum values
}

// BooleanSchema already has default?: boolean
```
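
As an illustration, a single `requestedSchema` can now set a default on every primitive type. The meeting scenario, property names, and values below are hypothetical; the keys inside each property follow the interfaces above.

```python
import json

# Hypothetical meeting form: one property per primitive schema
requested_schema = {
    "type": "object",
    "properties": {
        # StringSchema
        "organizer": {
            "type": "string",
            "format": "email",
            "default": "alice@company.com",
        },
        # NumberSchema
        "durationMinutes": {
            "type": "integer",
            "minimum": 5,
            "maximum": 120,
            "default": 30,
        },
        # EnumSchema: the default is an `enum` value, not an `enumNames` label
        "priority": {
            "type": "string",
            "enum": ["low", "normal", "high"],
            "enumNames": ["Low", "Normal", "High"],
            "default": "normal",
        },
        # BooleanSchema (already supported before this SEP)
        "sendInvite": {"type": "boolean", "default": True},
    },
}

# Serialize to the JSON form that would appear in the request
print(json.dumps(requested_schema, indent=2))
```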

### Behavior

1. The `default` field is optional, maintaining full backward compatibility.
2. A default value must match the type declared by its schema.
3. For `EnumSchema`, the default must be one of the values listed in `enum`.
4. Clients that support defaults SHOULD pre-populate form fields with them. Clients that don't support defaults MAY ignore the field entirely.
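
Rules 1 through 3 can be sketched as a small check. The function `default_is_valid` is hypothetical, and it assumes that a whole-valued number such as `3.0` counts as an `integer`. It does not check constraints such as `minimum`, `maxLength`, or `format`, which the rules above do not mention.

```python
from typing import Any, Dict


# Hypothetical helper: not part of MCP or any SDK
def default_is_valid(prop: Dict[str, Any]) -> bool:
    """Check a primitive schema's `default` against rules 1 through 3."""
    if "default" not in prop:
        return True  # Rule 1: the field is optional

    value, kind = prop["default"], prop["type"]

    # Rule 2: the value must match the declared type
    if kind == "boolean":
        return isinstance(value, bool)
    if kind in ("number", "integer"):
        # bool is a subclass of int in Python, so reject it explicitly
        if isinstance(value, bool) or not isinstance(value, (int, float)):
            return False
        # Assumption: 3.0 is accepted as an integer
        return kind == "number" or isinstance(value, int) or value.is_integer()
    if kind == "string":
        if not isinstance(value, str):
            return False
        # Rule 3: an enum default must be one of the listed values
        return "enum" not in prop or value in prop["enum"]

    return False  # Not a primitive type covered by this SEP


print(default_is_valid({"type": "string", "enum": ["a", "b"], "default": "a"}))  # True
print(default_is_valid({"type": "string", "enum": ["a", "b"], "default": "c"}))  # False
print(default_is_valid({"type": "integer", "default": "3"}))  # False
```

A server could run such a check before sending a request, and a client could use it to decide whether to pre-populate a field.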

## Rationale

1. The design follows the precedent set by `BooleanSchema` rather than creating a new mechanism.
2. Making defaults optional ensures backward compatibility.
3. Client implementations stay simple, since supporting defaults only means pre-populating form fields.

### Alternatives Considered

1. **Server-side Templates**: Servers could maintain templates separately, but this adds complexity.
2. **New Request Type**: A separate request type for forms with defaults would fragment the API.
3. **Required Defaults**: Making defaults required would break existing implementations.

## Backwards Compatibility

This change is fully backward compatible. Clients that don't understand defaults will ignore them, and existing elicitation requests continue to work unchanged. Clients can adopt default support at their own pace.
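
The sketch below shows the idea for `StringSchema`, assuming an older client that reads only the keys it knows and skips the rest. The names `LEGACY_STRING_KEYS` and `legacy_view` are hypothetical; the key set is the `StringSchema` interface without `default`.

```python
from typing import Any, Dict

# StringSchema keys before this SEP (no "default")
LEGACY_STRING_KEYS = {
    "type", "title", "description", "minLength", "maxLength", "format",
}


# Hypothetical older client. Assumption: unknown keys are skipped, not rejected.
def legacy_view(prop: Dict[str, Any]) -> Dict[str, Any]:
    return {key: value for key, value in prop.items() if key in LEGACY_STRING_KEYS}


without_default = {"type": "string", "title": "CC"}
with_default = {**without_default, "default": "john@company.com"}

# The older client sees the same field either way and renders it blank
print(legacy_view(with_default) == legacy_view(without_default))  # True
```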

## Security Implications

This change introduces no new security concerns:

1. **No Sensitive Data**: The existing guidance against requesting sensitive information still applies.
2. **Client Control**: Clients retain full control over what data is sent to servers.
3. **User Visibility**: Default values are visible to users, who can modify them before submission.
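
Points 2 and 3 can be sketched on the client side: defaults seed the form, user edits override them, and no field values are sent unless the user accepts. The `accept`, `decline`, and `cancel` actions come from the elicitation result in the MCP specification rather than from this SEP, and `build_result` is a hypothetical helper.

```python
from typing import Any, Dict


# Hypothetical helper: not part of MCP or any SDK
def build_result(
    action: str, defaults: Dict[str, Any], edits: Dict[str, Any]
) -> Dict[str, Any]:
    """Assemble the client's reply after the user has reviewed the form."""
    if action not in ("accept", "decline", "cancel"):
        raise ValueError(f"unknown action: {action}")
    if action != "accept":
        return {"action": action}  # No content, so defaults are never auto-submitted
    # Later keys win in the merge, so user edits replace server defaults
    return {"action": "accept", "content": {**defaults, **edits}}


defaults = {"recipients": "alice@company.com", "cc": "john@company.com"}

# The user clears the CC field before submitting
print(build_result("accept", defaults, {"cc": ""}))
# {'action': 'accept', 'content': {'recipients': 'alice@company.com', 'cc': ''}}

print(build_result("decline", defaults, {}))
# {'action': 'decline'}
```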