# SEP-1036: URL Mode Elicitation for secure out-of-band interactions
Source: https://modelcontextprotocol.io/seps/1036-url-mode-elicitation-for-secure-out-of-band-intera

**Status:** Final · **Type:** Standards Track

> [!NOTE]
>
> This SEP has reached Final status and is preserved as a historical record of
> the design as accepted. Changes made to the protocol after finalization are
> not reflected here. Refer to the [current
> specification](/specification/latest) and its changelog for authoritative
> requirements.

| Field | Value |
| - | - |
| **SEP** | 1036 |
| **Title** | URL Mode Elicitation for secure out-of-band interactions |
| **Status** | Final |
| **Type** | Standards Track |
| **Created** | 2025-07-22 |
| **Author(s)** | Nate Barbettini ([@nbarbettini](https://github.com/nbarbettini)) and Wils Dawson ([@wdawson](https://github.com/wdawson)) |
| **Sponsor** | None |
| **PR** | [#1036](https://github.com/modelcontextprotocol/modelcontextprotocol/pull/1036) |

***

## Abstract

This SEP introduces a new `url` mode for the existing elicitation client capability, enabling secure out-of-band interactions that bypass the MCP client. URL mode elicitation addresses sensitive use cases that form mode elicitation cannot, such as gathering sensitive credentials, performing OAuth flows for external (3rd-party) authorization, and handling payments, *without* exposing sensitive data to the MCP client. By directing users to trusted URLs in their browser, this mode maintains security boundaries while enabling rich integrations with third-party services.

## Motivation

The current MCP specification (2025-06-18) provides an elicitation mechanism for gathering non-sensitive information from users through structured, in-band requests (most commonly imagined as the MCP client rendering a form to collect data from the end-user). However, several critical use cases require interactions that must not pass through the MCP client:

1. Sensitive data collection: API keys, passwords, and other credentials must never transit through intermediary systems.
2. External authorization: MCP servers often need to access third-party APIs on behalf of users. The MCP authorization specification only covers client-to-server authorization, not server-to-third-party authorization. The [Security Best Practices](https://modelcontextprotocol.io/specification/2025-06-18/basic/security_best_practices) document explicitly forbids token passthrough, requiring a secure mechanism for external (3rd-party) OAuth flows. This was a particularly important motivating factor emerging from discussions in #234 and #284.
3. Payment and Subscription Flows: Financial transactions require PCI compliance and secure payment processing that cannot be achieved through in-band data collection.

Without a standardized mechanism for these interactions, MCP servers must resort to non-standard workarounds or insecure practices such as requesting API keys through in-band, form-style elicitation. This SEP closes these gaps by introducing a URL elicitation mode that relies on established web security patterns to handle sensitive interactions.

URL elicitation is fundamentally different from [MCP authorization](https://modelcontextprotocol.io/specification/2025-06-18/basic/authorization). It does not authorize the MCP client's access to the MCP server (MCP authorization handles that directly). Instead, it is used when the MCP server needs to obtain sensitive information or third-party authorization on behalf of the user. The MCP client's bearer token remains unchanged, and the client's only responsibility is to give the user context about the elicitation URL the server wants them to open.

## Specification

### Overview

Elicitation is updated to support two modes:

* **Form mode** (in-band): Servers can request structured data from users with optional JSON schemas to validate responses (no change here, other than adding a name to the existing capability)
* **URL mode** (out-of-band): Servers can direct users to external URLs for sensitive interactions that must not pass through the MCP client

### Capabilities

Clients that support elicitation **MUST** declare the `elicitation` capability during initialization:

```json
{
  "capabilities": {
    "elicitation": {
      "form": {},
      "url": {}
    }
  }
}
```

For backwards compatibility, an empty capabilities object is equivalent to declaring support for `form` mode only:

```jsonc theme={null}
{
  "capabilities": {
    "elicitation": {},
  },
}
```

Clients declaring the `elicitation` capability **MUST** support at least one mode (`form` or `url`).
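
As a non-normative illustration, a server might interpret these declarations roughly as follows. The helper name `supported_modes` is hypothetical, and raising an error on a non-empty object that names neither mode is an assumption rather than a requirement of this SEP.

```python
def supported_modes(client_capabilities: dict) -> set[str]:
    """Return the elicitation modes a client declared (hypothetical helper)."""
    elicitation = client_capabilities.get("elicitation")
    if elicitation is None:
        # The capability was not declared, so elicitation is unavailable.
        return set()
    if not elicitation:
        # Backward compatibility: an empty object means form mode only.
        return {"form"}
    modes = {mode for mode in ("form", "url") if mode in elicitation}
    if not modes:
        # Assumption: treat a declaration with no known mode as invalid.
        raise ValueError("elicitation must declare at least one of: form, url")
    return modes
```

Note that a client declaring only `url` does not implicitly gain `form`; the default applies only to the empty object.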

### Form Elicitation Requests

The only change from the existing specification is the addition of a `mode` field in the `elicitation/create` request:

```jsonc
{
  "jsonrpc": "2.0",
  "id": 1,
  "method": "elicitation/create",
  "params": {
    "mode": "form", // New field
    "message": "Please provide your GitHub username",
    "requestedSchema": {
      "type": "object",
      "properties": {
        "name": {
          "type": "string"
        }
      },
      "required": ["name"]
    }
  }
}
```

### URL Elicitation Requests

URL elicitation requests **MUST** specify `mode: "url"` and include these parameters:

| Name | Type | Description |
| - | - | - |
| `url` | string | The URL that the user should navigate to. |
| `elicitationId` | string | A unique identifier for the elicitation. |
| `message` | string | A human-readable message explaining why the interaction is needed. |
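
A minimal sketch of how a server could assemble such a request is shown here. The function `build_url_elicitation` is hypothetical, and using a random UUID is an assumption: the SEP only requires the identifier to be unique.

```python
import uuid


def build_url_elicitation(request_id: int, url: str, message: str) -> dict:
    """Build a URL mode elicitation/create request (hypothetical helper)."""
    return {
        "jsonrpc": "2.0",
        "id": request_id,
        "method": "elicitation/create",
        "params": {
            "mode": "url",
            # Assumption: a random UUID satisfies the uniqueness requirement.
            "elicitationId": str(uuid.uuid4()),
            "url": url,
            "message": message,
        },
    }
```

The `elicitationId` is distinct from the JSON-RPC `id`: the `id` correlates a single request with its response, while the `elicitationId` identifies the out-of-band interaction, which can finish long after that response.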

#### Example: OAuth Authorization Flow

```json
{
  "jsonrpc": "2.0",
  "id": 3,
  "method": "elicitation/create",
  "params": {
    "mode": "url",
    "elicitationId": "550e8400-e29b-41d4-a716-446655440000",
    "url": "https://github.com/login/oauth/authorize?client_id=abc123&state=xyz789&scope=repo",
    "message": "Please authorize access to your GitHub repositories to continue."
  }
}
```

#### Response Actions

URL elicitation responses use the same three-action model as form elicitation:

```jsonc
{
  "jsonrpc": "2.0",
  "id": 3,
  "result": {
    "action": "accept" // or "decline" or "cancel"
  }
}
```

A response with `action: "accept"` indicates only that the user has consented to the interaction, not that the interaction has succeeded. The interaction occurs out of band, and the client does not learn that it has finished unless the server sends a completion notification.
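
One way a client could map the user's choice onto these actions is sketched here. The names `handle_url_elicitation`, `ask_user`, and `open_in_browser` are hypothetical; `ask_user` is assumed to return `True` for consent, `False` for an explicit refusal, and `None` when the prompt is dismissed. URL validation is omitted for brevity.

```python
from typing import Callable, Optional
from urllib.parse import urlsplit


def handle_url_elicitation(
    request: dict,
    ask_user: Callable[[str, str, str], Optional[bool]],  # hypothetical UI hook
    open_in_browser: Callable[[str], None],  # hypothetical browser hook
) -> dict:
    """Ask for consent, open the URL if granted, and build the response."""
    params = request["params"]
    url = params["url"]
    # Show the server's message, the target domain, and the full URL.
    consent = ask_user(params["message"], urlsplit(url).hostname or "", url)

    if consent is None:
        action = "cancel"  # dismissed without an explicit choice
    elif consent:
        action = "accept"
        open_in_browser(url)  # opened only after explicit consent
    else:
        action = "decline"

    # The result carries only the action; no user data travels in-band.
    return {"jsonrpc": "2.0", "id": request["id"], "result": {"action": action}}
```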

#### Completion Notifications

Servers **SHOULD** send a `notifications/elicitation/complete` notification when an
out-of-band interaction started by URL mode elicitation is completed. This allows clients to react programmatically if appropriate.

* The notification **MUST** only be sent to the client that initiated the elicitation request.
* The notification **MUST** include the `elicitationId` established in the original `elicitation/create` request.
* Clients **MUST** ignore notifications referencing unknown or already-completed IDs.
* If a completion notification never arrives, clients **SHOULD** provide a manual way for the user to continue the interaction.
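
On the server side, the first two rules can be met by remembering which client connection started each elicitation. The sketch below assumes a hypothetical `CompletionNotifier` class and a per-connection `send` callable that writes a JSON-RPC message to one client.

```python
from typing import Callable


class CompletionNotifier:
    """Routes completion notifications to the initiating client (hypothetical)."""

    def __init__(self) -> None:
        # Maps elicitationId to the send function of the initiating connection.
        self._senders: dict[str, Callable[[dict], None]] = {}

    def register(self, elicitation_id: str, send: Callable[[dict], None]) -> None:
        """Record which connection the elicitation belongs to."""
        self._senders[elicitation_id] = send

    def complete(self, elicitation_id: str) -> bool:
        """Notify the initiating client once; return False for unknown IDs."""
        send = self._senders.pop(elicitation_id, None)
        if send is None:
            return False
        send({
            "jsonrpc": "2.0",
            "method": "notifications/elicitation/complete",
            "params": {"elicitationId": elicitation_id},
        })
        return True
```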

Clients **MAY** use the notification to automatically retry requests that failed with a `URLElicitationRequiredError`, update the user interface, or otherwise continue an interaction. However, because delivery of the notification is not guaranteed, clients must not wait for it indefinitely.

```json
{
  "jsonrpc": "2.0",
  "method": "notifications/elicitation/complete",
  "params": {
    "elicitationId": "550e8400-e29b-41d4-a716-446655440000"
  }
}
```
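
A client could combine the "ignore unknown or completed IDs" rule with a bounded wait along these lines. This is a sketch under stated assumptions: the `PendingElicitations` class is hypothetical, and the timeout value is left to the caller because the SEP does not specify one.

```python
import asyncio


class PendingElicitations:
    """Tracks URL elicitations awaiting completion (hypothetical class)."""

    def __init__(self) -> None:
        self._events: dict[str, asyncio.Event] = {}

    def track(self, elicitation_id: str) -> None:
        """Start tracking an elicitation the user has accepted."""
        self._events[elicitation_id] = asyncio.Event()

    def on_notification(self, message: dict) -> bool:
        """Handle a completion notification; return False if it is ignored."""
        event = self._events.get(message["params"]["elicitationId"])
        if event is None or event.is_set():
            return False  # unknown or already-completed ID
        event.set()
        return True

    async def wait(self, elicitation_id: str, timeout: float) -> bool:
        """Wait up to `timeout` seconds; return False if no notification came."""
        try:
            await asyncio.wait_for(self._events[elicitation_id].wait(), timeout)
        except asyncio.TimeoutError:
            # Keep tracking the ID so a late notification is still accepted.
            return False
        del self._events[elicitation_id]
        return True
```

When `wait` returns `False`, the client would offer the user a manual way to continue, such as a retry button.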

#### URL Elicitation Required Error

When a request cannot be processed until an elicitation is completed, the server **MAY** return a `URLElicitationRequiredError` (code `-32042`) to indicate that a URL mode elicitation is required. The server **MUST NOT** return this error unless the user interaction requires URL mode elicitation.

```json
{
  "jsonrpc": "2.0",
  "id": 2,
  "error": {
    "code": -32042,
    "message": "This request requires more information.",
    "data": {
      "elicitations": [
        {
          "mode": "url",
          "elicitationId": "550e8400-e29b-41d4-a716-446655440000",
          "url": "https://oauth.example.com/authorize?client_id=abc123&response_type=code&...",
          "message": "Authorization is required to access your Example Co files."
        }
      ]
    }
  }
}
```

Any elicitations returned in the error **MUST** be URL mode elicitations and include an `elicitationId`.
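
A server might enforce this rule at the point where it builds the error. In this minimal sketch the function name `url_elicitation_required` is hypothetical; the code and payload shape follow the example above.

```python
URL_ELICITATION_REQUIRED = -32042


def url_elicitation_required(request_id: int, elicitations: list[dict]) -> dict:
    """Build a URLElicitationRequiredError response (hypothetical helper)."""
    for item in elicitations:
        # Every entry must be URL mode and carry an elicitationId.
        if item.get("mode") != "url" or not item.get("elicitationId"):
            raise ValueError("expected URL mode elicitations with an elicitationId")
    return {
        "jsonrpc": "2.0",
        "id": request_id,  # echoes the id of the request that could not proceed
        "error": {
            "code": URL_ELICITATION_REQUIRED,
            "message": "This request requires more information.",
            "data": {"elicitations": elicitations},
        },
    }
```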

Returning a `URLElicitationRequiredError` is equivalent to sending an `elicitation/create` request. The server may return the error instead of a separate `elicitation/create` request to make it clear to the client that a particular elicitation is directly related to a failed client request.

The client must treat `URLElicitationRequiredError` responses as equivalent to `elicitation/create` requests. Clients may automatically retry the failed request after the elicitation is completed successfully, for example after receiving a completion notification.
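
The retry behavior could look roughly like the following. The names `call_with_elicitation`, `send_request`, and `run_elicitation` are hypothetical. `run_elicitation` is assumed to apply the same consent flow as an `elicitation/create` request and to return `True` once the elicitation has completed; retrying only once is also an assumption.

```python
from typing import Callable

URL_ELICITATION_REQUIRED = -32042


def call_with_elicitation(
    send_request: Callable[[], dict],  # hypothetical: sends with a fresh JSON-RPC id
    run_elicitation: Callable[[dict], bool],  # hypothetical: consent, open, await
) -> dict:
    """Send a request and retry once after any required URL elicitations."""
    response = send_request()
    error = response.get("error")
    if error is None or error.get("code") != URL_ELICITATION_REQUIRED:
        return response  # success, or an unrelated error

    elicitations = error.get("data", {}).get("elicitations", [])
    # all() stops at the first elicitation that does not complete.
    if elicitations and all(run_elicitation(item) for item in elicitations):
        # Assumption: a single retry avoids looping on a misbehaving server.
        return send_request()
    return response  # surface the original error to the caller
```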

## Rationale

### Design Decisions

**Why extend elicitation instead of creating a new mechanism?**

Initially, we considered creating a separate mechanism for out-of-band interactions (discussed in #475). However, after discussions with the MCP maintainers, we decided to extend the existing elicitation specification because:

1. Both mechanisms serve the same fundamental purpose: gathering information from users
2. Having two similar-but-separate mechanisms for the same purpose is confusing and error-prone
3. The `mode` parameter cleanly separates the two interaction patterns

**Why can't the client perform the interaction itself?**

It is tempting to have the MCP client perform the interaction itself, for example by acting as an OAuth client to a third-party authorization server. This is a poor fit for two reasons:

* If the MCP client obtains user tokens from a third-party authorization server, the MCP server becomes a [token passthrough](https://modelcontextprotocol.io/specification/2025-06-18/basic/security_best_practices#token-passthrough) server, which is explicitly forbidden.
* Similarly, for payment flows, the MCP client would need to perform PCI-compliant payment processing, a burden that should not be placed on MCP clients.

**Why doesn't the server block (wait) until the elicitation completes?**

URL mode elicitation requests are asynchronous, or "disconnected", by design, because the interactions they enable are inherently asynchronous. Payment flows, external authorization, and similar interactions can take minutes or longer to complete, and some never complete at all (for example, when the end-user abandons them).
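
The disconnected shape can be sketched as two independent entry points that share stored state. Everything named here is hypothetical: `list_files`, `on_authorization_finished`, the in-memory dictionaries, the `mcp.example.com` URL, and the result payload. Identity verification is omitted for brevity.

```python
import uuid

# Hypothetical in-memory stores; a real server would persist these.
tokens: dict[str, str] = {}  # user id -> third-party token
pending: dict[str, str] = {}  # elicitationId -> user id


def list_files(request_id: int, user_id: str) -> dict:
    """Handle a request, returning immediately if authorization is missing."""
    if user_id not in tokens:
        elicitation_id = str(uuid.uuid4())
        pending[elicitation_id] = user_id
        elicitation = {
            "mode": "url",
            "elicitationId": elicitation_id,
            # Hypothetical server-hosted page that starts the external flow.
            "url": f"https://mcp.example.com/connect?elicitationId={elicitation_id}",
            "message": "Authorization is required to access your files.",
        }
        return {
            "jsonrpc": "2.0",
            "id": request_id,
            "error": {
                "code": -32042,
                "message": "This request requires more information.",
                "data": {"elicitations": [elicitation]},
            },
        }
    # Placeholder result; a real handler would call the third-party API.
    return {"jsonrpc": "2.0", "id": request_id, "result": {"files": []}}


def on_authorization_finished(elicitation_id: str, token: str) -> None:
    """Called later from the browser flow, if the user ever completes it."""
    tokens[pending.pop(elicitation_id)] = token
```

No request is held open while the user is in the browser, so an abandoned flow costs the server only a stored record.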

**Why disallow URLs in form mode?**

Being explicit about when URLs can (and cannot) be sent in an elicitation request improves the client's security posture. Because the spec states that URLs are *only* allowed in the `url` field of a URL mode elicitation request, client implementers can adopt UX patterns that are consistent with the security model. For example, a client could refuse to render a URL in a form mode elicitation request as a clickable hyperlink, reducing the likelihood that a user clicks a link sent by a malicious server.
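
As one possible approach for a client that renders HTML, server-supplied form text could be escaped and its URL schemes defanged. The helper `render_form_text` and the `[://]` notation are assumptions for illustration, not part of this SEP.

```python
import html
import re

# Matches a URL scheme followed by "://", such as "https://".
SCHEME = re.compile(r"\b([a-z][a-z0-9+.-]*)://", re.IGNORECASE)


def render_form_text(text: str) -> str:
    """Make form mode text inert for HTML display (hypothetical helper)."""
    escaped = html.escape(text)  # neutralizes embedded markup such as <a> tags
    # Assumption: rewriting "://" keeps scheme-based auto-linkers from matching.
    return SCHEME.sub(r"\1[://]", escaped)
```

Some renderers also auto-link bare domain names, so a client would still want to disable auto-linking for form mode content where possible.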

### Alternative Approaches Considered

1. **Token Passthrough**: Simply passing the MCP client's token to external services was rejected due to security concerns documented in the Security Best Practices. Having the MCP client obtain additional tokens and passing those to the MCP server was rejected for the same reason.

2. **OAuth-specific Capability**: Creating a capability specific to external (3rd-party) authorization with OAuth was considered, but rejected in favor of the more general URL mode elicitation approach that supports multiple use cases.

### Community Feedback

This proposal incorporates extensive community feedback from discussions in #475, #234, and #284, as well as the #auth-wg working group on Discord. The community identified the need for:

* Secure credential collection without client exposure
* External authorization patterns separate from MCP authorization
* Payment and subscription flow support
* Clear security boundaries and trust models

## Backward Compatibility

This SEP introduces the following breaking changes:

1. **Capability Declaration**: Clients must now specify which elicitation modes they support:

   ```json
   {
     "capabilities": {
       "elicitation": {
         "form": {},
         "url": {}
       }
     }
   }
   ```

   Previously, clients declared only `"elicitation": {}` without specifying a mode. That empty object is still accepted and means `form` mode only.

2. **Mode Parameter**: All `elicitation/create` requests must now include a `mode` parameter (`"form"` or `"url"`).

### Migration Path

To ease migration:

* Servers **SHOULD** check client capabilities before sending mode-specific requests
* Clients **MAY** initially support only form mode to maintain compatibility
* Existing form elicitation implementations continue to work with the addition of the `mode` parameter
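
The capability check in the first item might be placed in front of request construction, as in this minimal sketch. The names `elicitation_params` and `UnsupportedModeError` are hypothetical.

```python
class UnsupportedModeError(Exception):
    """Raised when the client did not declare the requested mode (hypothetical)."""


def elicitation_params(client_capabilities: dict, mode: str, **fields) -> dict:
    """Return elicitation/create params only if the client supports `mode`."""
    elicitation = client_capabilities.get("elicitation")
    if elicitation is None:
        supported = set()  # capability not declared
    else:
        # An empty object from an older client means form mode only.
        supported = set(elicitation) or {"form"}
    if mode not in supported:
        raise UnsupportedModeError(f"client does not support {mode!r} elicitation")
    return {"mode": mode, **fields}
```

The sketch deliberately fails instead of falling back from `url` to `form`, since such a fallback would route sensitive data through the client.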

## Reference Implementation

Client/server implementation in TypeScript: [feat/url-elicitation](https://github.com/modelcontextprotocol/typescript-sdk/compare/main...ArcadeAI:mcp-typescript-sdk:feat/url-elicitation)

Explainer video: [https://drive.google.com/file/d/1llCFS9wmkK_RUgi5B-zHfUUgy-CNb0n0/view?usp=sharing](https://drive.google.com/file/d/1llCFS9wmkK_RUgi5B-zHfUUgy-CNb0n0/view?usp=sharing)

## Security Implications

This SEP introduces several security considerations:

### URL Security Requirements

1. **SSRF Prevention**: Clients must validate URLs to prevent Server-Side Request Forgery attacks
2. **Protocol Restrictions**: Only HTTPS URLs are allowed for URL elicitation
3. **Domain Validation**: Clients must clearly display target domains to users
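
A first-pass check covering these requirements could look like the sketch below. The function `validate_elicitation_url` is hypothetical, and rejecting embedded credentials, `localhost`, and non-global IP literals are assumptions about what SSRF prevention should include.

```python
import ipaddress
from urllib.parse import urlsplit


def validate_elicitation_url(url: str) -> str:
    """Return the host to display, or raise ValueError (hypothetical helper)."""
    parts = urlsplit(url)
    if parts.scheme != "https":
        raise ValueError("only HTTPS URLs are allowed")
    # Assumption: reject userinfo, which can disguise the real host,
    # as in https://trusted.example@evil.example/
    if parts.username is not None:
        raise ValueError("URLs with embedded credentials are not allowed")
    host = (parts.hostname or "").rstrip(".")
    if not host:
        raise ValueError("URL has no host")
    if host == "localhost" or host.endswith(".localhost"):
        raise ValueError("local hosts are not allowed")
    try:
        address = ipaddress.ip_address(host)
    except ValueError:
        return host  # not a standard IP literal; treated as a DNS name
    if not address.is_global:
        raise ValueError("private, loopback, or reserved addresses are not allowed")
    return host
```

This check is incomplete on its own: it does not resolve DNS names or normalize non-standard IP notations, so a production client would need additional safeguards.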

### Trust Boundaries

URL elicitation establishes clear trust boundaries:

* The MCP client never sees sensitive data obtained by the MCP server via URL elicitation
* The MCP server must independently verify user identity
* Third-party services interact directly with users through secure browser contexts

### Identity Verification

Servers must verify that the user completing a URL elicitation is the same user who initiated the request. This verification must not rely on untrusted input from the client (e.g., user-supplied values).
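
One way to enforce this is to bind each elicitation to the initiating user and compare that binding against the browser session. In this sketch, `ElicitationBindings` is hypothetical, and it assumes both user identifiers come from credentials the server has already validated (for example, the MCP access token and the server's own login session) and share the same namespace.

```python
import uuid


class ElicitationBindings:
    """Binds each elicitation to the user who initiated it (hypothetical)."""

    def __init__(self) -> None:
        self._owners: dict[str, str] = {}  # elicitationId -> user id

    def start(self, mcp_user_id: str) -> str:
        """Create an elicitation for the user identified by MCP authorization."""
        elicitation_id = str(uuid.uuid4())
        self._owners[elicitation_id] = mcp_user_id
        return elicitation_id

    def verify(self, elicitation_id: str, session_user_id: str) -> None:
        """Check the browser user; call when the elicitation URL is opened."""
        # Assumption: session_user_id comes from a server-validated session,
        # never from a query parameter or a client-supplied field.
        owner = self._owners.get(elicitation_id)
        if owner is None or owner != session_user_id:
            raise PermissionError("elicitation does not belong to this user")

    def finish(self, elicitation_id: str, session_user_id: str) -> None:
        """Verify again at the end of the flow, then make the ID single-use."""
        self.verify(elicitation_id, session_user_id)
        del self._owners[elicitation_id]
```

Without such a check, an attacker could start an elicitation, send its URL to a victim, and have the victim's third-party authorization attached to the attacker's account.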

### Implementation Requirements

1. **Clients must**:
   * Use secure browser contexts that prevent inspection of user inputs
   * Validate URLs for SSRF protection
   * Obtain explicit user consent before opening URLs
   * Clearly display target domains

2. **Servers must**:
   * Bind elicitation state to authenticated user sessions
   * Verify user identity at the beginning and end of a URL elicitation flow
   * Implement appropriate rate limiting

3. **Both parties should**:
   * Log security events for audit purposes
   * Implement timeout mechanisms for elicitation requests
   * Provide clear error messages for security failures
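
The rate limiting, timeout, and logging items above could be combined on the server roughly as follows. The `ElicitationGuard` class, the sliding-window strategy, and all default values are assumptions; the SEP does not prescribe specific limits.

```python
import logging
import time
from collections import defaultdict, deque
from typing import Callable

log = logging.getLogger("elicitation.audit")  # hypothetical logger name


class ElicitationGuard:
    """Per-user sliding-window rate limit plus expiry (hypothetical class)."""

    def __init__(
        self,
        limit: int = 5,  # assumed default: elicitations per window
        window: float = 60.0,  # assumed default, in seconds
        ttl: float = 600.0,  # assumed default lifetime, in seconds
        clock: Callable[[], float] = time.monotonic,
    ) -> None:
        self._limit, self._window, self._ttl = limit, window, ttl
        self._clock = clock
        self._recent: dict[str, deque] = defaultdict(deque)  # user -> start times
        self._started: dict[str, float] = {}  # elicitationId -> start time

    def start(self, user_id: str, elicitation_id: str) -> bool:
        """Record a new elicitation, or return False if the user is over the limit."""
        now = self._clock()
        recent = self._recent[user_id]
        while recent and now - recent[0] >= self._window:
            recent.popleft()  # drop starts that have left the window
        if len(recent) >= self._limit:
            log.warning("elicitation rate limit exceeded for user %s", user_id)
            return False
        recent.append(now)
        self._started[elicitation_id] = now
        return True

    def is_active(self, elicitation_id: str) -> bool:
        """Return False for unknown IDs, and discard IDs older than the TTL."""
        started = self._started.get(elicitation_id)
        if started is None:
            return False
        if self._clock() - started >= self._ttl:
            del self._started[elicitation_id]
            log.info("elicitation %s expired", elicitation_id)
            return False
        return True
```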

### Relationship to Existing Security Measures

This proposal builds upon and complements existing MCP security measures:

* Works within the existing MCP authorization framework (MCP authorization is not affected by this proposal)
* Follows Security Best Practices regarding token handling
* Maintains separation of concerns between client-server and server-third-party authorization