# SEP-1046: Support OAuth client credentials flow in authorization
Source: https://modelcontextprotocol.io/seps/1046-support-oauth-client-credentials-flow-in-authoriza

> [!NOTE]
>
> This SEP has reached Final status and is preserved as a historical record of
> the design as accepted. Changes made to the protocol after finalization are
> not reflected here. Refer to the [current
> specification](/specification/latest) and its changelog for authoritative
> requirements.

| Field | Value |
| - | - |
| **SEP** | 1046 |
| **Title** | Support OAuth client credentials flow in authorization |
| **Status** | Final |
| **Type** | Standards Track |
| **Created** | 2025-07-23 |
| **Author(s)** | Darin McAdams ([@D-McAdams](https://github.com/D-McAdams)) |
| **Sponsor** | None |
| **PR** | [#1046](https://github.com/modelcontextprotocol/modelcontextprotocol/pull/1046) |

***

## Abstract

This SEP recommends adding the OAuth client credentials flow to the authorization spec to enable machine-to-machine scenarios.

### Motivation

The original authorization spec mentioned the client credentials flow, but subsequent revisions dropped it. As a result, the spec is currently silent on how to handle machine-to-machine scenarios, in which no end user is available for interactive authorization.

### Specification

The authorization spec would be amended to list the OAuth client credentials flow as being allowed. Adhering to the patterns established by OAuth 2.1, the specification would RECOMMEND the use of asymmetric methods defined in RFC 753 (JWT Assertions), but also allow client secrets.
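
To illustrate why this flow needs no end user, here is a minimal sketch of the two messages a client handles, assuming the standard OAuth client credentials grant (RFC 6749, Section 4.4). Client authentication and HTTP transport are omitted. The helper names, the `mcp:read` scope, and the sample response are hypothetical and are not defined by this SEP.

```python
import json
from typing import Dict, Optional
from urllib.parse import urlencode


def token_request_body(scope: Optional[str] = None) -> str:
    """Hypothetical helper: form-encoded body for the token endpoint."""
    # There is no redirect or authorization code: the client asks directly.
    params = {"grant_type": "client_credentials"}
    if scope:
        params["scope"] = scope
    return urlencode(params)


def bearer_header(token_response: str) -> Dict[str, str]:
    """Hypothetical helper: turn a token response into a request header."""
    payload = json.loads(token_response)
    # The token_type value is case-insensitive in OAuth.
    if payload.get("token_type", "").lower() != "bearer":
        raise ValueError("expected a bearer token")
    return {"Authorization": f"Bearer {payload['access_token']}"}


# Assumption: "mcp:read" and the response below are illustrative values only.
body = token_request_body(scope="mcp:read")
headers = bearer_header(
    '{"access_token": "example-token", "token_type": "Bearer", "expires_in": 3600}'
)
```

When the access token expires, the client can repeat the same request, since it holds its own credentials.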

As guidance to implementers, the spec overview would also be updated to describe the different flows and when each applies. To address a common question, the spec would further state that implementers may support authorization scenarios beyond those it defines, emphasizing that the specification sets only the baseline requirements.

### Rationale

To maximize interoperability (and minimize SDK complexity), this change would intentionally constrain the client credentials flow to two options:

1. JWT Assertions as per RFC 7523 (RECOMMENDED)
2. Client Secrets via HTTP Basic authentication (Allowed for maximum compatibility with existing systems)

Other options, such as mTLS, are not included.
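
The two allowed options differ only in how the client authenticates to the token endpoint. The following minimal sketch builds (but does not send) a token request for each, assuming the parameter names from RFC 7523, Section 2.2, and the Basic scheme encoding from RFC 6749, Section 2.3.1. The endpoint URL and function names are hypothetical.

```python
import base64
from urllib.parse import quote_plus, urlencode
from urllib.request import Request

# Assumption: placeholder URL; use the authorization server's real endpoint.
TOKEN_ENDPOINT = "https://auth.example.com/token"
ASSERTION_TYPE = "urn:ietf:params:oauth:client-assertion-type:jwt-bearer"
FORM = "application/x-www-form-urlencoded"


def request_with_assertion(assertion: str) -> Request:
    """Hypothetical helper for option 1: a signed JWT in the request body."""
    body = urlencode({
        "grant_type": "client_credentials",
        "client_assertion_type": ASSERTION_TYPE,
        "client_assertion": assertion,
    })
    return Request(
        TOKEN_ENDPOINT,
        data=body.encode("ascii"),
        headers={"Content-Type": FORM},
        method="POST",
    )


def request_with_secret(client_id: str, client_secret: str) -> Request:
    """Hypothetical helper for option 2: a shared secret via HTTP Basic."""
    # Each part is form-encoded before being joined and base64-encoded.
    credentials = f"{quote_plus(client_id)}:{quote_plus(client_secret)}"
    encoded = base64.b64encode(credentials.encode("ascii")).decode("ascii")
    body = urlencode({"grant_type": "client_credentials"})
    return Request(
        TOKEN_ENDPOINT,
        data=body.encode("ascii"),
        headers={"Content-Type": FORM, "Authorization": f"Basic {encoded}"},
        method="POST",
    )
```

With option 2, the long-lived secret travels with every token request. With option 1, only a signed assertion is sent and the private key stays with the client.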

While the spec encourages the use of RFC 7523 (JWT Assertions), it does not yet specify how to populate the JWT contents or how to discover the client's JWKS URI to validate the JWT. Future iterations of the spec would benefit from doing so, but these details are left unspecified for now, pending the maturity of other specifications that can define these profiles. Those include [WIMSE Headless JWT Authentication](https://www.ietf.org/archive/id/draft-levy-wimse-headless-jwt-authentication-01.html) (for specifying JWT contents) and [Client ID Metadata](https://datatracker.ietf.org/doc/draft-parecki-oauth-client-id-metadata-document/) (for specifying the JWKS URI). This revision intentionally leaves room for these future profiles.

As a practical matter, implementers who need to ship soon will most likely use client secrets, which are widely supported today, whereas the JWT Assertion pattern represents the longer-term direction.
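
Because this SEP does not define the JWT contents, the following is only a minimal sketch of one plausible assertion, assuming the baseline claims from RFC 7523, Section 3. Setting `iss` to the client ID, using `RS256`, including `kid`, and the 60-second lifetime are all assumptions that a future profile could override. The function names and the `sign` callback are hypothetical.

```python
import base64
import json
import time
import uuid
from typing import Callable


def b64url(data: bytes) -> str:
    """Base64url without padding, as used in JWS compact serialization."""
    return base64.urlsafe_b64encode(data).rstrip(b"=").decode("ascii")


def build_client_assertion(
    client_id: str,
    audience: str,
    key_id: str,
    sign: Callable[[bytes], bytes],
    lifetime: int = 60,  # Assumption: short lifetime, in seconds.
) -> str:
    """Hypothetical helper; `sign` must return an RS256 signature."""
    now = int(time.time())
    # Assumption: kid lets the server select the key from the client's JWKS.
    header = {"alg": "RS256", "typ": "JWT", "kid": key_id}
    claims = {
        "iss": client_id,  # Assumption: the client issues its own assertion.
        "sub": client_id,  # RFC 7523: the client_id, for client authentication.
        "aud": audience,  # Identifies the authorization server.
        "exp": now + lifetime,
        "iat": now,
        "jti": str(uuid.uuid4()),  # Unique ID the server can use to detect replay.
    }
    signing_input = ".".join(
        b64url(json.dumps(part, separators=(",", ":")).encode("utf-8"))
        for part in (header, claims)
    )
    signature = sign(signing_input.encode("ascii"))
    return f"{signing_input}.{b64url(signature)}"
```

Passing the signer in as a callback keeps the private key out of this code, so it could live in a crypto library, a hardware module, or a key management service. The server still needs the matching public key, which is the JWKS discovery question this SEP leaves open.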

### Backward Compatibility

This change is fully backward compatible. It introduces a new authorization flow but does not alter the existing flows.

### Security Implications

The specification refers to the existing OAuth security guidance.