# SEP-414: Document OpenTelemetry Trace Context Propagation Conventions
Source: https://modelcontextprotocol.io/seps/414-request-meta

Final

Standards Track

> [!NOTE]
>
> This SEP has reached Final status and is preserved as a historical record of
> the design as accepted. Changes made to the protocol after finalization are
> not reflected here. Refer to the [current
> specification](/specification/latest) and its changelog for authoritative
> requirements.

| Field | Value |
| - | - |
| **SEP** | 414 |
| **Title** | Document OpenTelemetry Trace Context Propagation Conventions |
| **Status** | Final |
| **Type** | Standards Track |
| **Created** | 2025-04-25 |
| **Author(s)** | Adrian Cole ([@codefromthecrypt](https://github.com/codefromthecrypt)) |
| **Sponsor** | Marcelo Trylesinski ([@Kludex](https://github.com/Kludex)) |
| **PR** | [#414](https://github.com/modelcontextprotocol/modelcontextprotocol/pull/414) |

***

## Abstract

This SEP documents conventions for OpenTelemetry (OTel) trace context propagation in MCP.

The [OTel semantic conventions for MCP](https://github.com/open-telemetry/semantic-conventions/blob/e126ea9105b15912ccd80deab98929025189b696/docs/gen-ai/mcp.md#context-propagation)
specify `_meta` as the carrier for W3C Trace Context keys. The C# SDK and other implementations
already follow this practice.

This SEP records these keys as an exception to the DNS prefixing convention for keys in `_meta`.
Documenting the exception enables interoperability across existing and new implementations and
provides a foundation for related SEPs (such as [SEP-2028](https://github.com/modelcontextprotocol/modelcontextprotocol/pull/2028)).

## Specification

This SEP adds the following documentation to the MCP specification:

1. A statement that, when OTel trace context is propagated via `_meta`, the keys `traceparent`,
   `tracestate`, and `baggage` follow the [W3C Trace Context](https://www.w3.org/TR/trace-context/)
   and [W3C Baggage](https://www.w3.org/TR/baggage/) value formats.

2. A non-normative example showing trace context in `_meta`.

3. A note clarifying why these keys are an exception to DNS prefixing in `_meta`: to remain
   compatible with existing implementations and the OpenTelemetry semantic conventions.
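
To make the value format in item 1 concrete, the following non-normative sketch checks a
`traceparent` value against the W3C version `00` layout. It assumes only version `00` needs to be
accepted, and the names `TraceParent` and `parse_traceparent` are hypothetical, not part of MCP or
any SDK.

```python
import re
from typing import NamedTuple, Optional

# Assumption: only version 00 is handled.
# Layout: version-traceid-parentid-flags, all lowercase hex.
_TRACEPARENT_V00 = re.compile(r"00-([0-9a-f]{32})-([0-9a-f]{16})-([0-9a-f]{2})")


class TraceParent(NamedTuple):  # hypothetical type, for illustration only
    trace_id: str
    parent_id: str
    sampled: bool


def parse_traceparent(value: str) -> Optional[TraceParent]:  # hypothetical helper
    """Return the parsed fields, or None if the value is not a valid version 00 traceparent."""
    match = _TRACEPARENT_V00.fullmatch(value)
    if match is None:
        return None
    trace_id, parent_id, flags = match.groups()
    # W3C Trace Context treats all-zero identifiers as invalid.
    if trace_id == "0" * 32 or parent_id == "0" * 16:
        return None
    # The least significant bit of trace-flags is the "sampled" flag.
    return TraceParent(trace_id, parent_id, bool(int(flags, 16) & 0x01))


parsed = parse_traceparent("00-0af7651916cd43dd8448eb211c80319c-00f067aa0ba902b7-01")
```

In practice, an implementation would more likely delegate this parsing to its OTel propagator.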

See [agentclientprotocol/agent-client-protocol#297](https://github.com/agentclientprotocol/agent-client-protocol/pull/297)
for equivalent documentation changes in ACP.

### Non-normative example

```json
{
  "jsonrpc": "2.0",
  "id": 2,
  "method": "tools/call",
  "params": {
    "name": "get_weather",
    "arguments": {
      "location": "New York"
    },
    "_meta": {
      "traceparent": "00-0af7651916cd43dd8448eb211c80319c-00f067aa0ba902b7-01"
    }
  }
}
```
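
A minimal sketch of how a sender might produce the request above, and how a receiver might read
the context back, assuming messages are plain dictionaries and the trace context is already
available as a string-to-string carrier. The helpers `inject_trace_context` and
`extract_trace_context` are hypothetical names, not SDK APIs.

```python
from typing import Any, Dict, Mapping

# The unprefixed keys this SEP documents.
TRACE_KEYS = ("traceparent", "tracestate", "baggage")


def inject_trace_context(  # hypothetical helper
    request: Mapping[str, Any], carrier: Mapping[str, str]
) -> Dict[str, Any]:
    """Return a copy of the request with trace keys merged into params._meta."""
    params = dict(request.get("params", {}))
    meta = dict(params.get("_meta", {}))  # preserve any existing _meta entries
    meta.update({key: carrier[key] for key in TRACE_KEYS if key in carrier})
    if meta:  # avoid adding an empty _meta object
        params["_meta"] = meta
    return {**request, "params": params}


def extract_trace_context(request: Mapping[str, Any]) -> Dict[str, str]:  # hypothetical helper
    """Collect the string-valued trace keys from params._meta into a carrier."""
    meta = request.get("params", {}).get("_meta", {})
    return {key: meta[key] for key in TRACE_KEYS if isinstance(meta.get(key), str)}


request = {
    "jsonrpc": "2.0",
    "id": 2,
    "method": "tools/call",
    "params": {"name": "get_weather", "arguments": {"location": "New York"}},
}
# Assumption: this carrier would normally be filled in by an OTel propagator.
carrier = {"traceparent": "00-0af7651916cd43dd8448eb211c80319c-00f067aa0ba902b7-01"}

outgoing = inject_trace_context(request, carrier)
received = extract_trace_context(outgoing)
```

Because the keys keep their W3C names, the carrier needs no renaming in either direction.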

## Rationale

### Why document this?

This convention is currently documented elsewhere, but not in the MCP specification. Documenting it
here ensures that SEPs depending on this pattern can be completed, as can work in other SDKs and
tools inside and outside the MCP organization, such as [Logfire](https://github.com/pydantic/logfire/blob/09232402fd7e268c667db59d1e9f890ed30f7850/logfire/_internal/integrations/mcp.py#L149-L162) and [ToolHive](https://github.com/stacklok/toolhive/issues/3399).

If we don't document this shared concern, differing interpretations could emerge, such as
namespacing `traceparent` as `io.modelcontextprotocol.traceparent`, which would break traces
and log correlation.
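
A small sketch of that failure mode, assuming a receiver that looks only for the unprefixed key,
receives well-formed values, and starts a new trace when the key is absent. The function
`trace_id_for_request` is hypothetical.

```python
import secrets
from typing import Mapping


def trace_id_for_request(meta: Mapping[str, str]) -> str:  # hypothetical helper
    """Join the caller's trace if traceparent is present, otherwise start a new one."""
    traceparent = meta.get("traceparent")
    if traceparent is None:
        return secrets.token_hex(16)  # fresh 16-byte trace ID, unrelated to the caller
    # Assumption: the value is well formed, so the second field is the trace ID.
    return traceparent.split("-")[1]


value = "00-0af7651916cd43dd8448eb211c80319c-00f067aa0ba902b7-01"

# Sender and receiver agree on the key: the receiver joins the caller's trace.
joined = trace_id_for_request({"traceparent": value})

# Sender namespaces the key: the receiver misses it and starts a separate trace.
orphaned = trace_id_for_request({"io.modelcontextprotocol.traceparent": value})
```

In the second case no error is raised, so the mismatch would likely surface only as disconnected
traces.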

### Related SEPs

* [SEP-1788](https://github.com/modelcontextprotocol/modelcontextprotocol/issues/1788) - reserved
  keys in `_meta`; should be updated with `traceparent`, `tracestate`, and `baggage` when this
  SEP is implemented
* [SEP-2028](https://github.com/modelcontextprotocol/modelcontextprotocol/pull/2028) - builds on
  this SEP for forwarding `_meta` values to HTTP headers

## Backward Compatibility

This SEP documents existing conventions and is backward compatible.

## Security Implications

Trace context in `_meta` may include correlation IDs. Implementations should follow existing
data-handling guidance appropriate to their environment.
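
As one possible data-handling measure (not required by this SEP), the sketch below drops
`baggage` members whose keys are not on an allowlist before `_meta` is forwarded. The helper
`filter_baggage`, the allowlist, and the sample keys `region` and `user.email` are all
hypothetical.

```python
from typing import AbstractSet, Any, Dict, Mapping


def filter_baggage(  # hypothetical helper
    meta: Mapping[str, Any], allowed: AbstractSet[str]
) -> Dict[str, Any]:
    """Return a copy of _meta keeping only allowlisted baggage members."""
    filtered = dict(meta)
    baggage = filtered.pop("baggage", None)
    if not isinstance(baggage, str):
        return filtered  # missing or non-string baggage is omitted
    # W3C Baggage members are comma separated, and each starts with "key=".
    kept = [
        member.strip()
        for member in baggage.split(",")
        if member.split("=", 1)[0].strip() in allowed
    ]
    if kept:
        filtered["baggage"] = ",".join(kept)
    return filtered


# Assumption: sample keys and allowlist are illustrative only.
meta = {
    "traceparent": "00-0af7651916cd43dd8448eb211c80319c-00f067aa0ba902b7-01",
    "baggage": "region=eu, user.email=a%40example.com",
}
safe_meta = filter_baggage(meta, {"region"})
```

The sketch leaves `traceparent` untouched, so trace correlation survives the filtering.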

## Reference Implementation

Existing implementations using this pattern:

* [C# SDK instrumentation](https://github.com/modelcontextprotocol/csharp-sdk/blob/main/src/ModelContextProtocol.Core/Diagnostics.cs)
* [Python SDK instrumentation](https://github.com/modelcontextprotocol/python-sdk/pull/1693)
* [OpenInference MCP instrumentation (Python)](https://github.com/Arize-ai/openinference/tree/main/python/instrumentation/openinference-instrumentation-mcp)
* [OpenInference MCP instrumentation (TypeScript)](https://github.com/Arize-ai/openinference/tree/main/js/packages/openinference-instrumentation-mcp)
* [Envoy AI Gateway](https://github.com/envoyproxy/ai-gateway/blob/6331b54aef81dd6c8d3d184acc4e2cb8167cea2a/internal/tracing/tracingapi/mcp.go)
* [Logfire](https://github.com/pydantic/logfire/blob/09232402fd7e268c667db59d1e9f890ed30f7850/logfire/_internal/integrations/mcp.py#L149-L162)
* [ToolHive](https://github.com/stacklok/toolhive/issues/3399)