# SEP-932: Model Context Protocol Governance
Source: https://modelcontextprotocol.io/seps/932-model-context-protocol-governance

> [!NOTE]
>
> This SEP has reached Final status and is preserved as a historical record of
> the design as accepted. Changes made to the protocol after finalization are
> not reflected here. Refer to the [current
> specification](/specification/latest) and its changelog for authoritative
> requirements.

| Field | Value |
| - | - |
| **SEP** | 932 |
| **Title** | Model Context Protocol Governance |
| **Status** | Final |
| **Type** | Process |
| **Created** | 2025-07-08 |
| **Author(s)** | David Soria Parra |
| **Sponsor** | None |
| **PR** | [#931](https://github.com/modelcontextprotocol/modelcontextprotocol/pull/931) |

***

## Abstract

This SEP establishes the formal governance model for the Model Context Protocol (MCP) project. It defines the organizational structure, decision-making processes, and contribution guidelines needed for transparent and effective project stewardship. It introduces a hierarchy of roles with clear responsibilities, along with the Specification Enhancement Proposal (SEP) process for managing protocol changes.

## Motivation

As the Model Context Protocol grows in adoption and complexity, the need for formal governance becomes critical. The current informal decision-making process lacks:

1. **Transparency**: Community members have no clear visibility into how decisions are made
2. **Participation Pathways**: Contributors lack defined ways to influence project direction
3. **Accountability**: No formal structure exists for resolving disputes or contentious issues
4. **Scalability**: Ad hoc processes cannot keep pace with a growing community and increasing technical complexity

Without formal governance, the project risks:

* Fragmentation of the ecosystem
* Unclear or inconsistent technical decisions
* Reduced community trust and participation
* An inability to manage contributions effectively at scale

## Rationale

The proposed governance model draws on successful open source projects such as Python, PyTorch, and Rust. The key design decisions are as follows.

### Hierarchical Structure

We chose a hierarchical model (Contributors → Maintainers → Core Maintainers → Lead Maintainers) that reflects how project decisions are effectively made today. From this starting point, we will continue to evolve governance in the best interest of the project.

### Individual vs Corporate Membership

Membership is explicitly tied to individuals rather than companies to:

* Ensure decisions prioritize protocol integrity over corporate interests
* Prevent capture by any single organization
* Maintain continuity when individuals change employers
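
One way to picture individual membership is a record in which the role belongs to the person and the employer is only descriptive. The following is a minimal sketch; the `Member` type, its fields, `change_employer`, and the sample names are all hypothetical and are not defined by this SEP.

```python
from dataclasses import dataclass, replace
from typing import Optional


@dataclass(frozen=True)
class Member:
    """Hypothetical membership record (assumption: not an actual MCP schema)."""

    handle: str  # identifies the individual who holds the role
    role: str  # e.g. "Maintainer"
    employer: Optional[str] = None  # informational only, grants nothing


def change_employer(member: Member, employer: Optional[str]) -> Member:
    """Return a copy with a new employer; handle and role carry over unchanged."""
    return replace(member, employer=employer)


# Hypothetical person and companies, used only for illustration.
before = Member(handle="alex", role="Maintainer", employer="Company A")
after = change_employer(before, "Company B")
print(after.role)  # prints "Maintainer"
```

Because nothing in this model is keyed by company, the former employer has no seat left behind to reassign.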

### SEP Process

The Specification Enhancement Proposal process ensures that:

* All protocol changes undergo thorough review
* Community input is systematically collected
* Design decisions are documented for posterity
* Implementation precedes finalization
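
These guarantees can be read as a checklist. Only implementation is explicitly ordered before finalization above. The `Proposal` type, its field names, and the helper function are hypothetical.

```python
from dataclasses import dataclass, fields


@dataclass(frozen=True)
class Proposal:
    """Hypothetical checklist with one flag per guarantee listed above."""

    reviewed: bool = False
    community_input_collected: bool = False
    design_documented: bool = False
    implemented: bool = False


def unmet_conditions(proposal: Proposal) -> list[str]:
    """Return the names of the flags that are still False, in declaration order."""
    return [f.name for f in fields(proposal) if not getattr(proposal, f.name)]


draft = Proposal(reviewed=True, community_input_collected=True, design_documented=True)
print(unmet_conditions(draft))  # prints ['implemented']
```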

## Specification

### Governance Structure

#### Contributors

* Any individual who files issues, submits pull requests, or participates in discussions
* No formal membership or approval required

#### Maintainers

* Responsible for specific components (SDKs, documentation, etc.)
* Appointed by Core Maintainers
* Have write/admin access to their repositories
* May establish component-specific processes

#### Core Maintainers

* Must have a deep understanding of the MCP specification
* Responsible for protocol evolution and project direction
* Meet bi-weekly to make decisions
* Can veto Maintainer decisions by majority vote
* Current members are listed in the governance documentation

#### Lead Maintainers

* Justin Spahr-Summers and David Soria Parra
* Can veto any decision
* Appoint and remove Core Maintainers
* Have admin access to all infrastructure
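
Taken together, the four roles define who appoints whom and who can override whom. The following is a minimal sketch of those relationships; `Role`, `APPOINTED_BY`, `can_appoint`, and `veto_mechanism` are hypothetical names, and it covers only the powers listed above.

```python
from enum import Enum, auto
from typing import Optional


class Role(Enum):
    """Hypothetical encoding of the four roles."""

    CONTRIBUTOR = auto()
    MAINTAINER = auto()
    CORE_MAINTAINER = auto()
    LEAD_MAINTAINER = auto()


# Contributors need no approval, and this SEP does not say how Lead
# Maintainers are appointed, so neither role appears as a key.
APPOINTED_BY = {
    Role.MAINTAINER: Role.CORE_MAINTAINER,
    Role.CORE_MAINTAINER: Role.LEAD_MAINTAINER,
}


def can_appoint(actor: Role, target: Role) -> bool:
    """Return True if `actor` is the role listed as appointing `target`."""
    return APPOINTED_BY.get(target) is actor


def veto_mechanism(actor: Role, decided_by: Role) -> Optional[str]:
    """Describe how `actor` may veto a decision made by `decided_by`, if at all."""
    if actor is Role.LEAD_MAINTAINER:
        return "lead veto"  # applies to any decision
    if actor is Role.CORE_MAINTAINER and decided_by is Role.MAINTAINER:
        return "majority vote"
    return None  # no other veto power is listed above


print(can_appoint(Role.CORE_MAINTAINER, Role.MAINTAINER))  # prints True
print(veto_mechanism(Role.CORE_MAINTAINER, Role.MAINTAINER))  # prints "majority vote"
```

The sketch works at the level of roles, so it leaves open whether one Lead Maintainer can veto alone or both must agree.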

## Backwards Compatibility

N/A

## Reference Implementation

See [#931](https://github.com/modelcontextprotocol/modelcontextprotocol/pull/931).

**Documentation Files**:

* `/docs/community/governance.mdx` - Full governance documentation
* `/docs/community/sep-guidelines.mdx` - SEP process guidelines

## Security Implications

N/A