# SEP-973: Expose additional metadata for Implementations, Resources, Tools and Prompts
Source: https://modelcontextprotocol.io/seps/973-expose-additional-metadata-for-implementations-res

Final

Standards Track

> [!NOTE]
>
> This SEP has reached Final status and is preserved as a historical record of
> the design as accepted. Changes made to the protocol after finalization are
> not reflected here. Refer to the [current
> specification](/specification/latest) and its changelog for authoritative
> requirements.

| Field | Value |
| - | - |
| **SEP** | 973 |
| **Title** | Expose additional metadata for Implementations, Resources, Tools and Prompts |
| **Status** | Final |
| **Type** | Standards Track |
| **Created** | 2025-07-15 |
| **Author(s)** | [@jesselumarie](https://github.com/jesselumarie) |
| **Sponsor** | None |
| **PR** | [#973](https://github.com/modelcontextprotocol/modelcontextprotocol/pull/973) |

***

## Abstract

This SEP proposes adding two optional fields, `icons` and `websiteUrl`. Both fields would be added to the `Implementation` schema so that clients can visually identify third-party implementations and link directly to their documentation. The `icons` field would also be added to the `Tool`, `Resource` and `Prompt` schemas. Although both servers and clients can use these fields, we expect them to be used initially for server-provided implementations.

## Motivation

### Current State

Current implementations expose only namespaced metadata, which forces clients to display generic labels with no visual cues.

![Image](https://github.com/user-attachments/assets/0708a467-ed16-4654-8017-47fc30df9b23)

### Proposed State

The proposed change would let clients add visual affordances and links to documentation, making it easier to see which server or client provides a given item, e.g., a tool in a slash command interface:

![Image](https://github.com/user-attachments/assets/2989b847-8a35-4c49-bb73-d27828df4df6)

* **Visual Affordance:** Icons make it immediately clear to users which tool or resource source is in use.
* **Discoverability:** A link to documentation (`websiteUrl`) allows clients to direct users to more information with a single click.

## Rationale

This design builds on prior work in web manifests (MDN) and consolidates community feedback:

* **Consolidation of PRs:** Merges the changes from PR #417 and PR #862 into a single, cohesive enhancement.
* **Flexible Icon Sizes:** Supports multiple icon sizes (e.g., `48x48`, `96x96`, or `any` for vector formats) to accommodate different client UI needs.
* **Optional Fields:** Because both fields are optional, existing implementations remain fully compatible.
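
To illustrate flexible icon sizes, the following minimal sketch shows one way a client might choose among several icons. The `Icon` shape mirrors the Specification section. The helpers `declaredWidths` and `pickIcon`, the "closest width wins" policy, and the `example.com` URLs are assumptions made for illustration; the SEP does not prescribe a selection algorithm.

```typescript
interface Icon {
  src: string;
  mimeType?: string;
  sizes?: string;
}

// Hypothetical helper: list the widths declared in `sizes`.
// "any" or a missing value is treated as an exact fit for the target.
function declaredWidths(icon: Icon, target: number): number[] {
  if (icon.sizes === undefined) return [target];
  return icon.sizes
    .trim()
    .split(/\s+/)
    .map((token) => (token === "any" ? target : parseInt(token, 10)))
    .filter((width) => !Number.isNaN(width));
}

// Hypothetical helper (assumed policy): the closest declared width wins,
// and earlier icons win ties.
function pickIcon(icons: Icon[], target: number): Icon | undefined {
  let best: Icon | undefined;
  let bestGap = Infinity;
  for (const icon of icons) {
    for (const width of declaredWidths(icon, target)) {
      const gap = Math.abs(width - target);
      if (gap < bestGap) {
        best = icon;
        bestGap = gap;
      }
    }
  }
  return best;
}

// Placeholder URLs, not real resources.
const rasterIcons: Icon[] = [
  { src: "https://example.com/small.png", sizes: "48x48" },
  { src: "https://example.com/large.png", sizes: "96x96 192x192" },
];

console.log(pickIcon(rasterIcons, 100)?.src); // https://example.com/large.png
```

The sketch compares widths only, which assumes square icons; a real client might also weigh display density or prefer downscaling over upscaling.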

## Specification

Extend the `Implementation` object as follows:

```typescript
/**
 * An icon, referenced by URL or embedded as a base64-encoded data URI.
 *
 * Clients that support rendering icons MUST support at least the following MIME types:
 * - image/png - PNG images (safe, universal compatibility)
 * - image/jpeg (and image/jpg) - JPEG images (safe, universal compatibility)
 *
 * Clients that support rendering icons SHOULD also support:
 * - image/svg+xml - SVG images (scalable but requires security precautions)
 * - image/webp - WebP images (modern, efficient format)
 */
export interface Icon {
  /**
   * A standard URI pointing to an icon resource.
   *
   * Consumers MUST take steps to ensure URLs serving icons are from the
   * same domain as the client/server or a trusted domain.
   *
   * Consumers MUST take appropriate precautions when consuming SVGs, as they can contain
   * executable JavaScript.
   *
   * @format uri
   */
  src: string;
  /** Optional override if the server’s MIME type is missing or generic. */
  mimeType?: string;
  /** e.g. "48x48", "any" (for SVG), or "48x48 96x96" */
  sizes?: string;
}

/**
 * Describes the MCP implementation
 */
export interface Implementation extends BaseMetadata {
  version: string;
  /**
   * An optional list of icons for this implementation.
   * This can be used by clients to display the implementation in a user interface.
   * Each icon should have a `kind` property that specifies whether it is a data representation or a URL source, a `src` property that points to the icon file or data representation, and may also include a `mimeType` and `sizes` property.
   * The `mimeType` property should be a valid MIME type for the icon file, such as "image/png" or "image/svg+xml".
   * The `sizes` property should be a string that specifies one or more sizes at which the icon file can be used, such as "48x48" or "any" for scalable formats like SVG.
   * The `sizes` property is optional, and if not provided, the client should assume that the icon can be used at any size.
   */
  icons?: Icon[];
  /**
   * An optional URL of the website for this implementation.
   *
   * Consumers MUST take steps to ensure URLs serving icons are from the
   * same domain as the client/server or a trusted domain.
   *
   * Consumers MUST take appropriate precautions when consuming SVGs, as they can contain
   * executable JavaScript.
   *
   * @format uri
   */
  websiteUrl?: string;
}
```
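
As a minimal sketch, the example below populates an `Implementation` with both new fields and applies the MIME type rules from the `Icon` comments. `BaseMetadata` is reduced to `name` here, and the server name, the URLs, the helpers `effectiveMimeType` and `supportLevel`, and the treatment of `application/octet-stream` as "generic" are all assumptions rather than part of this SEP.

```typescript
// Simplified stand-in for the schema's BaseMetadata (assumption).
interface BaseMetadata {
  name: string;
}

interface Icon {
  src: string;
  mimeType?: string;
  sizes?: string;
}

interface Implementation extends BaseMetadata {
  version: string;
  icons?: Icon[];
  websiteUrl?: string;
}

// Hypothetical server metadata with placeholder URLs.
const serverInfo: Implementation = {
  name: "example-server",
  version: "1.0.0",
  icons: [
    { src: "https://example.com/icon.png", mimeType: "image/png", sizes: "48x48" },
    { src: "https://example.com/icon.svg", mimeType: "image/svg+xml", sizes: "any" },
  ],
  websiteUrl: "https://example.com/docs",
};

const MUST_SUPPORT = ["image/png", "image/jpeg", "image/jpg"];
const SHOULD_SUPPORT = ["image/svg+xml", "image/webp"];
const GENERIC_TYPES = ["application/octet-stream"]; // assumed meaning of "generic"

// Hypothetical helper: use `mimeType` only when the served type is missing or generic.
function effectiveMimeType(icon: Icon, served?: string): string | undefined {
  if (served === undefined || GENERIC_TYPES.includes(served)) {
    return icon.mimeType ?? served;
  }
  return served;
}

// Hypothetical helper: classify a MIME type against the two lists above.
function supportLevel(mime?: string): "must" | "should" | "unlisted" {
  if (mime !== undefined && MUST_SUPPORT.includes(mime)) return "must";
  if (mime !== undefined && SHOULD_SUPPORT.includes(mime)) return "should";
  return "unlisted";
}

const levels = (serverInfo.icons ?? []).map((icon) =>
  supportLevel(effectiveMimeType(icon, "application/octet-stream")),
);
console.log(levels.join(",")); // must,should
```

Offering a PNG alongside an SVG means that any client able to render icons has at least one format it is required to support.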

Extend the `Tool`, `Resource` and `Prompt` interfaces with the following property:

```typescript
  /**
   * An optional list of icons for a resource.
   * This can be used by clients to display the resource's icon in a user interface.
   * Each icon should have a `kind` property that specifies whether it is a data representation or a URL source, a `src` property that points to the icon file or data representation, and may also include a `mimeType` and `sizes` property.
   * The `mimeType` property should be a valid MIME type for the icon file, such as "image/png" or "image/svg+xml".
   * The `sizes` property should be a string that specifies one or more sizes at which the icon file can be used, such as "48x48" or "any" for scalable formats like SVG.
   * The `sizes` property is optional, and if not provided, the client should assume that the icon can be used at any size.
   */
  icons?: Icon[];
```
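
Because the same property appears on all three interfaces, a client can handle it uniformly. The sketch below assumes heavily simplified `Tool`, `Resource` and `Prompt` shapes; the shared `HasIcons` interface, the `firstIconSrc` helper, and all names and URIs are hypothetical. It also shows an icon embedded as a base64-encoded data URI.

```typescript
interface Icon {
  src: string;
  mimeType?: string;
  sizes?: string;
}

// Hypothetical shared interface; the SEP adds the property to each type directly.
interface HasIcons {
  icons?: Icon[];
}

// Simplified stand-ins for the real schema types (assumption).
interface Tool extends HasIcons {
  name: string;
}
interface Resource extends HasIcons {
  name: string;
  uri: string;
}
interface Prompt extends HasIcons {
  name: string;
}

// Embed a small SVG as a base64-encoded data URI.
const svgSource =
  '<svg xmlns="http://www.w3.org/2000/svg" viewBox="0 0 2 2"><circle cx="1" cy="1" r="1"/></svg>';
const inlineIcon: Icon = {
  src: `data:image/svg+xml;base64,${btoa(svgSource)}`,
  mimeType: "image/svg+xml",
  sizes: "any",
};

const searchTool: Tool = { name: "search", icons: [inlineIcon] };
const notesResource: Resource = {
  name: "notes",
  uri: "file:///notes.txt",
  icons: [{ src: "https://example.com/notes.png", sizes: "48x48" }],
};
const summaryPrompt: Prompt = { name: "summarize" };

// Hypothetical helper: return the first icon's `src`, if any icon is present.
function firstIconSrc(item: HasIcons): string | undefined {
  return item.icons?.[0]?.src;
}

console.log(firstIconSrc(notesResource)); // https://example.com/notes.png
console.log(firstIconSrc(summaryPrompt)); // undefined
```

A data URI avoids a separate network fetch at the cost of a larger message, so it is likely best suited to small icons.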

## Backwards Compatibility

Both `icons` and `websiteUrl` are optional fields; clients that ignore them fall back to existing behavior.
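
The reverse case, a client that understands the new fields talking to a peer that omits them, can be sketched as follows. The `MenuEntry` type, the `toMenuEntry` helper, the simplified `Implementation` shape, and the placeholder icon name are assumptions for illustration only.

```typescript
// Simplified shape of Implementation (assumption).
interface Implementation {
  name: string;
  version: string;
  icons?: { src: string }[];
  websiteUrl?: string;
}

// Hypothetical UI model for one row in a client menu.
interface MenuEntry {
  label: string;
  iconSrc: string;
  docsLink?: string;
}

const GENERIC_ICON = "generic.png"; // hypothetical client-side placeholder

// Hypothetical helper: use the new fields when present, defaults otherwise.
function toMenuEntry(impl: Implementation): MenuEntry {
  return {
    label: impl.name,
    iconSrc: impl.icons?.[0]?.src ?? GENERIC_ICON,
    docsLink: impl.websiteUrl, // stays undefined for peers that omit the field
  };
}

const legacyEntry = toMenuEntry({ name: "legacy-server", version: "0.9.0" });
const updatedEntry = toMenuEntry({
  name: "updated-server",
  version: "1.0.0",
  icons: [{ src: "https://example.com/icon.png" }],
  websiteUrl: "https://example.com/docs",
});

console.log(legacyEntry.iconSrc); // generic.png
console.log(updatedEntry.docsLink); // https://example.com/docs
```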

## Security Implications

This shouldn't introduce any new security implications.
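
The two consumer requirements in the `Icon` definition (a same or trusted domain, and care with SVG content) could be approached as in the minimal sketch below. The `checkIcon` helper, its verdict names, the exact-hostname comparison, and the choice to accept only `https:` and `data:` sources are assumptions; the SEP leaves the concrete steps to each consumer.

```typescript
interface Icon {
  src: string;
  mimeType?: string;
  sizes?: string;
}

// Hypothetical outcomes of the check.
type Verdict = "load" | "handle-as-svg" | "reject";

// Hypothetical helper implementing one possible policy.
function checkIcon(icon: Icon, peerHost: string, trustedHosts: string[]): Verdict {
  let url: URL;
  try {
    url = new URL(icon.src);
  } catch {
    return "reject"; // not an absolute URI
  }

  if (url.protocol === "https:") {
    // Assumed policy: exact hostname match against the peer or an allowlist.
    if (url.hostname !== peerHost && !trustedHosts.includes(url.hostname)) {
      return "reject";
    }
  } else if (url.protocol !== "data:") {
    return "reject"; // e.g. javascript:, file:, http:
  }

  // For data URIs, `pathname` begins with the declared media type.
  const path = url.pathname.toLowerCase();
  const looksLikeSvg =
    icon.mimeType === "image/svg+xml" ||
    path.startsWith("image/svg+xml") ||
    path.endsWith(".svg");
  return looksLikeSvg ? "handle-as-svg" : "load";
}

// Placeholder hosts, not real deployments.
console.log(checkIcon({ src: "https://example.com/a.png" }, "example.com", [])); // load
console.log(checkIcon({ src: "https://other.test/a.png" }, "example.com", [])); // reject
```

These SVG hints come from the sender, so a careful client would also inspect the fetched content and recheck the host after redirects. In browsers, an SVG rendered through an `<img>` element does not run scripts, whereas one inlined into the DOM can.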