# SEP-985: Align OAuth 2.0 Protected Resource Metadata with RFC 9728
Source: https://modelcontextprotocol.io/seps/985-align-oauth-20-protected-resource-metadata-with-rf

> [!NOTE]
>
> This SEP has reached Final status and is preserved as a historical record of
> the design as accepted. Changes made to the protocol after finalization are
> not reflected here. Refer to the [current
> specification](/specification/latest) and its changelog for authoritative
> requirements.

| Field | Value |
| - | - |
| **SEP** | 985 |
| **Title** | Align OAuth 2.0 Protected Resource Metadata with RFC 9728 |
| **Status** | Final |
| **Type** | Standards Track |
| **Created** | 2025-07-16 |
| **Author(s)** | sunishsheth2009 |
| **Sponsor** | None |
| **PR** | [#985](https://github.com/modelcontextprotocol/modelcontextprotocol/pull/985) |

***

## Abstract

This proposal brings the MCP spec's handling of OAuth 2.0 Protected Resource Metadata in line with [RFC 9728](https://datatracker.ietf.org/doc/html/rfc9728#name-obtaining-protected-resourc).

Currently, the MCP spec requires servers to include the HTTP `WWW-Authenticate` header in a `401 Unauthorized` response to indicate the location of the protected resource metadata. However, [RFC 9728, Section 5](https://datatracker.ietf.org/doc/html/rfc9728#section-5) states:

> A protected resource MAY use the WWW-Authenticate HTTP response header field, as discussed in RFC 9110, to return a URL to its protected resource metadata to the client.

Because the RFC makes this use of the header optional (MAY), the MCP spec can relax its requirement and still comply with the RFC.
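
To make the header under discussion concrete, here is a minimal sketch of a `401` response that points the client at its metadata through the `resource_metadata` parameter. The host `mcp.example.com` and the helper `bearer_challenge` are hypothetical, and the `Bearer` scheme is assumed.

```python
# Hypothetical metadata location, used only for illustration.
METADATA_URL = "https://mcp.example.com/.well-known/oauth-protected-resource"


def bearer_challenge(metadata_url: str) -> str:
    """Hypothetical helper: build a Bearer challenge carrying resource_metadata."""
    # Escape backslashes and quotes so the value stays a valid quoted string.
    escaped = metadata_url.replace("\\", "\\\\").replace('"', '\\"')
    return f'Bearer resource_metadata="{escaped}"'


print("HTTP/1.1 401 Unauthorized")
print(f"WWW-Authenticate: {bearer_challenge(METADATA_URL)}")
```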

## Rationale

Many large-scale, dynamic, multi-tenant environments rely on a centralized authentication service that is separate from the backend resource servers. In such deployments, separation of concerns and infrastructure complexity make it non-trivial for backend services to inject `WWW-Authenticate` headers.

In these scenarios, the option to discover metadata via a well-known URL makes MCP easier to adopt. Relying on the header alone would impose significant communication overhead between components, especially when hundreds or thousands of MCP instances are created and destroyed dynamically. For managed MCP servers, adopting the header across a centralized system would likewise add significant overhead.
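
The well-known URL can be derived from the resource identifier alone, so a central component can publish metadata without coordinating with each backend. The sketch below illustrates this for a multi-tenant setup, using the RFC 9728 rule of inserting the well-known path between the host and the resource path (a detail taken from the RFC rather than from this proposal). The hosts, tenant paths, and function names are hypothetical.

```python
from urllib.parse import urlsplit, urlunsplit

WELL_KNOWN = "/.well-known/oauth-protected-resource"
AUTH_SERVER = "https://auth.example.com"  # Hypothetical centralized auth service.


def metadata_url(resource: str) -> str:
    """Hypothetical helper: insert the well-known path between host and path."""
    parts = urlsplit(resource)
    # A lone "/" after the host is dropped before the insertion.
    path = "" if parts.path == "/" else parts.path
    return urlunsplit((parts.scheme, parts.netloc, WELL_KNOWN + path, parts.query, ""))


def build_metadata_table(resources: list) -> dict:
    """Hypothetical helper: map each well-known URL to its metadata document."""
    return {
        metadata_url(resource): {
            "resource": resource,
            "authorization_servers": [AUTH_SERVER],
        }
        for resource in resources
    }


# Hypothetical tenants that share one host and one authorization server.
table = build_metadata_table([
    "https://mcp.example.com/tenant-a",
    "https://mcp.example.com/tenant-b",
])
for url in table:
    print(url)
```

Under these assumptions, adding or removing a tenant only changes the table; the backend responses stay the same.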

This increases complexity for clients, which must now implement logic to probe metadata endpoints, but it reduces friction for server deployments and may encourage broader adoption. The tradeoffs are:

* **Pros for server developers:** They avoid complex header injection, which simplifies integration in distributed environments.
* **Cons for client developers:** Clients must fall back to metadata discovery logic when the header is absent, which increases client complexity.

## Proposed State

Update the MCP spec to state:

```
Clients MUST interpret the WWW-Authenticate header, and fallback to probing for metadata if not present.
Servers SHOULD return the WWW-Authenticate header
```

**Why this deviates slightly from the RFC:**
Using SHOULD rather than MAY for `WWW-Authenticate` makes it easier to support other features, such as incremental authorization (e.g., a client requests a tool that needs additional scopes and receives a `WWW-Authenticate` challenge indicating those scopes).
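
A minimal sketch of that incremental authorization case, assuming the server reports missing scopes with the RFC 6750 `error="insufficient_scope"` and `scope` parameters. The scope names and the helper `scopes_to_request` are hypothetical, and the regular expression is a simplification that handles only quoted parameter values without escapes.

```python
import re


def scopes_to_request(granted: set, challenge: str) -> set:
    """Hypothetical helper: merge granted scopes with those named in a challenge."""
    # Simplified parsing: collects name="value" pairs only.
    params = dict(re.findall(r'(\w+)="([^"]*)"', challenge))
    if params.get("error") != "insufficient_scope":
        return set(granted)
    # The scope parameter is a space-delimited list.
    return set(granted) | set(params.get("scope", "").split())


# Hypothetical scope names, used only for illustration.
challenge = 'Bearer error="insufficient_scope", scope="tools:write"'
print(sorted(scopes_to_request({"tools:read"}, challenge)))
# ['tools:read', 'tools:write']
```

The challenge describes a specific failed request, which is information a static metadata document cannot carry.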

With these requirements, the updated client flow is:

* Attempt the MCP request without a token.
* If a `401 Unauthorized` response is received, check for a `WWW-Authenticate` header. If it is present and includes the `resource_metadata` parameter, use that value to locate the resource metadata.
* If the header is absent or does not include `resource_metadata`, fall back to requesting `/.well-known/oauth-protected-resource`.
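
The client-side decision in these steps can be sketched as follows. The function `locate_metadata` and the example URLs are hypothetical, the HTTP transport is left out, and the header parsing assumes a quoted `resource_metadata` value without escapes.

```python
import re
from typing import Mapping, Optional
from urllib.parse import urlsplit

WELL_KNOWN = "/.well-known/oauth-protected-resource"


def locate_metadata(
    server_url: str, status: int, headers: Mapping[str, str]
) -> Optional[str]:
    """Hypothetical helper: choose the URL to fetch resource metadata from."""
    if status != 401:
        return None  # Only a 401 response triggers discovery.

    # Header names are case-insensitive; default to "" when the header is absent.
    challenge = next(
        (value for name, value in headers.items() if name.lower() == "www-authenticate"),
        "",
    )
    match = re.search(r'\bresource_metadata="([^"]*)"', challenge, re.IGNORECASE)
    if match:
        return match.group(1)

    # Fallback: probe the well-known path on the server's origin.
    parts = urlsplit(server_url)
    return f"{parts.scheme}://{parts.netloc}{WELL_KNOWN}"


server = "https://mcp.example.com/mcp"  # Hypothetical MCP endpoint.
with_header = {"WWW-Authenticate": 'Bearer resource_metadata="https://mcp.example.com/meta"'}

print(locate_metadata(server, 401, with_header))
# https://mcp.example.com/meta
print(locate_metadata(server, 401, {}))
# https://mcp.example.com/.well-known/oauth-protected-resource
```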

This change allows more flexible deployment models without removing existing capabilities.

```mermaid
sequenceDiagram
    participant C as Client
    participant M as MCP Server (Resource Server)
    participant A as Authorization Server

    Note over C: Attempt unauthenticated MCP request
    C->>M: MCP request without token
    M-->>C: HTTP 401 Unauthorized (may include WWW-Authenticate header)

    alt Header includes resource_metadata
        Note over C: Extract resource_metadata URL from header
        C->>M: GET resource_metadata URI
        M-->>C: Resource metadata with authorization server URL
    else No resource_metadata in header
        Note over C: Fall back to metadata probing
        C->>M: GET /.well-known/oauth-protected-resource
        alt Metadata found
            M-->>C: Resource metadata with authorization server URL
        else Metadata not found
            Note over C: Abort or use pre-configured values
        end
    end

    Note over C: Validate RS metadata,<br />build AS metadata URL

    C->>A: GET /.well-known/oauth-authorization-server
    A-->>C: Authorization server metadata

    Note over C,A: OAuth 2.1 authorization flow happens here

    C->>A: Token request
    A-->>C: Access token

    C->>M: MCP request with access token
    M-->>C: MCP response
    Note over C,M: MCP communication continues with valid token
```
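
The diagram's "Validate RS metadata, build AS metadata URL" step could look like the sketch below. It assumes the RFC 9728 check that the returned `resource` value matches the resource the client expected, and the RFC 8414 rule for building the authorization server metadata URL from the issuer. The function name and hosts are hypothetical, and picking the first listed authorization server is an assumption made for brevity.

```python
from urllib.parse import urlsplit

AS_WELL_KNOWN = "/.well-known/oauth-authorization-server"


def as_metadata_url(metadata: dict, expected_resource: str) -> str:
    """Hypothetical helper: validate RS metadata and build the AS metadata URL."""
    # Reject metadata that describes a different resource than expected.
    if metadata.get("resource") != expected_resource:
        raise ValueError("resource value does not match the expected resource")

    servers = metadata.get("authorization_servers") or []
    if not servers:
        raise ValueError("metadata lists no authorization servers")

    # Assumption: use the first authorization server listed.
    issuer = urlsplit(servers[0])
    # Insert the well-known path between the host and the issuer's path.
    path = issuer.path.rstrip("/")
    return f"{issuer.scheme}://{issuer.netloc}{AS_WELL_KNOWN}{path}"


# Hypothetical metadata document.
rs_metadata = {
    "resource": "https://mcp.example.com",
    "authorization_servers": ["https://auth.example.com"],
}
print(as_metadata_url(rs_metadata, "https://mcp.example.com"))
# https://auth.example.com/.well-known/oauth-authorization-server
```

This step is the same whether the metadata was located through the header or through the fallback probe.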

## Backward Compatibility

This proposal is fully backward-compatible.

It retains support for the `WWW-Authenticate` header (already in the spec) and adds a fallback that uses the `.well-known` metadata path, which MCP already defines as a MUST-support location.

Clients that already support metadata probing benefit from improved interoperability. Servers are not required to emit the `WWW-Authenticate` header when doing so is infeasible, but emitting it is still encouraged because it reduces client complexity and enables future extensibility.
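
As a rough illustration of the server side, the sketch below always serves the well-known path and treats the header as a deployment choice. The `handle` function, its `emit_header` flag, and the hosts are hypothetical, and token validation is reduced to a boolean input.

```python
import json

ORIGIN = "https://mcp.example.com"  # Hypothetical MCP server origin.
AUTH_SERVER = "https://auth.example.com"  # Hypothetical authorization server.
WELL_KNOWN = "/.well-known/oauth-protected-resource"


def handle(path: str, has_valid_token: bool, emit_header: bool = True) -> tuple:
    """Hypothetical handler returning (status, headers, body)."""
    if path == WELL_KNOWN:
        # The well-known path is served regardless of the header setting.
        body = json.dumps({"resource": ORIGIN, "authorization_servers": [AUTH_SERVER]})
        return 200, {"Content-Type": "application/json"}, body

    if not has_valid_token:
        headers = {}
        if emit_header:  # SHOULD: on by default, off only where infeasible.
            headers["WWW-Authenticate"] = f'Bearer resource_metadata="{ORIGIN}{WELL_KNOWN}"'
        return 401, headers, ""

    return 200, {}, "ok"  # Placeholder for the real MCP response.


print(handle("/", has_valid_token=False))
print(handle("/", has_valid_token=False, emit_header=False))
print(handle(WELL_KNOWN, has_valid_token=False, emit_header=False))
```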