# SEP-986: Specify Format for Tool Names
Source: https://modelcontextprotocol.io/seps/986-specify-format-for-tool-names

Final

Standards Track

> [!NOTE]
>
> This SEP has reached Final status and is preserved as a historical record of
> the design as accepted. Changes made to the protocol after finalization are
> not reflected here. Refer to the [current
> specification](/specification/latest) and its changelog for authoritative
> requirements.

| Field | Value |
| - | - |
| **SEP** | 986 |
| **Title** | Specify Format for Tool Names |
| **Status** | Final |
| **Type** | Standards Track |
| **Created** | 2025-07-16 |
| **Author(s)** | kentcdodds |
| **Sponsor** | None |
| **PR** | [#986](https://github.com/modelcontextprotocol/modelcontextprotocol/pull/986) |

***

## Abstract

The Model Context Protocol (MCP) currently lacks a standardized format for tool names, which causes inconsistencies and confusion for both implementers and users. This SEP proposes a clear, flexible standard: tool names should be 1–64 characters long, are case-sensitive, and may include alphanumeric characters, underscores (\_), dashes (-), dots (.), and forward slashes (/). The goal is to maximize compatibility, clarity, and interoperability across MCP implementations while accommodating a wide range of naming conventions.

## Motivation

Without a prescribed format for tool names, MCP implementations have adopted a variety of naming conventions, including different separators, casing, and character sets. This inconsistency can lead to confusion, errors in tool invocation, and difficulties in documentation and automation. Standardizing the allowed characters and length will:

* Make tool names predictable and interoperable across clients.
* Allow for hierarchical and namespaced tool names (e.g., using `/` and `.`).
* Support both human-readable and machine-generated names.
* Avoid unnecessary restrictions that could block valid use cases.

## Rationale

Community discussion highlighted the need for flexibility in tool naming. While some conventions (like lower-kebab-case) are common, many tools and clients use uppercase, underscores, dots, and slashes for namespacing or clarity. The proposed pattern—allowing a-z, A-Z, 0-9, \_, -, ., and /—is based on patterns used in major clients (e.g., VS Code, Claude) and aligns with common conventions in programming and APIs. Restricting spaces and commas avoids parsing issues and ambiguity. The length limit (1–64) is generous enough for most use cases but prevents abuse.
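
The parsing concern can be illustrated with a minimal sketch, assuming a client that stores tool names as a comma- or whitespace-separated list. Both that list format and the `parse_tool_list` helper are hypothetical and not defined by MCP; they only show how such delimiters collide with names that contain them.

```python
import re


def parse_tool_list(text: str) -> list[str]:
    """Hypothetical helper: split a list of tool names on commas or whitespace."""
    return [name for name in re.split(r"[,\s]+", text) if name]


# Names without spaces or commas survive a join/split round trip.
conforming = ["getUser", "admin.tools.list"]
print(parse_tool_list(", ".join(conforming)))  # ['getUser', 'admin.tools.list']

# Names containing the delimiters do not: two names come back as four.
nonconforming = ["get user", "list,all"]
print(parse_tool_list(", ".join(nonconforming)))  # ['get', 'user', 'list', 'all']
```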

## Specification

* Tool names SHOULD be between 1 and 64 characters in length (inclusive).
* Tool names are case-sensitive.
* Allowed characters: uppercase and lowercase ASCII letters (A-Z, a-z), digits
  (0-9), underscore (\_), dash (-), dot (.), and forward slash (/).
* Tool names SHOULD NOT contain spaces, commas, or other special characters.
* Tool names SHOULD be unique within their namespace.
* Example valid tool names:
  * `getUser`
  * `user-profile/update`
  * `DATA_EXPORT_v2`
  * `admin.tools.list`
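
The length and character rules above can be sketched as a single regular expression. This is a minimal, non-normative example; the names `TOOL_NAME_PATTERN` and `is_valid_tool_name` are hypothetical and not part of any MCP SDK.

```python
import re

# Hypothetical name. Allowed set: ASCII letters, digits, "_", ".", "/", "-".
# The "-" is placed last in the class so it is literal rather than a range.
TOOL_NAME_PATTERN = re.compile(r"[A-Za-z0-9_./-]{1,64}")


def is_valid_tool_name(name: str) -> bool:
    """Hypothetical helper: True if the whole name matches the length and character rules."""
    return TOOL_NAME_PATTERN.fullmatch(name) is not None


print(is_valid_tool_name("user-profile/update"))  # True
print(is_valid_tool_name("get user"))  # False: contains a space
print(is_valid_tool_name("a" * 65))  # False: longer than 64 characters
```

The sketch spells out the ASCII ranges because Python's `\w` also matches non-ASCII letters in `str` patterns, and it uses `fullmatch` because a pattern anchored with `$` would accept a trailing newline. Uniqueness within a namespace cannot be checked on a single name and needs a lookup against the names already in use.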

## Backwards Compatibility

This change is not backwards compatible for existing tools whose names use disallowed characters or exceed the new length limit. To minimize disruption:

* Existing non-conforming tool names SHOULD be supported as aliases for at least one major version, with a deprecation warning.
* Tool authors SHOULD update their documentation and code to use the new format.
* A migration guide SHOULD be provided to assist implementers in updating their tool names.
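
One way a migration step might derive the alias table is sketched below. The SEP does not prescribe how to rename tools, so the strategy here (replace each run of disallowed characters with an underscore, then truncate to 64 characters) is an assumption, and `suggest_name` and `build_aliases` are hypothetical helpers.

```python
import re

VALID = re.compile(r"[A-Za-z0-9_./-]{1,64}")
DISALLOWED = re.compile(r"[^A-Za-z0-9_./-]+")


def suggest_name(old: str) -> str:
    """Hypothetical helper. Assumed strategy: substitute "_", then truncate."""
    new = DISALLOWED.sub("_", old)[:64]
    if not new:
        raise ValueError("cannot derive a name from an empty string")
    return new


def build_aliases(names: list[str]) -> dict[str, str]:
    """Hypothetical helper: map each non-conforming name to a unique conforming one."""
    taken = {name for name in names if VALID.fullmatch(name)}
    aliases: dict[str, str] = {}
    for old in names:
        if VALID.fullmatch(old):
            continue  # Already conforming, so no alias is needed.
        new = suggest_name(old)
        if new in taken:
            # Distinct old names can map to the same suggestion.
            raise ValueError(f"{old!r} -> {new!r} collides with another tool name")
        taken.add(new)
        aliases[old] = new
    return aliases


print(build_aliases(["getUser", "export data", "list,all"]))
# {'export data': 'export_data', 'list,all': 'list_all'}
```

Because substitution and truncation both lose information, the sketch raises on a collision instead of guessing, leaving the choice of name to the tool author.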

## Reference Implementation

A reference implementation can be provided by updating the MCP core library to enforce the tool name validation rules at registration time. Existing tools can be renamed to conforming names while keeping their old names as aliases, with a warning when a deprecated name is used. Example code and migration scripts can be included in the MCP repository.
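
A minimal sketch of registration-time validation follows, assuming a single namespace and plain callables as tool handlers. `ToolRegistry` and its methods are hypothetical and do not reflect the API of any MCP library. Rejecting a non-conforming name outright is also an assumption: the SEP phrases most of its rules as SHOULD, so an implementation could log a warning instead.

```python
import re
import warnings
from collections.abc import Callable, Iterable
from typing import Any

TOOL_NAME_PATTERN = re.compile(r"[A-Za-z0-9_./-]{1,64}")


class ToolRegistry:
    """Hypothetical registry covering one namespace."""

    def __init__(self) -> None:
        self._tools: dict[str, Callable[..., Any]] = {}
        self._aliases: dict[str, str] = {}  # deprecated name -> current name

    def register(
        self, name: str, handler: Callable[..., Any], aliases: Iterable[str] = ()
    ) -> None:
        # Assumption: reject rather than warn. Aliases are exempt from the format check.
        if not TOOL_NAME_PATTERN.fullmatch(name):
            raise ValueError(f"non-conforming tool name: {name!r}")
        keys = (name, *aliases)
        if len(set(keys)) != len(keys):
            raise ValueError("name and aliases must be distinct")
        for key in keys:
            # Dict lookups on str keys are case-sensitive, matching the SEP.
            if key in self._tools or key in self._aliases:
                raise ValueError(f"name already in use: {key!r}")
        self._tools[name] = handler
        for alias in keys[1:]:
            self._aliases[alias] = name

    def resolve(self, name: str) -> Callable[..., Any]:
        """Return the handler, warning if a deprecated alias was used."""
        if name in self._aliases:
            current = self._aliases[name]
            warnings.warn(
                f"tool name {name!r} is deprecated; use {current!r}",
                DeprecationWarning,
                stacklevel=2,
            )
            name = current
        return self._tools[name]  # Raises KeyError for unknown names.


registry = ToolRegistry()
registry.register("getUser", lambda user_id: {"id": user_id}, aliases=["get user"])
print(registry.resolve("getUser")(7))  # {'id': 7}
```

All checks run before either table is modified, so a failed registration leaves the registry unchanged.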

## Security Implications

None. Standardizing the tool name format does not introduce new security risks.