# SEP-990: Enable enterprise IdP policy controls during MCP OAuth flows
Source: https://modelcontextprotocol.io/seps/990-enable-enterprise-idp-policy-controls-during-mcp-o

> [!NOTE]
>
> This SEP has reached Final status and is preserved as a historical record of
> the design as accepted. Changes made to the protocol after finalization are
> not reflected here. Refer to the [current
> specification](/specification/latest) and its changelog for authoritative
> requirements.

| Field | Value |
| - | - |
| **SEP** | 990 |
| **Title** | Enable enterprise IdP policy controls during MCP OAuth flows |
| **Status** | Final |
| **Type** | Standards Track |
| **Created** | 2025-06-04 |
| **Author(s)** | Aaron Parecki ([@aaronpk](https://github.com/aaronpk)) |
| **Sponsor** | None |
| **PR** | [#646](https://github.com/modelcontextprotocol/modelcontextprotocol/pull/646) |

***

## Abstract

This extension enables secure, interoperable authorization of MCP clients in corporate environments by building on the organization's existing enterprise identity provider (IdP).

* For end users, it removes the need to manually connect and authorize the MCP client to each individual service within the organization.
* For enterprise admins, it provides visibility into and control over which MCP servers can be used within the organization.
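To make the admin control concrete, here is a minimal sketch of the kind of decision an IdP could make before authorizing a client. This SEP does not define a policy format, so the `Rule` shape, the `evaluate_policy` helper, and all group names, client IDs, scopes, and URLs are hypothetical.

```python
from dataclasses import dataclass


@dataclass(frozen=True)
class Rule:
    """Hypothetical admin-managed rule; the SEP defines no policy format."""

    group: str         # directory group the user must belong to
    client_id: str     # MCP client the rule applies to
    resource: str      # MCP server the client may reach
    scopes: frozenset  # maximum scopes this rule grants


# Hypothetical policy: engineers may use one client against one MCP server.
POLICY = [
    Rule(
        group="engineering",
        client_id="example-mcp-client",
        resource="https://mcp.example.com/",
        scopes=frozenset({"tickets.read", "tickets.write"}),
    ),
]


def evaluate_policy(groups, client_id, resource, requested_scopes):
    """Return the scopes to grant; an empty set means the request is denied."""
    allowed = set()
    for rule in POLICY:
        if (
            rule.group in groups
            and rule.client_id == client_id
            and rule.resource == resource
        ):
            allowed |= rule.scopes
    # Grant only scopes that were both requested and allowed by a matching rule.
    return set(requested_scopes) & allowed
```

The sketch denies by default: an MCP server that no rule mentions cannot be reached through this flow.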

## How Has This Been Tested?

We have an [end-to-end implementation](https://github.com/oktadev/okta-cross-app-access-mcp) of this flow, and MCP implementations are in progress with some partners.

## Breaking Changes

This extension augments the existing OAuth profile rather than replacing it: it provides an alternative flow for deployments that use an enterprise IdP. MCP clients can opt in to this profile when necessary.
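One way a client might implement the opt-in is sketched below. The `enterprise_mode` flag and the `choose_flow` helper are hypothetical. An authorization server advertises support in its RFC 8414 metadata by listing the ID-JAG grant profile in `authorization_grant_profiles_supported` and the JWT bearer grant in `grant_types_supported`.

```python
from enum import Enum

# Grant type URN registered by RFC 7523.
JWT_BEARER = "urn:ietf:params:oauth:grant-type:jwt-bearer"
ID_JAG_PROFILE = "urn:ietf:params:oauth:grant-profile:id-jag"


class AuthFlow(Enum):
    ENTERPRISE = "enterprise-idp"  # authorize through the enterprise IdP
    STANDARD = "standard-oauth"    # existing MCP OAuth profile


def choose_flow(enterprise_mode, id_token, server_metadata):
    """Pick a flow before any token request is sent (hypothetical helper)."""
    # RFC 8414 default when the server omits grant_types_supported.
    grants = server_metadata.get(
        "grant_types_supported", ["authorization_code", "implicit"]
    )
    profiles = server_metadata.get("authorization_grant_profiles_supported", [])
    # Support is advertised by the ID-JAG profile and the JWT bearer grant.
    supported = ID_JAG_PROFILE in profiles and JWT_BEARER in grants
    if enterprise_mode and id_token and supported:
        return AuthFlow.ENTERPRISE
    return AuthFlow.STANDARD
```

The choice is made up front on purpose. A client that retried with the standard flow after the IdP denied a request would be working around the policy the admin configured.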

## Additional Context

For more background on this problem, see my blog post:

[Enterprise-Ready MCP](https://aaronparecki.com/2025/05/12/27/enterprise-ready-mcp)

I also presented this at the MCP Dev Summit in May.

A high-level overview of the flow is below, where ID-JAG stands for Identity Assertion JWT Authorization Grant:

```mermaid
sequenceDiagram
    participant UA as Browser
    participant C as MCP Client
    participant MAS as MCP Authorization Server
    participant MRS as MCP Resource Server
    participant IdP as Identity Provider

    rect rgb(255,255,225)
    C-->>UA: Redirect to IdP
    UA->>+IdP: Redirect to IdP
    Note over IdP: User Logs In
    IdP-->>-UA: IdP Authorization Code
    UA->>C: IdP Authorization Code
    C->>+IdP: Token Request with IdP Authorization Code
    IdP-->-C: ID Token
    end

    note over C: User is logged<br>in to MCP Client.<br>Client stores ID Token.

    C->+IdP: Exchange ID Token for ID-JAG
    note over IdP: Evaluate Policy
    IdP-->-C: Responds with ID-JAG
    C->+MAS: Token Request with ID-JAG
    note over MAS: Validate ID-JAG
    MAS-->-C: MCP Access Token

    loop
    C->>+MRS: Call MCP API with Access Token
    MRS-->>-C: MCP Response with Data
    end
```
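The steps after login can be sketched as two token requests from the client and a claim check at the MCP Authorization Server. This is a minimal sketch assuming the ID Token exchange uses OAuth 2.0 Token Exchange (RFC 8693), the ID-JAG is presented with the JWT bearer grant (RFC 7523), and the ID-JAG token type and claims follow the IETF ID-JAG draft. All URLs, client IDs, and helper names are hypothetical; client authentication and JWT signature verification are left out.

```python
import json
from urllib.parse import urlencode
from urllib.request import Request, urlopen

# Hypothetical endpoints and identifiers.
IDP_ISSUER = "https://idp.example.com"
IDP_TOKEN_URL = IDP_ISSUER + "/token"
MAS_ISSUER = "https://auth.mcp.example.com"
MAS_TOKEN_URL = MAS_ISSUER + "/token"
MCP_RESOURCE = "https://mcp.example.com/"
CLIENT_ID_AT_IDP = "client-at-idp"
CLIENT_ID_AT_MAS = "client-at-mas"


def post_form(url, fields):
    """POST a form-encoded body and return the decoded JSON response."""
    request = Request(
        url,
        data=urlencode(fields).encode("ascii"),
        headers={"Content-Type": "application/x-www-form-urlencoded"},
    )
    with urlopen(request, timeout=10) as response:
        return json.load(response)


def get_mcp_access_token(id_token, post=post_form):
    """Client side: ID Token to ID-JAG to MCP access token."""
    # Step 1: token exchange at the IdP, which evaluates policy here.
    exchange = post(IDP_TOKEN_URL, {
        "grant_type": "urn:ietf:params:oauth:grant-type:token-exchange",
        # Assumption: token type URN taken from the ID-JAG draft.
        "requested_token_type": "urn:ietf:params:oauth:token-type:id-jag",
        "subject_token": id_token,
        "subject_token_type": "urn:ietf:params:oauth:token-type:id_token",
        "audience": MAS_ISSUER,
        "resource": MCP_RESOURCE,
        "client_id": CLIENT_ID_AT_IDP,  # client authentication omitted
    })
    # RFC 8693 returns the issued token in "access_token" whatever its type.
    id_jag = exchange["access_token"]

    # Step 2: present the ID-JAG to the MCP Authorization Server.
    token = post(MAS_TOKEN_URL, {
        "grant_type": "urn:ietf:params:oauth:grant-type:jwt-bearer",
        "assertion": id_jag,
        "client_id": CLIENT_ID_AT_MAS,  # client authentication omitted
    })
    return token["access_token"]


def id_jag_claims_ok(claims, client_id, now):
    """Server side: check claims only. Verify the signature before calling."""
    audience = claims.get("aud")
    # A JWT "aud" claim may be a single string or a list of strings.
    audiences = audience if isinstance(audience, list) else [audience]
    return (
        claims.get("iss") == IDP_ISSUER            # issued by the trusted IdP
        and MAS_ISSUER in audiences                # intended for this server
        and claims.get("client_id") == client_id   # bound to the caller
        and bool(claims.get("sub"))                # identifies a user
        and claims.get("exp", 0) > now             # not expired
    )
```

Neither request involves a browser redirect, which is why the user does not have to authorize each MCP server separately. The ID-JAG goes only to the MCP Authorization Server; the MCP Resource Server sees only the resulting access token.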

> [!IMPORTANT]
>
> **State:** Ready to Review