# SEP-991: Enable URL-based Client Registration using OAuth Client ID Metadata Documents
Source: https://modelcontextprotocol.io/seps/991-enable-url-based-client-registration-using-oauth-c

Final

Standards Track

> [!NOTE]
>
> This SEP has reached Final status and is preserved as a historical record of
> the design as accepted. Changes made to the protocol after finalization are
> not reflected here. Refer to the [current
> specification](/specification/latest) and its changelog for authoritative
> requirements.

| Field | Value |
| - | - |
| **SEP** | 991 |
| **Title** | Enable URL-based Client Registration using OAuth Client ID Metadata Documents |
| **Status** | Final |
| **Type** | Standards Track |
| **Created** | 2025-07-07 |
| **Author(s)** | Paul Carleton ([@pcarleton](https://github.com/pcarleton)), Aaron Parecki ([@aaronpk](https://github.com/aaronpk)) |
| **Sponsor** | None |
| **PR** | [#991](https://github.com/modelcontextprotocol/modelcontextprotocol/pull/991) |

***

## Abstract

This SEP proposes adopting OAuth Client ID Metadata Documents, specified in [draft-parecki-oauth-client-id-metadata-document-03](https://datatracker.ietf.org/doc/draft-parecki-oauth-client-id-metadata-document/), as an additional client registration mechanism for the Model Context Protocol (MCP). With this approach, an OAuth client uses an HTTPS URL as its client identifier, and that URL points to a JSON document containing the client's metadata. This addresses the common MCP scenario where servers and clients have no pre-existing relationship: servers can trust clients without pre-coordination while keeping full control over access policies.

## Motivation

The Model Context Protocol currently supports two client registration approaches:

1. **Pre-registration**: Requires either client developers or users to manually register clients with each server
2. **Dynamic Client Registration (DCR)**: Allows just-in-time registration by sending client metadata to a registration endpoint on the authorization server

Both approaches have significant limitations for MCP's use case, where clients frequently need to connect to servers they've never encountered before:

* Pre-registration by developers is impractical as servers may not exist when clients ship
* Pre-registration by users creates poor UX requiring manual credential management
* DCR requires servers to manage unbounded databases, handle expiration, and trust self-asserted metadata

### The Target Use Case: No Pre-existing Relationship

This proposal specifically targets the common MCP scenario where:

* A user wants to connect a client to a server they've discovered
* The client developer has never heard of this server
* The server operator has never heard of this client
* Both parties need to establish trust without prior coordination

For scenarios with pre-existing relationships, pre-registration remains the optimal solution. However, MCP's value comes from its ability to connect arbitrary clients and servers, making the "no pre-existing relationship" case critical to address.

Relatedly, there are many more MCP servers than there are clients (similar to how there are many more web browsers than API's). A common scenario is an MCP server developer wanting to restrict usage to a set of clients they trust.

### Key Innovation: Server-Controlled Trust Without Pre-Coordination

Client ID Metadata Documents enable a unique trust model where:

1. **Servers can trust clients they've never seen before** based on:
   * The HTTPS domain hosting the metadata
   * The metadata content itself
   * Domain reputation and security policies

2. **Servers maintain full control** through flexible policies:
   * **Open Servers**: Can accept any HTTPS client_id, enabling maximum interoperability
   * **Protected Servers**: Can restrict to trusted domains or specific clients

3. **No client pre-coordination required**:
   * Clients don't need to know about servers in advance
   * Clients just need to host their metadata document
   * Trust flows from the client's domain, not prior registration
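
The open and protected policies above can be sketched as a single check on the `client_id` URL. The `TrustPolicy` class and its fields are hypothetical names for illustration, and exact hostname matching is an assumption; this SEP leaves the policy format to each server.

```python
from dataclasses import dataclass
from urllib.parse import urlsplit


@dataclass(frozen=True)
class TrustPolicy:
    """Hypothetical policy object; not defined by the SEP."""

    open_access: bool = False
    trusted_domains: frozenset = frozenset()
    trusted_clients: frozenset = frozenset()

    def allows(self, client_id: str) -> bool:
        url = urlsplit(client_id)
        # Every policy requires an HTTPS client_id with a host.
        if url.scheme != "https" or not url.hostname:
            return False
        # Open server: any HTTPS client_id is accepted.
        if self.open_access:
            return True
        # Protected server: accept a specific client URL...
        if client_id in self.trusted_clients:
            return True
        # ...or any client on a trusted domain (assumption: exact host match).
        return url.hostname in self.trusted_domains


open_server = TrustPolicy(open_access=True)
protected_server = TrustPolicy(trusted_domains=frozenset({"app.example.com"}))
```

Comparing the parsed hostname, rather than a prefix of the raw URL, keeps lookalikes such as `https://app.example.com.evil.test/` from passing as a trusted domain.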

## Specification Changes

The specification will add Client ID Metadata Documents as a SHOULD and change DCR to a MAY, because we think Client ID Metadata Documents are a better default option for this scenario.

We will rely primarily on the text of the linked draft and avoid repeating most of it. Below is a short version of what we'll need to specify.

```mermaid theme={null}
  sequenceDiagram
      participant User
      participant Client as MCP Client
      participant Server as Authorization Server
      participant Metadata as Metadata Endpoint<br/>(Client's HTTPS URL)
      participant Resource as MCP Server

      Note over Client,Metadata: Client hosts metadata at<br/>https://app.example.com/oauth/metadata.json

      User->>Client: Initiates connection to MCP Server
      Client->>Server: Authorization Request<br/>client_id=https://app.example.com/oauth/metadata.json<br/>redirect_uri=http://localhost:3000/callback

      Note over Server: Authenticates user


      Note over Server: Detects URL-formatted client_id

      Server->>Metadata: GET https://app.example.com/oauth/metadata.json
      Metadata-->>Server: JSON Metadata Document<br/>{client_id, client_name, redirect_uris, ...}

      Note over Server: Validates:<br/>1. client_id matches URL<br/>2. redirect_uri in allowed list<br/>3. Document structure valid<br/>4. Domain allowed via trust policy

      alt Validation Success
          Server->>User: Display consent page with client_name
          User->>Server: Approves access
          Server->>Client: Authorization code via redirect_uri
          Client->>Server: Exchange code for token<br/>client_id=https://app.example.com/oauth/metadata.json
          Server-->>Client: Access token
          Client->>Resource: MCP requests with access token
          Resource-->>Client: MCP responses
      else Validation Failure
          Server->>User: Error response<br/>error=invalid_client or invalid_request
      end

      Note over Server: Cache metadata for future requests<br/>(respecting HTTP cache headers)
```
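
As a minimal sketch of the client's two messages in this diagram, the code below builds the authorization request and the token request, both carrying the metadata URL as `client_id`. The function names are hypothetical, the PKCE (`S256`) and `state` parameters come from standard OAuth 2.1 practice rather than the diagram, and other parameters such as `scope` and `resource` are omitted.

```python
import base64
import hashlib
import secrets
from urllib.parse import urlencode

# Values taken from the diagram.
CLIENT_ID = "https://app.example.com/oauth/metadata.json"
REDIRECT_URI = "http://localhost:3000/callback"


def build_authorization_request(authorization_endpoint: str) -> tuple[str, str, str]:
    """Hypothetical helper: return (url, code_verifier, state)."""
    # PKCE: send the SHA-256 challenge now, keep the verifier for the token request.
    verifier = secrets.token_urlsafe(32)
    digest = hashlib.sha256(verifier.encode("ascii")).digest()
    challenge = base64.urlsafe_b64encode(digest).rstrip(b"=").decode("ascii")
    state = secrets.token_urlsafe(16)
    query = urlencode({
        "response_type": "code",
        "client_id": CLIENT_ID,  # the URL is percent-encoded like any other value
        "redirect_uri": REDIRECT_URI,
        "state": state,
        "code_challenge": challenge,
        "code_challenge_method": "S256",
    })
    # Assumption: the endpoint URL has no query string of its own.
    return f"{authorization_endpoint}?{query}", verifier, state


def build_token_request(code: str, verifier: str) -> dict:
    """Hypothetical helper: form fields for the code-for-token exchange."""
    return {
        "grant_type": "authorization_code",
        "code": code,
        "client_id": CLIENT_ID,
        "redirect_uri": REDIRECT_URI,
        "code_verifier": verifier,
    }
```

No registration call precedes these requests; the only change from an ordinary authorization code flow is the value of `client_id`.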

### Client Requirements

* Clients MUST host their metadata document at an HTTPS URL, following the requirements of the referenced draft
* The `client_id` URL MUST use the "https" scheme and contain a path component
* Metadata documents MUST be valid JSON and include at minimum:
  * `client_id`: matching the document URL exactly
  * `client_name`: human-readable name for authorization prompts
  * `redirect_uris`: array of allowed redirect URIs
  * `token_endpoint_auth_method`: "none" for public clients
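
A client could enforce these requirements when generating the file it publishes. In this sketch, `build_client_metadata` is a hypothetical helper, and treating a bare `/` as "no path component" is an assumption.

```python
import json
from urllib.parse import urlsplit


def build_client_metadata(client_id: str, client_name: str, redirect_uris: list[str]) -> str:
    """Hypothetical helper: return the minimal JSON document for a public client."""
    url = urlsplit(client_id)
    if url.scheme != "https" or not url.hostname:
        raise ValueError("client_id must be an https URL")
    # Assumption: an empty path or a bare "/" does not count as a path component.
    if url.path in ("", "/"):
        raise ValueError("client_id must contain a path component")
    if not redirect_uris:
        raise ValueError("at least one redirect URI is required")
    return json.dumps(
        {
            "client_id": client_id,  # must equal the URL that serves this file
            "client_name": client_name,
            "redirect_uris": redirect_uris,
            "token_endpoint_auth_method": "none",
        },
        indent=2,
    )


document = build_client_metadata(
    "https://app.example.com/oauth/client-metadata.json",
    "Example MCP Client",
    ["http://127.0.0.1:3000/callback"],
)
```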

Note that a client can use `private_key_jwt` as its `token_endpoint_auth_method`, since the client metadata can provide the public key information needed to verify the JWT.
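
One way to publish that key information is the `jwks_uri` field from RFC 7591. The sketch below converts a public-client document to this form; the `with_private_key_jwt` helper and the JWKS URL are hypothetical.

```python
from urllib.parse import urlsplit


def with_private_key_jwt(metadata: dict, jwks_uri: str) -> dict:
    """Hypothetical helper: return a copy of metadata that uses private_key_jwt."""
    # Assumption: only accept keys served over HTTPS.
    if urlsplit(jwks_uri).scheme != "https":
        raise ValueError("jwks_uri must use https")
    # RFC 7591 forbids including both "jwks" and "jwks_uri", so drop any inline keys.
    updated = {key: value for key, value in metadata.items() if key != "jwks"}
    updated["token_endpoint_auth_method"] = "private_key_jwt"
    updated["jwks_uri"] = jwks_uri
    return updated


public_client = {
    "client_id": "https://app.example.com/oauth/client-metadata.json",
    "client_name": "Example MCP Client",
    "redirect_uris": ["http://127.0.0.1:3000/callback"],
    "token_endpoint_auth_method": "none",
}
keyed_client = with_private_key_jwt(
    public_client,
    "https://app.example.com/oauth/jwks.json",  # hypothetical URL
)
```

Only public keys are published, so the document itself still contains no secrets.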

### Server Requirements

* Servers SHOULD fetch the metadata document when they encounter a URL-formatted `client_id`
* Servers MUST validate that the fetched document contains a matching `client_id`
* Servers SHOULD cache metadata, respecting HTTP cache headers (a maximum of 24 hours is recommended)
* Servers MUST validate that redirect URIs match those in the metadata document
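
The validation and caching rules above might look like the following sketch. Both function names are hypothetical, the five-minute fallback lifetime is an assumption, redirect URIs are compared as exact strings, and only a subset of `Cache-Control` is parsed.

```python
import json

MAX_CACHE_SECONDS = 24 * 60 * 60  # recommended ceiling from this SEP
DEFAULT_CACHE_SECONDS = 300  # assumption: used when no max-age is present


def validate_metadata(client_id: str, redirect_uri: str, body: str) -> dict:
    """Hypothetical helper: parse the fetched document and apply the MUST checks."""
    metadata = json.loads(body)
    if not isinstance(metadata, dict):
        raise ValueError("metadata must be a JSON object")
    if metadata.get("client_id") != client_id:
        raise ValueError("client_id does not match the document URL")
    redirect_uris = metadata.get("redirect_uris")
    # Require a list: `in` on a string would be a substring test, not an exact match.
    if not isinstance(redirect_uris, list) or redirect_uri not in redirect_uris:
        raise ValueError("redirect_uri is not listed in the metadata")
    return metadata


def cache_seconds(cache_control: str) -> int:
    """Hypothetical helper: derive a cache lifetime from a Cache-Control value."""
    directives = [part.strip().lower() for part in cache_control.split(",")]
    # Simplification: treat no-cache like no-store and skip caching entirely.
    if "no-store" in directives or "no-cache" in directives:
        return 0
    for directive in directives:
        name, _, value = directive.partition("=")
        if name == "max-age" and value.isdigit():
            return min(int(value), MAX_CACHE_SECONDS)
    return DEFAULT_CACHE_SECONDS
```

Capping the lifetime bounds how long a server keeps honoring a redirect URI after the client removes it from the document.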

### Discovery

* Servers advertise support via OAuth metadata: `client_id_metadata_document_supported: true`
* Clients detect support and can fall back to DCR or pre-registration if it is unavailable
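
A client's choice of registration method could be sketched as follows. The function name and return labels are hypothetical, `registration_endpoint` is the RFC 8414 field that advertises DCR, and the order of preference is an assumption based on pre-registration being optimal where a relationship already exists.

```python
from typing import Optional


def choose_registration(
    server_metadata: dict,
    metadata_url: Optional[str] = None,
    preregistered_id: Optional[str] = None,
) -> str:
    """Hypothetical helper: pick a registration method for this server."""
    # Assumption: reuse an existing registration when there is one.
    if preregistered_id:
        return "pre-registration"
    supported = server_metadata.get("client_id_metadata_document_supported") is True
    # Both sides must opt in: the server advertises support, the client hosts a document.
    if supported and metadata_url:
        return "client-id-metadata-document"
    if server_metadata.get("registration_endpoint"):
        return "dcr"
    raise LookupError("no automatic method available; ask the user to pre-register")
```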

Example client metadata document:

```json theme={null}
{
  "client_id": "https://app.example.com/oauth/client-metadata.json",
  "client_name": "Example MCP Client",
  "client_uri": "https://app.example.com",
  "logo_uri": "https://app.example.com/logo.png",
  "redirect_uris": [
    "http://127.0.0.1:3000/callback",
    "http://localhost:3000/callback"
  ],
  "grant_types": ["authorization_code"],
  "response_types": ["code"],
  "token_endpoint_auth_method": "none"
}
```

### Integration with Existing MCP Auth

This proposal adds Client ID Metadata Documents as a third registration option alongside pre-registration and DCR. Servers MAY support any combination of these approaches:

* Pre-registration remains unchanged
* The DCR mechanism remains unchanged (only its requirement level changes, to MAY)
* Client ID Metadata Documents are detected by a URL-formatted `client_id`, and server support is advertised in OAuth metadata
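
On the server side, the three options can share one lookup path. In this sketch, `resolve_client`, `stored_clients`, and `fetch_metadata` are hypothetical, and checking stored records before fetching is an assumption rather than a requirement of this SEP.

```python
from typing import Callable
from urllib.parse import urlsplit


def resolve_client(
    client_id: str,
    stored_clients: dict,
    fetch_metadata: Callable[[str], dict],
    metadata_documents_enabled: bool = True,
) -> dict:
    """Hypothetical helper: map a client_id to its metadata."""
    # Pre-registered and DCR clients both have a stored record.
    if client_id in stored_clients:
        return stored_clients[client_id]
    url = urlsplit(client_id)
    # Assumption: "URL-formatted" means https, a host, and a non-root path.
    is_url = url.scheme == "https" and bool(url.hostname) and url.path not in ("", "/")
    if metadata_documents_enabled and is_url:
        # fetch_metadata is assumed to fetch, validate, and cache the document.
        return fetch_metadata(client_id)
    raise LookupError("invalid_client")
```

Existing clients never reach the fetch branch, which is why adding the third option leaves the other two untouched.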

## Rationale

### Why This Solves the "No Pre-existing Relationship" Problem

Unlike pre-registration, which requires coordination, or DCR, which requires servers to manage a registration database, Client ID Metadata Documents provide:

1. **Verifiable Identity**: The HTTPS URL serves as both identifier and trust anchor
2. **No Coordination Needed**: Clients publish metadata, servers consume it
3. **Flexible Trust Policies**: Servers decide their own trust criteria without requiring client changes
4. **Stable Identifiers**: Unlike DCR's ephemeral IDs, URLs are stable and auditable

### Redirect URI Attestation

A key benefit of Client ID Metadata Documents is attestation of redirect URIs:

1. **The metadata document cryptographically binds redirect URIs to the client identity** via HTTPS
2. **Servers can trust that redirect URIs in the metadata are controlled by the client** - not attacker-supplied
3. **This prevents redirect URI manipulation attacks** common with self-asserted registration

### Risks of this approach

#### Risk: Localhost URL Impersonation

A limitation of Client ID Metadata Documents is that they cannot prevent localhost URL impersonation on their own. An attacker running code on the user's machine can claim to be any client that uses a localhost redirect URI by:

1. Providing the legitimate client's metadata URL as their client_id
2. Binding to the same localhost port the legitimate client uses
3. Intercepting the authorization code when the user approves

This attack is concerning because the server sees the correct metadata
document and the user sees the correct client name, making detection
difficult.

Platform-specific attestations (iOS DeviceCheck, Android
Play Integrity) could address this, but they're not universally available. In this
approach, the developer runs a backend service that consumes the DeviceCheck / Play Integrity
signatures and returns a JWT that the client presents at the token endpoint when its `token_endpoint_auth_method` is `private_key_jwt`.

A similar approach raises the cost of the attack without requiring platform-specific attestations:
it uses JWKS and short-lived JWTs signed by a server-side component hosted by the client developer. This component could attest to the client's identity through other mechanisms, such as the client's standard login flow. Short-lived JWTs reduce the risk of credential compromise and replay but do not eliminate it
entirely, since an attacker could still proxy requests to the legitimate
client's signing endpoint.
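
A minimal sketch of such a signing component is below, using the client assertion claims from RFC 7523. The function names, the 60-second lifetime, and the choice of `RS256` are assumptions, and `sign` is a hypothetical callable backed by the private key whose public half appears in the client's JWKS.

```python
import base64
import json
import secrets
import time
from typing import Callable


def b64url(data: bytes) -> str:
    """Base64url without padding, as JWTs require."""
    return base64.urlsafe_b64encode(data).rstrip(b"=").decode("ascii")


def issue_client_assertion(
    client_id: str,
    audience: str,
    key_id: str,
    sign: Callable[[bytes], bytes],  # hypothetical: returns an RS256 signature
    lifetime_seconds: int = 60,  # assumption: short lifetime limits replay
) -> str:
    """Hypothetical helper: call only after the caller passes attestation or login."""
    now = int(time.time())
    header = {"alg": "RS256", "typ": "JWT", "kid": key_id}
    claims = {
        "iss": client_id,  # issuer and subject are both the client_id URL
        "sub": client_id,
        "aud": audience,  # identifies the authorization server
        "iat": now,
        "exp": now + lifetime_seconds,
        "jti": secrets.token_urlsafe(16),  # lets the server reject reuse
    }
    signing_input = ".".join(
        b64url(json.dumps(part).encode("utf-8")) for part in (header, claims)
    )
    return f"{signing_input}.{b64url(sign(signing_input.encode('ascii')))}"


def assertion_fields(assertion: str) -> dict:
    """Form fields the client adds to its token request."""
    return {
        "client_assertion_type": "urn:ietf:params:oauth:client-assertion-type:jwt-bearer",
        "client_assertion": assertion,
    }
```

The private key stays on the developer's backend, so the strength of this scheme depends on how well that backend verifies its caller.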

Fully mitigating this risk is outside the scope of this proposal. This
proposal has the same risks as DCR does in a localhost redirect scenario.

Servers SHOULD display additional warnings for localhost-only clients.
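
One way to decide when to show that warning is sketched below. The helper names are hypothetical, and defining "localhost-only" as every redirect URI pointing at a loopback host is an assumption.

```python
import ipaddress
from urllib.parse import urlsplit


def is_loopback(uri: str) -> bool:
    """Hypothetical helper: True if the URI's host is the local machine."""
    host = urlsplit(uri).hostname or ""
    if host == "localhost" or host.endswith(".localhost"):
        return True
    try:
        # Covers 127.0.0.0/8 and ::1.
        return ipaddress.ip_address(host).is_loopback
    except ValueError:
        return False  # an ordinary DNS name


def is_localhost_only(metadata: dict) -> bool:
    """Assumption: localhost-only means all redirect URIs are loopback."""
    redirect_uris = metadata.get("redirect_uris", [])
    return bool(redirect_uris) and all(is_loopback(uri) for uri in redirect_uris)
```

A client that lists both HTTPS and loopback redirect URIs is still exposed whenever the loopback one is requested, so a server may also want to call `is_loopback` on the `redirect_uri` of the current request.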

#### Risk: Server-Side Request Forgery (SSRF)

The authorization server takes a URL as input from an unknown client and then fetches that URL. A malicious client could use this to make the authorization server send non-metadata requests on the attacker's behalf, for example by supplying the URL of a private administration endpoint that the authorization server can reach.

This can be prevented by validating the URLs, and the IP addresses those URLs resolve to, before initiating a fetch request.
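
A minimal sketch of that pre-fetch check follows. The function names and the injectable `resolver` are hypothetical, and rejecting every address that is not globally routable is an assumed policy.

```python
import ipaddress
import socket
from urllib.parse import urlsplit


def resolve(host: str, port: int) -> list[str]:
    """Return every IP address the host currently resolves to."""
    infos = socket.getaddrinfo(host, port, type=socket.SOCK_STREAM)
    return [info[4][0] for info in infos]


def safe_fetch_targets(url: str, resolver=resolve) -> list[str]:
    """Hypothetical helper: return vetted IPs for url, or raise ValueError."""
    parts = urlsplit(url)
    if parts.scheme != "https" or not parts.hostname:
        raise ValueError("metadata URL must be https")
    addresses = resolver(parts.hostname, parts.port or 443)
    if not addresses:
        raise ValueError("host did not resolve")
    for address in addresses:
        ip = ipaddress.ip_address(address)
        # Unwrap IPv4-mapped IPv6 addresses such as ::ffff:10.0.0.1.
        mapped = getattr(ip, "ipv4_mapped", None)
        if mapped is not None:
            ip = mapped
        # Assumed policy: reject private, loopback, link-local, and multicast targets.
        if not ip.is_global or ip.is_multicast:
            raise ValueError(f"refusing to fetch from {address}")
    return addresses
```

The function returns the vetted addresses so the caller can connect to one of them directly. Resolving the name a second time at connection time would let an attacker change the DNS answer between the check and the fetch, and any HTTP redirect needs the same check.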

#### Risk: Distributed Denial of Service (DDoS)

Similarly, an attacker could try to leverage a pool of authorization servers to perform a denial of service attack on a non-MCP server.

The fetch request provides no amplification (the bandwidth the client spends making the request roughly equals the bandwidth of the request sent to the target server), and each authorization server can aggressively cache the results of these metadata fetches, so this is unlikely to be an attractive DDoS vector.
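
To illustrate the caching argument, the sketch below collapses repeated lookups of one URL into a single outbound fetch. `MetadataCache` is hypothetical, and the fixed one-hour lifetime and unbounded in-memory dictionary are simplifying assumptions.

```python
import time
from typing import Callable


class MetadataCache:
    """Hypothetical cache: at most one successful fetch per URL per lifetime."""

    def __init__(
        self,
        fetch: Callable[[str], dict],
        ttl_seconds: float = 3600,  # assumption: fixed lifetime
        clock: Callable[[], float] = time.monotonic,
    ) -> None:
        self._fetch = fetch
        self._ttl = ttl_seconds
        self._clock = clock
        self._entries: dict = {}  # url -> (expires_at, metadata)

    def get(self, url: str) -> dict:
        now = self._clock()
        entry = self._entries.get(url)
        if entry is not None and entry[0] > now:
            return entry[1]  # cache hit: no outbound request
        # If fetch raises, nothing is stored, so failures are not cached.
        metadata = self._fetch(url)
        self._entries[url] = (now + self._ttl, metadata)
        return metadata
```

Because entries are keyed by URL, an attacker who varies the path or targets URLs that return errors bypasses the cache, so caching works best alongside rate limiting on outbound fetches.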

#### Risk: Maturity of referenced specification

The specification for Client ID Metadata Documents is still a draft. It has been implemented by Bluesky, but it has not been ratified or widely adopted elsewhere, and it may evolve over time. Our intention is to evolve and align with subsequent drafts and any final standard while minimizing disruption and breakage for existing implementations.

This approach carries the risk that implementation challenges or flaws in the protocol have not surfaced yet. However, even though DCR has been ratified, developers face a number of implementation challenges when trying to use it in an open ecosystem like MCP. Those challenges are the motivation behind this proposal.

#### Risk: Client implementation burden, especially local clients

This specification requires an additional piece of infrastructure for clients, since they need to host a metadata file at an HTTPS URL. Without this specification, a client could be purely a desktop application, for example.

The burden of hosting this endpoint is expected to be low: hosting a static JSON file is straightforward, and most known clients already have a webpage that advertises the client or provides download links.

#### Risk: Fragmentation of authorization approaches

Authorization for MCP is already challenging for clients and servers to implement fully. Questions about correct implementation and best practices are among the most common in the community. Adding another branch to the authorization flow could make it even more complicated and fractured, so that fewer developers succeed in following the specification and the promise of compatibility and an open ecosystem suffers as a result.

This proposal intends to simplify the story for authorization server and resource server developers by providing a clearer mechanism for trusting redirect URIs with less operational overhead. It depends on that simplicity making it clearly the better option for most developers, which would drive adoption and make it the most widely supported option. If we do not believe that it is clearly the better option, then we should not adopt this proposal.

This proposal also provides a unified mechanism for both open servers and servers that want to restrict which clients can be used. Alternatives to this proposal require that clients and servers implement different mechanisms for the open and protected use cases.

## Alternatives Considered

1. **Enhanced DCR with Software Statements**: More complex, requires JWKS hosting and JWT signing
2. **Mandatory Pre-registration**: Poor developer and user experience for MCP's distributed ecosystem
3. **Mutual TLS**: Requires trusting a client certificate authority, impractical in an open ecosystem
4. **Status Quo**: Continues current pain points for server implementers

Client ID Metadata Documents are a strict improvement over DCR for the most common open-ecosystem use case. They can be extended in the future to better support features like OS-level attestations and `jwks_uri`.

## Backward Compatibility

This proposal is fully backward compatible:

* Existing pre-registered clients continue working unchanged
* Existing DCR implementations continue working unchanged
* Servers can adopt Client ID Metadata Documents incrementally
* Clients can detect support and fall back to other methods

## Prototype Implementation

A prototype implementation is available [here](https://github.com/modelcontextprotocol/typescript-sdk/pull/839) demonstrating:

1. Client-side metadata document hosting
2. Server-side metadata fetching and validation
3. Integration with existing MCP OAuth flows
4. Proper error handling and fallback behavior

## Security Implications

1. **Phishing Prevention**: Display client hostname prominently
2. **SSRF Protection**: Validate URLs, limit response size, timeout requests, rate limit outbound requests
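
The hostname display, size limit, and timeout above could be sketched as follows. The helper names, the 5 KB limit, the 5-second timeout, and the refusal to follow redirects are assumptions, and IP address validation is left out of this sketch.

```python
import urllib.request
from urllib.parse import urlsplit


def consent_label(metadata: dict) -> str:
    """Hypothetical helper: lead with the hostname, since client_name is self-chosen."""
    host = urlsplit(metadata["client_id"]).hostname
    return f"{host} ({metadata['client_name']})"


class NoRedirect(urllib.request.HTTPRedirectHandler):
    """Returning None makes urllib raise HTTPError instead of following a redirect."""

    def redirect_request(self, req, fp, code, msg, headers, newurl):
        return None


def read_limited(stream, max_bytes: int) -> bytes:
    """Read one extra byte to detect a body that exceeds the limit."""
    body = stream.read(max_bytes + 1)
    if len(body) > max_bytes:
        raise ValueError("metadata document is too large")
    return body


def fetch_metadata(url: str, timeout: float = 5.0, max_bytes: int = 5 * 1024) -> bytes:
    """Hypothetical helper; the default limits are assumptions."""
    if urlsplit(url).scheme != "https":
        raise ValueError("metadata URL must be https")
    opener = urllib.request.build_opener(NoRedirect)
    request = urllib.request.Request(url, headers={"Accept": "application/json"})
    with opener.open(request, timeout=timeout) as response:
        return read_limited(response, max_bytes)
```

The `urllib` timeout applies to individual blocking socket operations, so a production server would likely add an overall deadline as well.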

### Best Practices

* Only fetch client metadata after authenticating the user
* Implement rate limiting on outbound metadata fetches
* Consider additional warnings for new/unknown/localhost domains
* Log metadata fetch failures for monitoring
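
The authentication, rate-limiting, and logging practices above can be combined in one wrapper around the fetch. This is a sketch: the class and function names are hypothetical, and a per-host sliding window of 10 fetches per minute is an assumed policy.

```python
import logging
import time
from collections import defaultdict, deque
from urllib.parse import urlsplit

logger = logging.getLogger("client_metadata")  # hypothetical logger name


class FetchRateLimiter:
    """Hypothetical sliding-window limiter keyed by target host."""

    def __init__(self, max_fetches=10, window_seconds=60.0, clock=time.monotonic):
        self._max = max_fetches
        self._window = window_seconds
        self._clock = clock
        self._history = defaultdict(deque)  # host -> timestamps of recent fetches

    def allow(self, url: str) -> bool:
        now = self._clock()
        recent = self._history[urlsplit(url).hostname or ""]
        # Drop timestamps that have left the window.
        while recent and now - recent[0] >= self._window:
            recent.popleft()
        if len(recent) >= self._max:
            return False
        recent.append(now)
        return True


def guarded_fetch(client_id, user_authenticated, limiter, fetch):
    """Hypothetical wrapper; fetch performs the actual HTTP request."""
    if not user_authenticated:
        raise PermissionError("authenticate the user before fetching metadata")
    if not limiter.allow(client_id):
        raise RuntimeError("too many metadata fetches for this host")
    try:
        return fetch(client_id)
    except Exception:
        # %r escapes control characters in the attacker-supplied URL.
        logger.warning("metadata fetch failed for %r", client_id)
        raise
```

Keying the limiter by host, rather than by full URL, means varying the path does not reset the limit.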

## References

* [draft-parecki-oauth-client-id-metadata-document-03](https://www.ietf.org/archive/id/draft-parecki-oauth-client-id-metadata-document-03.txt)
* [OAuth 2.1](https://datatracker.ietf.org/doc/draft-ietf-oauth-v2-1/)
* [RFC 7591 - OAuth 2.0 Dynamic Client Registration](https://www.rfc-editor.org/rfc/rfc7591.html)
* [MCP Specification - Authorization](https://modelcontextprotocol.io/specification/2025-06-18/basic/authorization)
* [Evolving OAuth Client Registration in the Model Context Protocol](https://github.com/modelcontextprotocol/modelcontextprotocol/pull/1027/)