# SEP-994: Shared Communication Practices/Guidelines
Source: https://modelcontextprotocol.io/seps/994-shared-communication-practicesguidelines

> [!NOTE]
>
> This SEP has reached Final status and is preserved as a historical record of
> the design as accepted. Changes made to the protocol after finalization are
> not reflected here. Refer to the [current
> specification](/specification/latest) and its changelog for authoritative
> requirements.

| Field | Value |
| - | - |
| **SEP** | 994 |
| **Title** | Shared Communication Practices/Guidelines |
| **Status** | Final |
| **Type** | Process |
| **Created** | 2025-07-17 |
| **Author(s)** | [@localden](https://github.com/localden) |
| **Sponsor** | None |
| **PR** | [#1002](https://github.com/modelcontextprotocol/modelcontextprotocol/pull/1002) |

***

## Abstract

This SEP establishes the communication strategy and framework for the Model Context Protocol community. It defines the official channels for contributor communication, guidelines for their use, and processes for decision documentation.

## Motivation

As the MCP community grows, clear communication guidelines are essential for:

* **Consistency**: Ensuring all contributors know where and how to communicate
* **Transparency**: Making project decisions visible and accessible
* **Efficiency**: Directing discussions to the most appropriate channels
* **Security**: Establishing proper processes for handling sensitive issues

## Specification

### Communication Channels

The MCP project uses three primary communication channels:

1. **Discord**: For real-time or ad-hoc discussions among contributors
2. **GitHub Discussions**: For structured, longer-form discussions
3. **GitHub Issues**: For actionable tasks, bug reports, and feature requests

Security-sensitive issues follow a separate process defined in `SECURITY.md`.
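
The channel choice above can be read as a short decision procedure. The following is a minimal sketch, not part of the accepted process. The `Channel` enum, the `pick_channel` function, and its flags are hypothetical names.

```python
from enum import Enum


class Channel(Enum):
    """Hypothetical enum naming the destinations described in this SEP."""

    DISCORD = "Discord"
    DISCUSSIONS = "GitHub Discussions"
    ISSUES = "GitHub Issues"
    SECURITY = "SECURITY.md process"


def pick_channel(
    *,
    security_sensitive: bool = False,
    actionable: bool = False,
    long_form: bool = False,
) -> Channel:
    """Hypothetical helper: suggest where a contributor should raise a topic."""
    # Security-sensitive issues bypass the three primary channels.
    if security_sensitive:
        return Channel.SECURITY
    # This SEP does not rank the channels, so the helper does not pick one here.
    if actionable and long_form:
        raise ValueError("Both actionable and long-form: choose by judgment")
    if actionable:
        return Channel.ISSUES
    if long_form:
        return Channel.DISCUSSIONS
    # Anything left is treated as real-time or ad-hoc conversation.
    return Channel.DISCORD


print(pick_channel(actionable=True).value)  # prints "GitHub Issues"
```

The security check comes first so that a vulnerability report, which is also actionable, is never routed to a public issue. Feature requests appear under both GitHub Issues and GitHub Discussions in this SEP, so they still call for judgment that two flags cannot fully capture.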

### Discord Guidelines

The Discord server is designed for **MCP contributors** and is not intended for general MCP support.

#### Public Channels (Default)

Public channels are used for:

* Open community engagement and collaborative development
* SDK and tooling development discussions
* Working Group and Interest Group discussions
* Community onboarding and contribution guidance
* Office hours and maintainer availability

#### Private Channels (Exceptions)

Private channels are reserved for:

* Security incidents (CVEs, protocol vulnerabilities)
* People matters (maintainer discussions, code of conduct issues)
* Coordination that requires an immediate, focused response

Regardless of where a discussion takes place, all technical and governance decisions must be documented publicly in GitHub.
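
Two separate rules apply here: whether a conversation may be private, and whether its outcome needs a public record. The minimal sketch below keeps them as independent checks. The function names and string labels are hypothetical and exist only for illustration.

```python
# Hypothetical labels for the three private-channel exceptions.
PRIVATE_EXCEPTIONS = {"security_incident", "people_matter", "urgent_coordination"}

# Hypothetical labels for decisions that must be documented publicly in GitHub.
GITHUB_RECORDED_DECISIONS = {"technical", "governance"}


def may_be_private(reason: str) -> bool:
    """Public is the default; only a listed exception permits a private channel."""
    return reason in PRIVATE_EXCEPTIONS


def needs_github_record(decision_kind: str) -> bool:
    """Depends only on the kind of decision, not on the channel it came from."""
    return decision_kind in GITHUB_RECORDED_DECISIONS


# A technical decision reached during urgent coordination may be discussed
# privately, but it still needs a public record.
print(may_be_private("urgent_coordination"), needs_github_record("technical"))  # prints "True True"
```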

### GitHub Discussions

GitHub Discussions is used for structured, long-form discussion, including:

* Project roadmap planning
* Announcements and release communications
* Community polls and consensus-building
* Feature requests with context and rationale

### GitHub Issues

GitHub Issues is used for actionable items, including:

* Bug reports with steps to reproduce
* Documentation improvements
* CI/CD and infrastructure issues
* Release tasks and milestone tracking

### Decision Records

All MCP decisions are documented publicly:

* **Technical decisions**: GitHub Issues and SEPs
* **Specification changes**: Changelog on the MCP website
* **Process changes**: Community documentation
* **Governance decisions**: GitHub Issues and SEPs

Each decision record includes:

* Decision makers
* Background context and motivation
* Options considered
* Rationale for the chosen approach
* Implementation steps
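
The two lists above amount to a small schema: a publication location per decision type and five elements per record. The following minimal sketch models that schema and flags incomplete drafts. This SEP does not define a machine-readable format, so `DecisionRecord`, its field names, the `kind` labels, and the sample values are all hypothetical.

```python
from dataclasses import dataclass, fields

# Hypothetical keys; the values follow the locations listed in this SEP.
LOCATIONS = {
    "technical": "GitHub Issues and SEPs",
    "specification": "Changelog on the MCP website",
    "process": "Community documentation",
    "governance": "GitHub Issues and SEPs",
}


@dataclass
class DecisionRecord:
    """Hypothetical structure with one field per documented element."""

    kind: str  # one of the keys in LOCATIONS
    decision_makers: list[str]
    background: str
    options_considered: list[str]
    rationale: str
    implementation_steps: list[str]

    def location(self) -> str:
        """Return where this kind of decision is documented."""
        return LOCATIONS[self.kind]

    def missing_fields(self) -> list[str]:
        """Return the names of empty fields, in declaration order."""
        return [f.name for f in fields(self) if not getattr(self, f.name)]


# Placeholder values for illustration only.
draft = DecisionRecord(
    kind="process",
    decision_makers=["@example-maintainer"],
    background="Contributors were unsure where to raise a topic.",
    options_considered=["Option A", "Option B"],
    rationale="",
    implementation_steps=[],
)

print(draft.location())        # prints "Community documentation"
print(draft.missing_fields())  # prints "['rationale', 'implementation_steps']"
```

The check only detects empty fields; whether the rationale is adequate remains a matter for human review.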

## Rationale

This framework balances openness with practicality:

* **Public by default**: Maximizes transparency and community participation
* **Private when necessary**: Protects security and personal matters
* **Channel separation**: Keeps discussions organized and searchable
* **Documentation requirements**: Ensures decisions are preserved and discoverable

## Backward Compatibility

This SEP establishes new processes and does not affect existing protocol functionality.

## Reference Implementation

The communication guidelines are published at [https://modelcontextprotocol.io/community/communication](https://modelcontextprotocol.io/community/communication).