# Specification Enhancement Proposals (SEPs)
Source: https://modelcontextprotocol.io/seps/index

Index of all MCP Specification Enhancement Proposals

Specification Enhancement Proposals (SEPs) are the primary mechanism for proposing major changes to the Model Context Protocol (MCP). Each SEP provides a concise technical specification of the proposed change and the rationale for it.

Each SEP is reachable by number at `/seps/<number>` (for example, [/seps/1850](/seps/1850)).
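
For scripts that need to link to a SEP, the number-based path can be turned into a full URL. This is a minimal sketch, assuming the path is served from the same host as this page (`modelcontextprotocol.io`); the `sep_url` helper is a hypothetical name, not part of any MCP SDK.

```python
# Assumption: /seps/<number> is served from the same host as this index page.
BASE_URL = "https://modelcontextprotocol.io"


def sep_url(number: int) -> str:
    """Hypothetical helper: build the number-based URL for a SEP."""
    if number <= 0:
        raise ValueError("SEP number must be a positive integer")
    return f"{BASE_URL}/seps/{number}"


print(sep_url(1850))  # https://modelcontextprotocol.io/seps/1850
```

The helper only formats a string, so it does not check that a SEP with that number exists.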

> [Submit a SEP](/community/sep-guidelines)
>
> Learn how to submit your own Specification Enhancement Proposal.

## Summary

* **Final**: 45
* **Accepted**: 1

## All SEPs

| SEP | Title | Status | Type | Created |
| - | - | - | - | - |
| [SEP-3415](/seps/3415-events-extension) | Events Extension | Final | Extensions Track | 2026-10-05 |
| [SEP-3398](/seps/3398-release-cycle-updates) | Release Cycle Updates | Accepted | Process | 2026-09-17 |
| [SEP-3392](/seps/3392-extension-lifecycle) | Extension Lifecycle | Final | Process | 2026-09-25 |
| [SEP-2663](/seps/2663-tasks-extension) | Tasks Extension | Final | Extensions Track | 2026-04-27 |
| [SEP-2640](/seps/2640-skills-extension) | Skills Extension | Final | Extensions Track | 2026-04-23 |
| [SEP-2596](/seps/2596-spec-feature-lifecycle-and-deprecation) | Specification Feature Lifecycle and Deprecation Policy | Final | Process | 2026-04-17 |
| [SEP-2577](/seps/2577-deprecate-roots-sampling-and-logging) | Deprecate Roots, Sampling, and Logging | Final | Standards Track | 2026-04-14 |
| [SEP-2575](/seps/2575-stateless-mcp) | Make MCP Stateless | Final | Standards Track | 2025-06-18 |
| [SEP-2567](/seps/2567-sessionless-mcp) | Sessionless MCP via Explicit State Handles | Final | Standards Track | 2026-03-11 |
| [SEP-2549](/seps/2549-TTL-for-list-results) | TTL for List Results | Final | Standards Track | 2026-04-09 |
| [SEP-2484](/seps/2484-conformance-tests-required-for-final-seps) | Require Conformance Tests for Standards Track SEPs to Reach Final Status | Final | Process | 2026-03-27 |
| [SEP-2468](/seps/2468-recommend-issuer-claim-for-auth) | Recommend Issuer (iss) Parameter in MCP Auth Responses | Final | Standards Track | 2026-03-25 |
| [SEP-2322](/seps/2322-MRTR) | Multi Round-Trip Requests | Final | Standards Track | 2026-02-03 |
| [SEP-2260](/seps/2260-Require-Server-requests-to-be-associated-with-Client-requests) | Require Server requests to be associated with a Client request | Final | Standards Track | 2026-02-16 |
| [SEP-2243](/seps/2243-http-standardization) | HTTP Header Standardization for Streamable HTTP Transport | Final | Standards Track | 2026-02-04 |
| [SEP-2207](/seps/2207-oidc-refresh-token-guidance) | OIDC-Flavored Refresh Token Guidance | Final | Standards Track | 2026-02-04 |
| [SEP-2164](/seps/2164-resource-not-found-error) | Standardize Resource Not Found Error Code | Final | Standards Track | 2026-01-28 |
| [SEP-2149](/seps/2149-working-group-charter-template) | MCP Group Governance and Charter Template | Final | Process | 2025-01-15 |
| [SEP-2148](/seps/2148-contributor-ladder) | MCP Contributor Ladder | Final | Process | 2026-01-15 |
| [SEP-2133](/seps/2133-extensions) | Extensions | Final | Standards Track | 2025-01-21 |
| [SEP-2127](/seps/2127-mcp-server-cards) | MCP Server Cards - HTTP Server Discovery | Final | Extensions Track | 2026-01-21 |
| [SEP-2106](/seps/2106-json-schema-2020-12) | Tools `inputSchema` & `outputSchema` Conform to JSON Schema 2020-12 | Final | Standards Track | 2026-01-06 |
| [SEP-2085](/seps/2085-governance-succession-and-amendment) | Governance Succession and Amendment Procedures | Final | Process | 2025-12-05 |
| [SEP-1865](/seps/1865-mcp-apps-interactive-user-interfaces-for-mcp) | MCP Apps - Interactive User Interfaces for MCP | Final | Extensions Track | 2025-11-21 |
| [SEP-1850](/seps/1850-pr-based-sep-workflow) | PR-Based SEP Workflow | Final | Process | 2025-11-20 |
| [SEP-1730](/seps/1730-sdks-tiering-system) | SDKs Tiering System | Final | Standards Track | 2025-10-29 |
| [SEP-1699](/seps/1699-support-sse-polling-via-server-side-disconnect) | Support SSE polling via server-side disconnect | Final | Standards Track | 2025-10-22 |
| [SEP-1686](/seps/1686-tasks) | Tasks | Final | Standards Track | 2025-10-20 |
| [SEP-1613](/seps/1613-establish-json-schema-2020-12-as-default-dialect-f) | Establish JSON Schema 2020-12 as Default Dialect for MCP | Final | Standards Track | 2025-10-06 |
| [SEP-1577](/seps/1577--sampling-with-tools) | Sampling With Tools | Final | Standards Track | 2025-09-30 |
| [SEP-1330](/seps/1330-elicitation-enum-schema-improvements-and-standards) | Elicitation Enum Schema Improvements and Standards Compliance | Final | Standards Track | 2025-08-11 |
| [SEP-1319](/seps/1319-decouple-request-payload-from-rpc-methods-definiti) | Decouple Request Payload from RPC Methods Definition | Final | Standards Track | 2025-08-08 |
| [SEP-1303](/seps/1303-input-validation-errors-as-tool-execution-errors) | Input Validation Errors as Tool Execution Errors | Final | Standards Track | 2025-08-05 |
| [SEP-1302](/seps/1302-formalize-working-groups-and-interest-groups-in-mc) | Formalize Working Groups and Interest Groups in MCP Governance | Final | Standards Track | 2025-08-05 |
| [SEP-1046](/seps/1046-support-oauth-client-credentials-flow-in-authoriza) | Support OAuth client credentials flow in authorization | Final | Standards Track | 2025-07-23 |
| [SEP-1036](/seps/1036-url-mode-elicitation-for-secure-out-of-band-intera) | URL Mode Elicitation for secure out-of-band interactions | Final | Standards Track | 2025-07-22 |
| [SEP-1034](/seps/1034--support-default-values-for-all-primitive-types-in) | Support default values for all primitive types in elicitation schemas | Final | Standards Track | 2025-07-22 |
| [SEP-1024](/seps/1024-mcp-client-security-requirements-for-local-server-) | MCP Client Security Requirements for Local Server Installation | Final | Standards Track | 2025-07-22 |
| [SEP-994](/seps/994-shared-communication-practicesguidelines) | Shared Communication Practices/Guidelines | Final | Process | 2025-07-17 |
| [SEP-991](/seps/991-enable-url-based-client-registration-using-oauth-c) | Enable URL-based Client Registration using OAuth Client ID Metadata Documents | Final | Standards Track | 2025-07-07 |
| [SEP-990](/seps/990-enable-enterprise-idp-policy-controls-during-mcp-o) | Enable enterprise IdP policy controls during MCP OAuth flows | Final | Standards Track | 2025-06-04 |
| [SEP-986](/seps/986-specify-format-for-tool-names) | Specify Format for Tool Names | Final | Standards Track | 2025-07-16 |
| [SEP-985](/seps/985-align-oauth-20-protected-resource-metadata-with-rf) | Align OAuth 2.0 Protected Resource Metadata with RFC 9728 | Final | Standards Track | 2025-07-16 |
| [SEP-973](/seps/973-expose-additional-metadata-for-implementations-res) | Expose additional metadata for Implementations, Resources, Tools and Prompts | Final | Standards Track | 2025-07-15 |
| [SEP-932](/seps/932-model-context-protocol-governance) | Model Context Protocol Governance | Final | Process | 2025-07-08 |
| [SEP-414](/seps/414-request-meta) | Document OpenTelemetry Trace Context Propagation Conventions | Final | Standards Track | 2025-04-25 |
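
The counts in the Summary section are a tally of the Status column. One way to reproduce that tally is sketched here on the first three rows of the table, assuming the five-column layout above and that no title contains a `|` character. The `Sep` type and `parse_rows` function are hypothetical names used for illustration.

```python
import re
from collections import Counter
from datetime import date
from typing import NamedTuple

# Matches the first cell of a row, e.g. "[SEP-414](/seps/414-request-meta)".
LINK = re.compile(r"\[SEP-(\d+)\]\(([^)]+)\)")


class Sep(NamedTuple):
    """Hypothetical record holding one row of the index table."""
    number: int
    path: str
    title: str
    status: str
    type: str
    created: date


def parse_rows(markdown: str) -> list[Sep]:
    """Hypothetical parser. Assumption: titles never contain a '|' character."""
    seps = []
    for line in markdown.splitlines():
        cells = [cell.strip() for cell in line.strip().strip("|").split("|")]
        match = LINK.fullmatch(cells[0])
        if match is None or len(cells) != 5:
            continue  # skip the header, the separator, and any non-row text
        title, status, sep_type, created = cells[1:]
        seps.append(Sep(int(match.group(1)), match.group(2), title,
                        status, sep_type, date.fromisoformat(created)))
    return seps


# The first three rows of the table, copied verbatim.
SAMPLE = """\
| SEP | Title | Status | Type | Created |
| - | - | - | - | - |
| [SEP-3415](/seps/3415-events-extension) | Events Extension | Final | Extensions Track | 2026-10-05 |
| [SEP-3398](/seps/3398-release-cycle-updates) | Release Cycle Updates | Accepted | Process | 2026-09-17 |
| [SEP-3392](/seps/3392-extension-lifecycle) | Extension Lifecycle | Final | Process | 2026-09-25 |
"""

rows = parse_rows(SAMPLE)
by_status = Counter(sep.status for sep in rows)
print(dict(by_status))  # {'Final': 2, 'Accepted': 1}
```

Swapping `sep.status` for `sep.type` groups the same rows by type (Standards Track, Extensions Track, or Process) instead.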

## SEP Status Definitions

| Status | Definition |
| - | - |
| Draft | SEP with a sponsor, undergoing informal review |
| In-Review | SEP ready for formal review by Core Maintainers |
| Accepted | SEP accepted, awaiting reference implementation |
| Final | SEP finalized with reference implementation complete |
| Rejected | SEP rejected by Core Maintainers |
| Withdrawn | SEP withdrawn by the author |
| Superseded | SEP replaced by a newer SEP |
| Dormant | SEP without a sponsor, closed after 6 months |
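
The definitions suggest a main path of Draft, In-Review, Accepted, then Final, with the other four statuses lying off that path. The sketch below models this reading; the ordering is inferred from the definitions rather than stated in the table, and `SepStatus`, `MAIN_PATH`, and `next_status` are hypothetical names. The [SEP guidelines](/community/sep-guidelines) remain the place to confirm the actual process.

```python
from enum import Enum
from typing import Optional


class SepStatus(Enum):
    """Hypothetical enum; the values mirror the Status column of the table."""
    DRAFT = "Draft"
    IN_REVIEW = "In-Review"
    ACCEPTED = "Accepted"
    FINAL = "Final"
    REJECTED = "Rejected"
    WITHDRAWN = "Withdrawn"
    SUPERSEDED = "Superseded"
    DORMANT = "Dormant"


# Assumption: this order is inferred from the status definitions.
MAIN_PATH = [
    SepStatus.DRAFT,
    SepStatus.IN_REVIEW,
    SepStatus.ACCEPTED,
    SepStatus.FINAL,
]


def next_status(status: SepStatus) -> Optional[SepStatus]:
    """Return the next main-path status, or None for Final and off-path statuses."""
    if status not in MAIN_PATH[:-1]:
        return None
    return MAIN_PATH[MAIN_PATH.index(status) + 1]


print(next_status(SepStatus("Accepted")))  # SepStatus.FINAL
```

Because the enum values match the table text, a status string read from the index can be converted directly with `SepStatus(value)`, which raises `ValueError` for an unknown status.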