# SEP-1302: Formalize Working Groups and Interest Groups in MCP Governance
Source: https://modelcontextprotocol.io/seps/1302-formalize-working-groups-and-interest-groups-in-mc

> [!NOTE]
>
> This SEP has reached Final status and is preserved as a historical record of
> the design as accepted. Changes made to the protocol after finalization are
> not reflected here. Refer to the [current
> specification](/specification/latest) and its changelog for authoritative
> requirements.

| Field | Value |
| - | - |
| **SEP** | 1302 |
| **Title** | Formalize Working Groups and Interest Groups in MCP Governance |
| **Status** | Final |
| **Type** | Standards Track |
| **Created** | 2025-08-05 |
| **Author(s)** | tadasant |
| **Sponsor** | None |
| **PR** | [#1302](https://github.com/modelcontextprotocol/modelcontextprotocol/pull/1302) |

***

## Abstract

In [SEP-994](https://github.com/modelcontextprotocol/modelcontextprotocol/pull/1002), we introduced the notion of “Working Groups” and “Interest Groups”, which give MCP sub-communities a place for discussion and collaboration. This SEP formally defines those two terms: what the groups are meant to achieve, how they can be created, how they are governed, and how they can be retired.

Interest Groups work to define *problems* that MCP should solve by facilitating *discussions*, while Working Groups push forward specific *solutions* by collaboratively producing *deliverables* (in the form of SEPs or community-owned implementations of the specification). Interest Group input is a welcome (but not required) justification for creating a Working Group. Likewise, input from an Interest Group or a Working Group is a welcome (but not required) input into a SEP.

## Motivation

The community has already been self-organizing into several disparate systems for these collaborative groups:

* The Steering group has a long-standing practice of managing a handful of collaborative groups through Discord channels (e.g. security, auth, agents). See the [bottom of MAINTAINERS.md](https://github.com/modelcontextprotocol/modelcontextprotocol/blob/main/MAINTAINERS.md).
* The “CWG Discord” has had a [semi-formal process](https://github.com/modelcontextprotocol-community/working-groups) for pushing equivalent grassroots initiatives, mostly in pursuit of creating artifacts for SEP consideration (e.g. hosting, UI, tool-interfaces, search-tools).

Now that SEP-994 has resulted in the merging of the Discord communities, we need to:

* Merge the existing initiatives into one unified approach, so that when we reference a “working group” or “interest group”, everyone knows what that means and what kind of weight the reference might carry.
* Standardize a process for creating (and eventually retiring) such groups.
* Properly distinguish between “working” and “interest” groups; the CWG experience has shown two very different motivations for starting a group, and each warrants its own expectations and lifecycle. Put succinctly, “interest” groups are about brainstorming possible *problems*, and “working” groups are about pushing forward specific *solutions*.

These groups exist to:

* **Facilitate high-signal spaces for discussion**, so that those opting into notifications and meetings find most content relevant, can meaningfully contribute their experience, and can learn from others
* **Create norms, expectations, and single points of involved leadership** around making collaborative progress towards concrete deliverables that help evolve MCP

Formalizing these groups will also lay the foundation for cross-group initiatives, such as maintaining a calendar of live meetings.

## Specification

### Interest Groups (IG) \[Problems]

**Goal**: facilitate discussion and knowledge-sharing among MCP community members with similar interests surrounding some MCP sub-topic or context. The focus is on collecting *problems* that may or may not be worth solving with SEPs or other community artifacts.

**Expectations**:

* At least one substantive thread / conversation per month
* AND/OR a live meeting attended by 3+ unaffiliated individuals
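
These expectations amount to an inclusive "or" over two signals. The following is a minimal sketch of that check, not an official tool. All names are hypothetical.

```python
from dataclasses import dataclass

MIN_THREADS = 1  # "At least one substantive thread / conversation per month"
MIN_UNAFFILIATED_ATTENDEES = 3  # "attended by 3+ unaffiliated individuals"


@dataclass(frozen=True)
class Meeting:
    """Hypothetical record of a live meeting."""

    unaffiliated_attendees: int


def ig_meets_expectations(substantive_threads: int, meetings: list[Meeting]) -> bool:
    """Check one month's thread count and the given live meetings."""
    has_thread = substantive_threads >= MIN_THREADS
    has_meeting = any(
        meeting.unaffiliated_attendees >= MIN_UNAFFILIATED_ATTENDEES
        for meeting in meetings
    )
    # AND/OR: either signal alone is enough.
    return has_thread or has_meeting
```

Whether a thread is "substantive" remains a human judgment, so the sketch takes the count as an input rather than trying to compute it.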

**Examples**:

* Security in MCP (currently: #security)
* Auth in MCP (currently: #auth)
* Using MCP in an internal enterprise setting (currently: #enterprise-wg)
* Tooling and practices surrounding hosting MCP servers (currently: #hosting-wg)
* Tooling and practices surrounding implementing MCP clients (currently: #client-implementors)

**Lifecycle**:

* Creation begins by filling out a template in the #wg-ig-group-creation Discord channel
* A community moderator will review the request and call for a vote in the (private) #community-moderators Discord channel. A majority positive vote by members over a 72h period approves creation of the group. The decision can be reversed at any time (e.g. after more input comes in). Core and lead maintainers can veto.
* Facilitator(s) and Maintainer(s) are responsible for organizing the IG so that it meets expectations
  * Facilitator is an informal role responsible for shepherding or speaking for a group
  * Maintainer is an official representative from the MCP steering group (not every group is required to have one)
* An IG is retired only when community moderators or core+ maintainers decide it is not meeting expectations
  * This means successful IGs will live on in perpetuity

**Creation Template**:

* Facilitator(s)
* Maintainer(s) (optional)
* Flag potential overlap with other IGs
* How this IG differentiates itself from related IGs
* First topic you want to discuss

There is no requirement to be part of an IG to start a WG, or even to start a SEP. However, building consensus in an IG is often a good way to justify creating a WG. Similarly, citing IG or WG support strengthens a SEP.

### Working Groups (WG) \[Solutions]

**Goal**: facilitate MCP community collaboration on a specific SEP, themed series of SEPs, or officially endorsed Project.

**Expectations**:

* Makes progress at least monthly towards at least one SEP or spec-related implementation, OR holds maintenance responsibilities for a Project
* Facilitator(s) is/are responsible for fielding status update requests from community moderators or maintainers

**Examples**:

* Registry
* Inspector
* Tool Filtering
* Server Identity

**Lifecycle**:

* Creation begins by filling out a template in the #wg-ig-group-creation Discord channel
* A community moderator will review the request and call for a vote in the (private) #community-moderators Discord channel. A majority positive vote by members over a 72h period approves creation of the group. The decision can be reversed at any time (e.g. after more input comes in). Core and lead maintainers can veto.
* Facilitator(s) and Maintainer(s) are responsible for organizing the WG so that it meets expectations
  * Facilitator is an informal role responsible for shepherding or speaking for a group
  * Maintainer is an official representative from the MCP steering group (not every group is required to have one)
* A WG is retired when either:
  * Community moderators or core+ maintainers decide it is not meeting expectations
  * The WG has had no WIP Issue/PR for at least a month, or has completed all Issues/PRs it intends to pursue
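
Unlike an IG, a WG has retirement triggers beyond a moderator or maintainer decision. A rough sketch of those conditions might look like this; the type and field names are hypothetical, and treating "a month" as 30 days is an assumption.

```python
from dataclasses import dataclass
from datetime import date, timedelta

STALE_AFTER = timedelta(days=30)  # Assumption: "a month" is 30 days.


@dataclass(frozen=True)
class WorkingGroupStatus:
    """Hypothetical snapshot of a WG."""

    # Decision made by community moderators or core+ maintainers.
    judged_below_expectations: bool
    # Last day a WIP Issue/PR existed (today if one is open right now).
    last_day_with_wip: date
    # True once every Issue/PR the WG intended to pursue is complete.
    planned_work_complete: bool


def retirement_reasons(status: WorkingGroupStatus, today: date) -> list[str]:
    """Return every retirement condition that holds; an empty list means none do."""
    reasons = []
    if status.judged_below_expectations:
        reasons.append("not meeting expectations")
    if today - status.last_day_with_wip >= STALE_AFTER:
        reasons.append("no WIP Issue/PR for at least a month")
    if status.planned_work_complete:
        reasons.append("planned work complete")
    return reasons
```

Returning the reasons rather than a single flag keeps apart a WG that went stale and one that simply finished its work.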

**Creation Template**:

* Facilitator(s)
* Maintainer(s) (optional)
* Explanation of interest/use cases (ideally from an IG but can come from anywhere)
* First Issue/PR/SEP you intend to pursue

### WG/IG Facilitators

A “Facilitator” role in a WG or IG does *not* result in a [maintainership role](https://github.com/modelcontextprotocol/modelcontextprotocol/blob/main/MAINTAINERS.md) across the MCP organization. It is an informal role for which anyone can self-nominate, responsible for helping shepherd discussions and collaboration within the group.

Core Maintainers reserve the right to modify the list of Facilitators and Maintainers for any WG/IG at any time.

PR with the documentation changes needed to enact this SEP: [https://github.com/modelcontextprotocol/modelcontextprotocol/pull/1350](https://github.com/modelcontextprotocol/modelcontextprotocol/pull/1350)

## Rationale

The design above comes from experience facilitating the creation of, and observing the behavior of, the informal “Community Working Groups” in the CWG Discord, and from leading one of the “Steering Committee Working Groups” while participating in or observing others. While the Steering WGs were usually created informally by Lead Maintainers, the CWG Discord had a lightweight WG-creation process with steps similar to the proposal above (community members would propose WGs in #working-group-ideation, and moderators would create channels from that collaboration).

As precedent, the WG and IG concepts here are similar to W3C’s notion of [Working Groups](https://www.w3.org/groups/wg/) and [Interest Groups](https://www.w3.org/groups/ig/).

### Considerations

In proposing the WG/IG design, we took the following into consideration:

#### Clear on-ramp for community involvement

A very common question for folks looking to invest in the MCP ecosystem is, "how do I get involved?"

These IG and WG abstractions help provide an elegant on-ramp:

1. Join the Discord and follow the conversation in IGs relevant to you. Attend live calls. Participate.
2. Offer to facilitate calls. Contribute your use cases to SEP proposals and other work.
3. When you're comfortable working on deliverables, jump in and contribute to WG work.
4. Keep at it over time so that WG maintainers notice your work and can nominate you as a new maintainer.

#### Minimal changes to existing governance structure

We did not want this change to introduce new elections, appointments, or other notions of leadership. Community moderators approve the creation of new groups, core maintainers can veto, and maintainership status stays unchanged. The notion of "facilitator" is new, but because the role is self-nominated, it does not introduce any new governance processes.

#### Alignment with current status quo

There is a clear "migration" path for the existing "CWG" working groups and Steering working groups: it is just a matter of sorting out which are "working" and which are "interest" groups. Functionally, this proposal avoids changing anything that has been working within each group's existing structure.

#### Nature of requests for gathering spaces

Requests to the CWG have made it clear that some groups form to collaborate on a deliverable (e.g. `search-tools`), while others form around common interests and a desire for a sub-community, without specific deliverables yet (e.g. `enterprise`). Hence, we separate these motivations into Working Groups and Interest Groups.

#### Potential for overlap in scope

In requests for new group spaces, it is not always obvious why a new one needs to exist. For example, the stated motivation for `enterprise` at times sounded like it might just be another flavor of `hosting`. We ultimately settled on a distinction that made it clear one was not a direct subset of the other. Still, the need for clear boundaries between groups (and for letting community moderators / maintainers centralize the decision-making around "what are the right layers of abstraction") is what led to creation template questions such as "flag potential overlap with other IGs".

#### Path to retiring stale groups

Many working groups in the old CWG and Steering models have gone stale since creation. They serve no real purpose and should be retired. To enable this, we formally introduce facilitators and optional maintainers for each group, and give community moderators the right to retire groups. With at least informal leadership in place per group, a moderator can easily decide to retire a group once everyone agrees to proceed.

### Alternatives Considered

#### Hierarchy between IGs and WGs

We considered *requiring* that WGs be owned or spawned by a "sponsor" IG in order to show the community a clearer progression of ideas. We decided against this requirement to avoid adding a new layer of governance and to stay aligned with how the less formal groups work today.

#### A single WG concept (instead of both WG and IG)

There has been recurring tension in both the CWG and the Steering group around the questions "is XYZ really a working group?" and "how will maintainership work?" By making IGs explicitly discussion-oriented and maintainer involvement optional, we create a space to drive those discussions without the formal expectation of deliverables that comes with a well-defined WG.

#### Free-for-all WG/IG creation process

While a free-for-all process would be very community-driven, overlapping groups would quickly fragment conversations and collaboration to an untenable degree; we need a centralized point of discernment here.

## Backward Compatibility

*All SEPs that introduce backward incompatibilities must include a section describing these incompatibilities and their severity. The SEP must explain how the author proposes to deal with these incompatibilities.*

This SEP suggests no major change to the day-to-day operation of existing groups: active groups easily meet the expectations laid out for IGs and WGs as long as they continue what they are already doing.

A migration path for all groups is laid out below.

## Reference Implementation

*The reference implementation must be completed before any SEP is given status “Final”, but it need not be completed before the SEP is accepted. While there is merit to the approach of reaching consensus on the specification and rationale before writing code, the principle of “rough consensus and running code” is still useful when it comes to resolving many discussions of protocol details.*

Below is the suggested migration path for each group. "Migration" only involves acknowledging this SEP, the expectations for each group, and the process for possible eventual retirement (or immediate retirement, in some cases).

After this SEP is approved, we can ping each of the groups to confirm they are on board with the migration plan.

### Steering Working Groups

* All official SDK groups --> Working Groups
* Registry --> Working Group
* Documentation --> Working Group
* Inspector --> Working Group
* Auth --> Interest Group + some WGs: client-registration, improve-devx, profiles, tool-scopes
* Agents --> Working Group \[Long Running / Async Tool Calls; unless we want an Agents IG on top of that?]
* Connection Lifetime --> Retire
* Streaming --> Retire
* Spec Compliance --> Retire (good idea but stale; would be good for someone to spearhead a new Working Group)
* Security --> Interest Group (perhaps with Security Best Practices WG?)
* Transports --> Interest Group
* Server Identity --> Working Group
* Governance --> Working Group (or Retire if no more work here?)

### Community Working Groups

* agent-comms --> Retire
* enterprise --> Interest Group (request a proposal to start)
* hosting --> Interest Group (request a proposal to start)
* load-balancing --> Retire
* model-awareness --> Working Group (request a proposal to start)
* search-tools (tool-filtering) --> Working Group
* server-identity --> merge with Steering equivalent
* security --> merge with Steering equivalent
* tool-interfaces --> Retire
* ui --> Interest Group
* schema-validation --> Retire (same as Steering equivalent)