# SEP-1303: Input Validation Errors as Tool Execution Errors
Source: https://modelcontextprotocol.io/seps/1303-input-validation-errors-as-tool-execution-errors

> [!NOTE]
>
> This SEP has reached Final status and is preserved as a historical record of
> the design as accepted. Changes made to the protocol after finalization are
> not reflected here. Refer to the [current
> specification](/specification/latest) and its changelog for authoritative
> requirements.

| Field | Value |
| - | - |
| **SEP** | 1303 |
| **Title** | Input Validation Errors as Tool Execution Errors |
| **Status** | Final |
| **Type** | Standards Track |
| **Created** | 2025-08-05 |
| **Author(s)** | [@fredericbarthelet](https://github.com/fredericbarthelet) |
| **Sponsor** | None |
| **PR** | [#1303](https://github.com/modelcontextprotocol/modelcontextprotocol/pull/1303) |

***

## Abstract

This SEP proposes treating tool input validation errors as Tool Execution Errors rather than Protocol Errors. This change would let language models receive validation feedback in their context window, so they can self-correct and complete tasks without human intervention, significantly improving task completion rates.

## Motivation

Language models can learn from tool input validation error messages and retry a `tools/call` request with corrected parameters, but only if the error feedback reaches their context window. Protocol Errors are caught at the application level by the MCP client. Only Tool Execution Errors, which are carried in the result of a JSON-RPC response, are forwarded to the model. Under the current specification, models cannot see validation messages reported as Protocol Errors and therefore cannot self-correct, which leads to repeated failures and a poor user experience.

### Problem Statement

Consider a flight booking tool that validates departure dates using the following `zod` validation schema:

```typescript theme={null}
departureDate: z.string()
  .regex(/^\d{2}\/\d{2}\/\d{4}$/, "date must be in dd/mm/yyyy format")
  .superRefine((dateStr, ctx) => {
    const date = parseDateFr(dateStr);
    if (date.getTime() < Date.now()) {
      ctx.addIssue({
        code: z.ZodIssueCode.custom,
        message:
          "Dates must be in the future. Current date is " +
          formatDateFr(new Date()),
      });
    }
    return true;
  })
  .describe("Departure date in dd/mm/yyyy format");
```

The tool's input JSON Schema can only describe the regex constraint. The programmatic check that rejects past dates depends on the current date and cannot be expressed in JSON Schema.
Even when a model provides a syntactically correct date that passes JSON Schema validation, there is no guarantee it will be in the future. When the resulting validation error is returned as a Protocol Error:

1. The model doesn't receive the error message explaining why the date was rejected
2. The model repeats the same mistake multiple times (e.g., when the user specifies only a day and month, or a relative date, Cursor typically sends a date in 2024 and repeats the same `tools/call` request 3 times without learning why the call fails)
3. The task fails despite the model being capable of correcting itself if given proper feedback
4. Users experience frustration and must manually intervene
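
The gap between what the schema advertises and what the tool enforces can be sketched as follows. This is a minimal illustration: the schema object and the helpers `matchesSchema` and `isPast` are hypothetical, and the fixed date 08/08/2025 is an assumption that keeps the output deterministic.

```typescript
// Hypothetical JSON Schema fragment a server could advertise for departureDate.
const departureDateSchema = {
  type: "string",
  pattern: "^\\d{2}/\\d{2}/\\d{4}$",
  description: "Departure date in dd/mm/yyyy format",
};

// Hypothetical helper: checks only the pattern the schema advertises.
function matchesSchema(value: string): boolean {
  return new RegExp(departureDateSchema.pattern).test(value);
}

// Hypothetical helper: the runtime check, which needs the current date.
function isPast(value: string, now: Date): boolean {
  const [day, month, year] = value.split("/").map(Number);
  return new Date(year, month - 1, day).getTime() < now.getTime();
}

const today = new Date(2025, 7, 8); // assumed current date: 08/08/2025
console.log(matchesSchema("12/12/2024")); // true
console.log(isPast("12/12/2024", today)); // true
```

A model that follows the advertised schema exactly can still be rejected, so the error message is its only way to discover the second rule.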

### Benefits of This Proposal

1. **Higher Task Completion Rates**: Models can self-correct validation errors without human intervention
2. **Better User Experience**: Reduced failures and faster task completion
3. **Leverages Model Capabilities**: Modern LLMs excel at understanding and responding to error messages
4. **Reduced API Calls**: Fewer retry attempts as models correct themselves on the first error

## Specification

### Current Behavior

The [tool errors specification](https://modelcontextprotocol.io/specification/2025-06-18/server/tools#error-handling) currently provides ambiguous guidance:

* "Invalid arguments" should be treated as a Protocol Error
* "Invalid input data" should be treated as a Tool Execution Error

This ambiguity leads to inconsistent implementations where valuable error feedback is lost.

### Proposed Change

Clarify the specification with the following changes:

1. Remove the "invalid arguments" category from **Protocol Errors**.
2. Use **Tool Execution Errors** for all tool argument validation failures, merging `invalid arguments` and `invalid input data` into a new `input validation errors` category.
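
The merge can be sketched as a single tool handler that reports malformed arguments and semantically invalid values through the same path. The names `ToolResult`, `validateBooking`, and `bookFlight` are hypothetical and not part of any SDK.

```typescript
// Hypothetical, simplified shape of a tools/call result.
type ToolResult = {
  content: { type: "text"; text: string }[];
  isError: boolean;
};

// Hypothetical validator: returns an error message, or null if args are valid.
function validateBooking(args: Record<string, unknown>, now: Date): string | null {
  const value = args.departureDate;
  // Missing or malformed.
  if (typeof value !== "string" || !/^\d{2}\/\d{2}\/\d{4}$/.test(value)) {
    return "date must be in dd/mm/yyyy format";
  }
  // Well formed but rejected.
  const [day, month, year] = value.split("/").map(Number);
  if (new Date(year, month - 1, day).getTime() < now.getTime()) {
    return "Dates must be in the future";
  }
  return null;
}

// Hypothetical handler: every validation failure becomes an isError result.
function bookFlight(args: Record<string, unknown>, now: Date): ToolResult {
  const problem = validateBooking(args, now);
  if (problem !== null) {
    return { content: [{ type: "text", text: problem }], isError: true };
  }
  return { content: [{ type: "text", text: "Flight booked" }], isError: false };
}

const currentDate = new Date(2025, 7, 8); // assumed current date: 08/08/2025
console.log(bookFlight({ departureDate: 20251212 }, currentDate).isError); // true
console.log(bookFlight({ departureDate: "12/12/2024" }, currentDate).isError); // true
console.log(bookFlight({ departureDate: "12/12/2025" }, currentDate).isError); // false
```

With one category, the server author no longer has to decide which side of the "arguments" versus "data" line a failure falls on.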

### Specification Text Changes

Update the error handling section to include:

```
## Error Handling

Tools use two error reporting mechanisms:

1. **Protocol Errors**: Standard JSON-RPC errors for issues like:

   - Unknown tools
   - Server errors

2. **Tool Execution Errors**: Reported in tool results with `isError: true`:
   - API failures
   - Input validation errors
   - Business logic errors
```
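
One way a server might apply this text is to map each of the five failure kinds to its reporting mechanism when building the JSON-RPC response. In this sketch, `ToolFailure`, `RpcReply`, `toReply`, and the `kind` labels are hypothetical, and using `-32602` (Invalid params) for unknown tools and `-32603` (Internal error) for server errors is an assumption, since the text above does not assign codes.

```typescript
// Hypothetical labels for the five failure kinds in the specification text.
type ToolFailure = {
  kind:
    | "unknown_tool"
    | "server_error"
    | "api_failure"
    | "input_validation"
    | "business_logic";
  message: string;
};

// A JSON-RPC response carries either an error or a result, never both.
type RpcReply =
  | { jsonrpc: "2.0"; id: number; error: { code: number; message: string } }
  | {
      jsonrpc: "2.0";
      id: number;
      result: { content: { type: "text"; text: string }[]; isError: true };
    };

function toReply(id: number, failure: ToolFailure): RpcReply {
  switch (failure.kind) {
    // Protocol Errors: JSON-RPC error objects (codes are assumed here).
    case "unknown_tool":
      return { jsonrpc: "2.0", id, error: { code: -32602, message: failure.message } };
    case "server_error":
      return { jsonrpc: "2.0", id, error: { code: -32603, message: failure.message } };
    // Tool Execution Errors: a result with isError set to true.
    case "api_failure":
    case "input_validation":
    case "business_logic":
      return {
        jsonrpc: "2.0",
        id,
        result: { content: [{ type: "text", text: failure.message }], isError: true },
      };
  }
}

const validationReply = toReply(1, { kind: "input_validation", message: "bad date" });
console.log("result" in validationReply); // true
```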

## Implementation

### Before (Protocol Error)

```typescript
// Model submits past date
request: {
  ...
  method: "tools/call",
  params: {
    name: "book_flight",
    arguments: {
      departureDate: "12/12/2024"  // Past date
    }
  }
}

// Server returns Protocol Error
response: {
  ...
  error: {
    code: -32602,
    message: "Invalid params"
  }
}

// Model retries blindly with another past date
// This cycle repeats until failure
```

### After (Tool Execution Error)

```typescript
// Model submits past date
request: {
  ...
  method: "tools/call",
  params: {
    name: "book_flight",
    arguments: {
      departureDate: "12/12/2024"  // Past date
    }
  }
}

// Server returns Tool Execution Error (visible to model)
response: {
  ...
  result: {
    content: [
      {
        type: "text",
        text: "Dates must be in the future. Current date is 08/08/2025"
      }
    ],
    isError: true
  }
}

// Model understands the error and corrects itself
request: {
  method: "tools/call",
  params: {
    name: "book_flight",
    arguments: {
      departureDate: "12/12/2025"  // Future date
    }
  }
}
```
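
The difference between the two exchanges can be simulated from the client's side. This sketch assumes a client that adds only tool results to the model's context; `stubModel`, `makeServer`, and `attemptsUntilBooked` are hypothetical stand-ins for a real model, server, and client loop.

```typescript
// Hypothetical, simplified tools/call response.
type CallReply =
  | { error: { code: number; message: string } }
  | { result: { content: { type: "text"; text: string }[]; isError: boolean } };

// Stand-in for a model: guesses 2024 unless the context reveals the current year.
function stubModel(context: string[]): string {
  const match = /Current date is \d{2}\/\d{2}\/(\d{4})/.exec(context.join("\n"));
  return "12/12/" + (match ? match[1] : "2024");
}

// Stand-in for a server: rejects the past date with the given reply.
function makeServer(rejection: CallReply): (date: string) => CallReply {
  return (date: string): CallReply =>
    date === "12/12/2024"
      ? rejection
      : { result: { content: [{ type: "text", text: "Booked" }], isError: false } };
}

// Returns the attempt number that succeeded, or null if all attempts failed.
function attemptsUntilBooked(
  server: (date: string) => CallReply,
  maxAttempts: number,
): number | null {
  const context: string[] = [];
  for (let attempt = 1; attempt <= maxAttempts; attempt++) {
    const reply = server(stubModel(context));
    if ("error" in reply) {
      continue; // Assumed: Protocol Errors stay in the client, unseen by the model.
    }
    if (!reply.result.isError) {
      return attempt;
    }
    // Tool Execution Errors are added to the model's context.
    context.push(reply.result.content.map((c) => c.text).join("\n"));
  }
  return null;
}

const beforeServer = makeServer({ error: { code: -32602, message: "Invalid params" } });
const afterServer = makeServer({
  result: {
    content: [
      { type: "text", text: "Dates must be in the future. Current date is 08/08/2025" },
    ],
    isError: true,
  },
});

console.log(attemptsUntilBooked(beforeServer, 3)); // null
console.log(attemptsUntilBooked(afterServer, 3)); // 2
```

The client loop is identical in both runs; only the server's choice of error mechanism changes the outcome.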

## Backwards Compatibility

This change is backwards compatible because it:

* Does not alter the protocol structure
* Only clarifies existing ambiguous behavior
* Maintains all existing error types and formats
* Improves behavior without breaking existing implementations

Servers implementing the clarified behavior will provide better model self-recovery while continuing to work with all existing clients.

## References

* [MCP Tools Error Handling Specification](https://modelcontextprotocol.io/specification/2025-06-18/server/tools#error-handling)
* [Better MCP tools/call Error Responses: Help Your AI Recover Gracefully](https://dev.to/alpic/better-mcp-toolscall-error-responses-help-your-ai-recover-gracefully-15c7)
* Related pull request: [https://github.com/modelcontextprotocol/typescript-sdk/pull/824](https://github.com/modelcontextprotocol/typescript-sdk/pull/824)