# SEP-1319: Decouple Request Payload from RPC Methods Definition
Source: https://modelcontextprotocol.io/seps/1319-decouple-request-payload-from-rpc-methods-definiti

> [!NOTE]
>
> This SEP has reached Final status and is preserved as a historical record of
> the design as accepted. Changes made to the protocol after finalization are
> not reflected here. Refer to the [current
> specification](/specification/latest) and its changelog for authoritative
> requirements.

| Field | Value |
| - | - |
| **SEP** | 1319 |
| **Title** | Decouple Request Payload from RPC Methods Definition |
| **Status** | Final |
| **Type** | Standards Track |
| **Created** | 2025-08-08 |
| **Author(s)** | [@kurtisvg](https://github.com/kurtisvg) |
| **Sponsor** | None |
| **PR** | [#1319](https://github.com/modelcontextprotocol/modelcontextprotocol/pull/1319) |

***

## Abstract

This SEP proposes a structural refactoring of the Model Context Protocol (MCP) specification. The core change is to define the payloads of requests (e.g., the parameters of `CallToolRequest`) as independent definitions and have the RPC method definitions refer to these models. This decouples the definition of the data payload from the definition of the remote procedure that transports it, leading to a clearer, more modular, and more maintainable specification.

## Motivation

The current MCP specification tightly couples the data payload of a request with the JSON-RPC method that transports it. This design presents several challenges:

* **Reduced Clarity:** It forces developers to mentally parse the JSON-RPC transport structure just to understand the core data being exchanged. This increases cognitive load and makes the specification difficult to read and implement correctly.
* **Hindered Maintainability:** Defining data structures inline prevents their reuse across different methods, leading to redundancy and making future updates to the protocol more complex and error-prone.
* **Tightly Coupled to JSON-RPC:** Most critically, this tight coupling to JSON-RPC is the primary blocker for defining bindings for other transport protocols. Supporting transports like **gRPC** (currently a [popular ask from the community](https://github.com/modelcontextprotocol/modelcontextprotocol/issues/966)) requires a transport-agnostic definition of MCP's request and response messages. The current structure makes this practically impossible.

By refactoring the specification to separate the data model (the "what") from the RPC method (the "how"), this proposal will create a clearer, more modular specification. This change will immediately improve the developer experience and, most importantly, pave the way for the future evolution of MCP across multiple transports.

## Specification

The proposal introduces the following principle: all data structures used as parameters (`params`) or results (`result`) for RPC methods should be defined as standalone, named schemas. The RPC method definitions then reference these schemas.
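
A minimal sketch of the principle applied to both sides of a call is shown here. The `example/echo` method and every type and function name in it are hypothetical and not part of MCP; envelope fields such as the JSON-RPC `id` are left out for brevity.

```ts
// Hypothetical method "example/echo"; none of these names exist in MCP.

// Standalone, named schema for the `params` payload.
interface EchoRequestParams {
  text: string;
}

// Standalone, named schema for the `result` payload.
interface EchoResult {
  echoed: string;
}

// The RPC definitions only reference the named schemas.
interface EchoRequest {
  method: "example/echo";
  params: EchoRequestParams;
}

interface EchoResponse {
  result: EchoResult;
}

// Core logic depends on the payload schemas alone.
function echo(params: EchoRequestParams): EchoResult {
  return { echoed: params.text };
}

// Thin adapter that unwraps the request and wraps the result.
function handleEcho(request: EchoRequest): EchoResponse {
  return { result: echo(request.params) };
}
```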

### Current Approach (Inline Definition)

The RPC method definition contains the full structure of its parameters and results. For example, `CallToolRequest` declares its `params` object inline.

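```ts
// `Request` is the schema's base request interface, defined elsewhere.
export interface CallToolRequest extends Request {
  method: "tools/call";
  // The payload is an anonymous type embedded in the method definition.
  params: {
    name: string;
    arguments?: { [key: string]: unknown };
  };
}
```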

### Proposed Approach (Decoupled Definition)

First, the data models for the request and response are defined as top-level schemas. This example shows only the request parameters.

```ts
/**
 * Parameters for a `tools/call` request.
 *
 * @category tools/call
 */
export interface CallToolRequestParams extends RequestParams {
  name: string;
  arguments?: { [key: string]: unknown };
}
```

The RPC method definition then becomes much simpler, since it only refers to these models by name.

```ts
export interface CallToolRequest extends Request {
  method: "tools/call";
  // The payload is now a reference to the standalone schema.
  params: CallToolRequestParams;
}
```
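
One practical effect is that code can handle the payload without the method wrapper. The sketch below validates each layer separately; the type guards (`isRecord`, `isCallToolRequestParams`, `isCallToolRequest`) are hypothetical helpers, and the base `Request` and `RequestParams` interfaces are omitted as a simplifying assumption.

```ts
// Simplification: the base Request and RequestParams interfaces are omitted.
interface CallToolRequestParams {
  name: string;
  arguments?: { [key: string]: unknown };
}

interface CallToolRequest {
  method: "tools/call";
  params: CallToolRequestParams;
}

// Hypothetical helper: true for non-null, non-array objects.
function isRecord(value: unknown): value is Record<string, unknown> {
  return typeof value === "object" && value !== null && !Array.isArray(value);
}

// Hypothetical guard for the payload; it knows nothing about the method.
function isCallToolRequestParams(
  value: unknown,
): value is CallToolRequestParams {
  return (
    isRecord(value) &&
    typeof value.name === "string" &&
    (value.arguments === undefined || isRecord(value.arguments))
  );
}

// Hypothetical guard for the method; it delegates the payload check.
function isCallToolRequest(value: unknown): value is CallToolRequest {
  return (
    isRecord(value) &&
    value.method === "tools/call" &&
    isCallToolRequestParams(value.params)
  );
}
```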

## Rationale

Separating payload definitions from the RPC method was chosen as the most direct and least disruptive way to achieve the goals outlined in the motivation.

This approach establishes a clear architectural boundary between two distinct concerns:

1. **The Data Layer:** The transport-agnostic payload definition (e.g., `CallToolRequestParams`), which represents the core information being exchanged.
2. **The Transport Layer:** The protocol-specific wrapper (e.g., the JSON-RPC `CallToolRequest` object), which describes how the data is sent.
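
The boundary between the two layers can be sketched as one payload type wrapped by two envelopes. The first follows the JSON-RPC 2.0 request shape. The second (`PathEnvelope`, with its `/example/CallTool` path) is a hypothetical stand-in for some other transport and is not a gRPC binding or anything this SEP defines; the function names are also illustrative.

```ts
// Data layer: transport-agnostic payload (base RequestParams omitted).
interface CallToolRequestParams {
  name: string;
  arguments?: { [key: string]: unknown };
}

// Transport layer 1: a JSON-RPC 2.0 request envelope.
interface JsonRpcCallTool {
  jsonrpc: "2.0";
  id: string | number;
  method: "tools/call";
  params: CallToolRequestParams;
}

// Transport layer 2: hypothetical envelope that routes by path.
interface PathEnvelope {
  path: string;
  message: CallToolRequestParams;
}

// Hypothetical helper: wraps the payload for JSON-RPC.
function toJsonRpc(
  id: string | number,
  params: CallToolRequestParams,
): JsonRpcCallTool {
  return { jsonrpc: "2.0", id, method: "tools/call", params };
}

// Hypothetical helper: wraps the same payload for the other transport.
function toPathEnvelope(params: CallToolRequestParams): PathEnvelope {
  return { path: "/example/CallTool", message: params };
}
```

Both envelopes share a single payload definition, so a field added to `CallToolRequestParams` would reach both without editing either wrapper.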

This architectural separation is superior to maintaining separate, parallel specifications for each transport (e.g., one for JSON-RPC, another for gRPC), which would introduce significant maintenance overhead and risk inconsistencies.

Crucially, this design refactors the specification document itself but intentionally **leaves the on-the-wire format unchanged**. This makes the proposal fully backward-compatible, requiring no changes from existing, compliant clients and servers. In short, the change lays the groundwork for future transports at no cost to the current ecosystem.

## Backward Compatibility

This proposal is a **non-breaking change** for existing implementations. It is a refactoring of the *specification document itself* and does not alter the on-the-wire JSON format of the protocol messages. A client or server that is compliant with the old specification structure will remain compliant with the new one, as the resulting JSON payloads are identical.
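
As a rough illustration, the sketch below builds the same message against the inline and the decoupled definitions and compares the serialized JSON. The interface names `InlineCallToolRequest` and `DecoupledCallToolRequest` and the `get_weather` tool are hypothetical, and the base `Request` and `RequestParams` interfaces are omitted.

```ts
// Hypothetical name for the old, inline definition (base Request omitted).
interface InlineCallToolRequest {
  method: "tools/call";
  params: {
    name: string;
    arguments?: { [key: string]: unknown };
  };
}

// Standalone payload schema (base RequestParams omitted).
interface CallToolRequestParams {
  name: string;
  arguments?: { [key: string]: unknown };
}

// Hypothetical name for the new, decoupled definition.
interface DecoupledCallToolRequest {
  method: "tools/call";
  params: CallToolRequestParams;
}

// "get_weather" is a hypothetical tool used only for illustration.
const inlineRequest: InlineCallToolRequest = {
  method: "tools/call",
  params: { name: "get_weather", arguments: { city: "Paris" } },
};

const weatherParams: CallToolRequestParams = {
  name: "get_weather",
  arguments: { city: "Paris" },
};
const decoupledRequest: DecoupledCallToolRequest = {
  method: "tools/call",
  params: weatherParams,
};

// Type names are erased at runtime, so both values serialize the same way.
const inlineJson = JSON.stringify(inlineRequest);
const decoupledJson = JSON.stringify(decoupledRequest);
console.log(inlineJson === decoupledJson); // prints true
```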

The primary impact is on developers who read the specification and on tools that parse the specification to generate code or documentation.
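
For such tools, the likely adjustment is following a reference where an inline object used to be. This minimal sketch assumes the tool reads a JSON Schema document that stores named schemas under `definitions` and points to them with local `$ref` values; that layout, and the `resolveNode` and `paramNames` helpers, are assumptions for illustration.

```ts
// Assumption: a small subset of JSON Schema, with types under "definitions".
interface SchemaNode {
  $ref?: string;
  type?: string;
  properties?: { [key: string]: SchemaNode };
}

interface SchemaDocument {
  definitions: { [name: string]: SchemaNode };
}

// Hypothetical helper: follows one level of local $ref, if present.
function resolveNode(doc: SchemaDocument, node: SchemaNode): SchemaNode {
  if (node.$ref === undefined) return node; // inline definition
  const match = /^#\/definitions\/(.+)$/.exec(node.$ref);
  const target = match ? doc.definitions[match[1]] : undefined;
  if (target === undefined) throw new Error(`Unresolved $ref: ${node.$ref}`);
  return target;
}

// Hypothetical helper: lists a request's parameter names in either layout.
function paramNames(doc: SchemaDocument, requestName: string): string[] {
  const params = doc.definitions[requestName]?.properties?.params;
  if (params === undefined) return [];
  return Object.keys(resolveNode(doc, params).properties ?? {});
}

const decoupledSchema: SchemaDocument = {
  definitions: {
    CallToolRequestParams: {
      type: "object",
      properties: { name: { type: "string" }, arguments: { type: "object" } },
    },
    CallToolRequest: {
      type: "object",
      properties: {
        method: { type: "string" },
        params: { $ref: "#/definitions/CallToolRequestParams" },
      },
    },
  },
};

// prints name,arguments
console.log(paramNames(decoupledSchema, "CallToolRequest").join(","));
```

Because `resolveNode` returns inline nodes unchanged, the same tool would handle both the old and the new structure.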