# SEP-1330: Elicitation Enum Schema Improvements and Standards Compliance
Source: https://modelcontextprotocol.io/seps/1330-elicitation-enum-schema-improvements-and-standards

> [!NOTE]
>
> This SEP has reached Final status and is preserved as a historical record of
> the design as accepted. Changes made to the protocol after finalization are
> not reflected here. Refer to the [current
> specification](/specification/latest) and its changelog for authoritative
> requirements.

| Field | Value |
| - | - |
| **SEP** | 1330 |
| **Title** | Elicitation Enum Schema Improvements and Standards Compliance |
| **Status** | Final |
| **Type** | Standards Track |
| **Created** | 2025-08-11 |
| **Author(s)** | chughtapan |
| **Sponsor** | None |
| **PR** | [#1330](https://github.com/modelcontextprotocol/modelcontextprotocol/pull/1330) |

***

## Abstract

This SEP proposes improvements to enum schema definitions in MCP, deprecating the non-standard `enumNames` property in favor of JSON Schema-compliant patterns, and introducing additional support for multi-select enum schemas in addition to single choice schemas. The new schemas have been validated against the JSON specification.

* **Schema Changes:** [https://github.com/modelcontextprotocol/modelcontextprotocol/pull/1148](https://github.com/modelcontextprotocol/modelcontextprotocol/pull/1148)
* **TypeScript SDK Changes:** [https://github.com/modelcontextprotocol/typescript-sdk/pull/1077](https://github.com/modelcontextprotocol/typescript-sdk/pull/1077)
* **Python SDK Changes:** [https://github.com/modelcontextprotocol/python-sdk/pull/1246](https://github.com/modelcontextprotocol/python-sdk/pull/1246)
* **Client Implementation:** [https://github.com/evalstate/fast-agent/pull/324/files](https://github.com/evalstate/fast-agent/pull/324/files)
* **Working Demo:** [https://asciinema.org/a/anBvJdqEmTjw0JkKYOooQa5Ta](https://asciinema.org/a/anBvJdqEmTjw0JkKYOooQa5Ta)

## Motivation

The existing schema for enums uses a non-standard approach to adding titles to enumerated values. It also limits enums in Elicitation (and in any other schema object that adopts `EnumSchema` in the future) to a single-selection model, even though asking the user to select multiple entries is a common pattern. In the UI, this is the difference between radio buttons (single selection) and checkboxes (multiple selection).

For these reasons, we propose the following minor, non-breaking changes to `EnumSchema` to improve the user and developer experience.

* Keep the existing `EnumSchema` as "Legacy"
  * It uses a non-standard approach for adding titles to enumerated values
  * Mark it as Legacy but still support it for now.
  * As per @dsp-ant When we have a proper deprecation strategy, we'll mark it deprecated
* Introduce the distinction between Untitled and Titled enums.
  * If the enumerated values are sufficient, no separate title need be specified for each value.
  * If the enumerated values are not optimal for display, a title may be specified for each value.
* Introduce the distinction between Single and Multi-select enums.
  * If only one value can be selected, a Single select schema can be used
  * If more than one value can be selected, a Multi-select schema can be used
* In `ElicitResponse`, add array as an `additionalProperty` type
  * Allows multiple selection of enumerated values to be returned to the server

## Specification

### 1. Mark Current `EnumSchema` with Non-Standard `enumNames` Property as "Legacy"

The current MCP specification uses a non-standard `enumNames` property for providing display names for enum values. We propose to mark `enumNames` property as legacy, suggest using `TitledSingleSelectEnum`, a standards compliant enum type we define below.

```typescript theme={null}
// Continue to support the current EnumSchema as Legacy

/**
 * Legacy: Use TitledSingleSelectEnumSchema instead.
 * This interface will be removed in a future version.
 */
export interface LegacyEnumSchema {
  type: "string";
  title?: string;
  description?: string;
  enum: string[];
  enumNames?: string[]; // Titles for enum values (non-standard, legacy)
}
```
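
A minimal sketch of how a legacy schema could be migrated to the titled form, pairing each `enum` value with the `enumNames` entry at the same index. The helper name `migrateLegacyEnum` is hypothetical, and falling back to the raw value when a name is missing is an assumption, not something this SEP specifies.

```typescript
interface LegacyEnumSchema {
  type: "string";
  title?: string;
  description?: string;
  enum: string[];
  enumNames?: string[];
}

interface TitledSingleSelectEnumSchema {
  type: "string";
  title?: string;
  description?: string;
  oneOf: Array<{ const: string; title: string }>;
}

// Hypothetical helper: replaces the parallel arrays with const/title pairs.
function migrateLegacyEnum(
  legacy: LegacyEnumSchema,
): TitledSingleSelectEnumSchema {
  const { enum: values, enumNames, ...rest } = legacy;
  return {
    ...rest, // type, title and description are copied unchanged
    oneOf: values.map((value, i) => ({
      const: value,
      // Assumption: use the value itself when no name is provided.
      title: enumNames?.[i] ?? value,
    })),
  };
}

const migrated = migrateLegacyEnum({
  type: "string",
  enum: ["#FF0000", "#00FF00"],
  enumNames: ["Red", "Green"],
});
console.log(migrated.oneOf);
```

Keeping each value next to its title removes the risk of the two arrays drifting out of alignment.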

### 2. Define Single Selection Enums (with Titled and Untitled varieties)

Enums may or may not need titles. When the enumerated values are human-readable and fine for display, an untitled schema using the JSON Schema keyword `enum` is simpler. Adding titles requires replacing the `enum` array with a `oneOf` array of objects that each carry a `const` and a `title`.

```typescript theme={null}
// Single select enum without titles
export type UntitledSingleSelectEnumSchema = {
  type: "string";
  title?: string;
  description?: string;
  enum: string[]; // Plain enum without titles
};

// Single select enum with titles
export type TitledSingleSelectEnumSchema = {
  type: "string";
  title?: string;
  description?: string;
  oneOf: Array<{
    const: string; // Enum value
    title: string; // Display name for enum value
  }>;
};

// Combined single selection enumeration
export type SingleSelectEnumSchema =
  UntitledSingleSelectEnumSchema | TitledSingleSelectEnumSchema;
```
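
One way a client might handle both varieties is to normalize them into a single list of value/label pairs before rendering. This is a sketch: `Choice` and `toChoices` are hypothetical names, and the schema type is trimmed to the fields the logic needs.

```typescript
// Trimmed for illustration: optional metadata fields are omitted.
type SingleSelectEnumSchema =
  | { type: "string"; enum: string[] }
  | { type: "string"; oneOf: Array<{ const: string; title: string }> };

// Hypothetical UI model: `value` is submitted, `label` is displayed.
interface Choice {
  value: string;
  label: string;
}

// Hypothetical helper.
function toChoices(schema: SingleSelectEnumSchema): Choice[] {
  if ("oneOf" in schema) {
    // Titled: the label comes from `title`.
    return schema.oneOf.map((o) => ({ value: o.const, label: o.title }));
  }
  // Untitled: the value doubles as the label.
  return schema.enum.map((v) => ({ value: v, label: v }));
}

const untitledChoices = toChoices({ type: "string", enum: ["Red"] });
const titledChoices = toChoices({
  type: "string",
  oneOf: [{ const: "#FF0000", title: "Red" }],
});
console.log(untitledChoices, titledChoices);
```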

### 3. Introduce Multiple Selection Enums (with Titled and Untitled varieties)

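Elicitation does not support arbitrary JSON types such as arrays and objects, so that clients can easily render the requested input. An array drawn from a fixed set of string values is still simple to display, so multiple-selection enumerations can be supported without giving up that simplicity.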

```typescript theme={null}
// Multiple select enums without titles
export type UntitledMultiSelectEnumSchema = {
  type: "array";
  title?: string;
  description?: string;
  minItems?: number; // Minimum number of items to choose
  maxItems?: number; // Maximum number of items to choose
  items: {
    type: "string";
    enum: string[]; // Plain enum without titles
  };
};

// Multiple select enums with titles
export type TitledMultiSelectEnumSchema = {
  type: "array";
  title?: string;
  description?: string;
  minItems?: number; // Minimum number of items to choose
  maxItems?: number; // Maximum number of items to choose
  items: {
    oneOf: Array<{
      const: string; // Enum value
      title: string; // Display name for enum value
    }>;
  };
};

// Combined Multiple select enumeration
export type MultiSelectEnumSchema =
  UntitledMultiSelectEnumSchema | TitledMultiSelectEnumSchema;
```
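
A minimal sketch of checking a selection against a multi-select schema: the count must respect `minItems` and `maxItems`, and every entry must be an allowed value. The function `isValidSelection` is hypothetical, titled options are read from `items.anyOf` as in the instance example later in this document, and in practice a JSON Schema validator could do this work instead.

```typescript
// Trimmed for illustration: optional metadata fields are omitted.
type MultiSelectEnumSchema = {
  type: "array";
  minItems?: number;
  maxItems?: number;
  items:
    | { type: "string"; enum: string[] }
    | { anyOf: Array<{ const: string; title: string }> };
};

// Hypothetical helper.
function isValidSelection(
  schema: MultiSelectEnumSchema,
  selected: string[],
): boolean {
  const { items, minItems, maxItems } = schema;
  if (minItems !== undefined && selected.length < minItems) return false;
  if (maxItems !== undefined && selected.length > maxItems) return false;
  // Allowed values are the `enum` entries or the `const` of each option.
  const allowed =
    "enum" in items ? items.enum : items.anyOf.map((o) => o.const);
  return selected.every((value) => allowed.includes(value));
}

const colorSchema: MultiSelectEnumSchema = {
  type: "array",
  minItems: 1,
  maxItems: 2,
  items: { type: "string", enum: ["Red", "Green", "Blue"] },
};
console.log(isValidSelection(colorSchema, ["Red", "Blue"])); // true
console.log(isValidSelection(colorSchema, [])); // false
```

The proposed types do not include `uniqueItems`, so this sketch accepts repeated values.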

### 4. Combine All Varieties as `EnumSchema`

The final `EnumSchema` is the union of the single-select, multi-select, and legacy schemas:

```typescript theme={null}
// Combined legacy, multiple, and single select enumeration
export type EnumSchema =
  SingleSelectEnumSchema | MultiSelectEnumSchema | LegacyEnumSchema;
```
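
The union has no dedicated discriminator field, so a consumer has to tell the varieties apart by shape. The sketch below shows one possible ordering of checks; `EnumKind`, its string labels, and `classifyEnum` are hypothetical, and treating a legacy schema without `enumNames` as untitled is an assumption.

```typescript
type TitledOption = { const: string; title: string };

// Trimmed for illustration: optional metadata fields are omitted.
type EnumSchema =
  | { type: "string"; enum: string[] }
  | { type: "string"; oneOf: TitledOption[] }
  | { type: "array"; items: { type: "string"; enum: string[] } }
  | { type: "array"; items: { anyOf: TitledOption[] } }
  | { type: "string"; enum: string[]; enumNames?: string[] };

// Hypothetical labels for the five varieties.
type EnumKind =
  | "untitled-single"
  | "titled-single"
  | "untitled-multi"
  | "titled-multi"
  | "legacy-titled";

// Hypothetical helper.
function classifyEnum(schema: EnumSchema): EnumKind {
  // `type` separates multi-select from single-select.
  if (schema.type === "array") {
    return "enum" in schema.items ? "untitled-multi" : "titled-multi";
  }
  if ("oneOf" in schema) return "titled-single";
  // Assumption: without `enumNames`, a legacy schema is treated as untitled.
  return "enumNames" in schema ? "legacy-titled" : "untitled-single";
}

console.log(classifyEnum({ type: "string", enum: ["Red"] })); // untitled-single
```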

### 5. Extend ElicitResult

The current elicitation result schema only allows primitive values in `content`. We extend it to include string arrays so that multi-select enums can return every selected value:

```typescript theme={null}
export interface ElicitResult extends Result {
  action: "accept" | "decline" | "cancel";
  content?: { [key: string]: string | number | boolean | string[] }; // string[] is new
}
```
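
Because a `content` value may now be a scalar or an array, a server needs to narrow the type before using it. A minimal sketch, in which `readMultiSelect` and the field names are hypothetical and the base `Result` interface is omitted to keep the block self-contained:

```typescript
// Simplified: the base `Result` interface is omitted here.
interface ElicitResult {
  action: "accept" | "decline" | "cancel";
  content?: { [key: string]: string | number | boolean | string[] };
}

// Hypothetical helper: returns the selected values, or undefined when the
// user did not accept or the field does not hold an array.
function readMultiSelect(
  result: ElicitResult,
  field: string,
): string[] | undefined {
  if (result.action !== "accept") return undefined;
  const value = result.content?.[field];
  return Array.isArray(value) ? value : undefined;
}

// Hypothetical field names.
const accepted: ElicitResult = {
  action: "accept",
  content: { colors: ["Red", "Blue"], nickname: "sam" },
};
console.log(readMultiSelect(accepted, "colors"));
```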

## Instance Schema Examples

### Single-Select Without Titles (No change)

```json theme={null}
{
  "type": "string",
  "title": "Color Selection",
  "description": "Choose your favorite color",
  "enum": ["Red", "Green", "Blue"],
  "default": "Green"
}
```

### Legacy Single-Select with Titles

```json theme={null}
{
  "type": "string",
  "title": "Color Selection",
  "description": "Choose your favorite color",
  "enum": ["#FF0000", "#00FF00", "#0000FF"],
  "enumNames": ["Red", "Green", "Blue"],
  "default": "#00FF00"
}
```

### Single-Select with Titles

```json theme={null}
{
  "type": "string",
  "title": "Color Selection",
  "description": "Choose your favorite color",
  "oneOf": [
    { "const": "#FF0000", "title": "Red" },
    { "const": "#00FF00", "title": "Green" },
    { "const": "#0000FF", "title": "Blue" }
  ],
  "default": "#00FF00"
}
```

### Multi-Select Without Titles

```json theme={null}
{
  "type": "array",
  "title": "Color Selection",
  "description": "Choose your favorite colors",
  "minItems": 1,
  "maxItems": 3,
  "items": {
    "type": "string",
    "enum": ["Red", "Green", "Blue"]
  },
  "default": ["Green"]
}
```

### Multi-Select with Titles

```json theme={null}
{
  "type": "array",
  "title": "Color Selection",
  "description": "Choose your favorite colors",
  "minItems": 1,
  "maxItems": 3,
  "items": {
    "anyOf": [
      { "const": "#FF0000", "title": "Red" },
      { "const": "#00FF00", "title": "Green" },
      { "const": "#0000FF", "title": "Blue" }
    ]
  },
  "default": ["Green"]
}
```
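
To show where these instance schemas are used, the sketch below embeds the titled multi-select schema in an elicitation request and maps the returned `const` values back to titles. The `elicitation/create` method with `message` and `requestedSchema` parameters comes from the base elicitation feature rather than this SEP; the `colors` field name, the message text, and the sample response are assumptions.

```typescript
const colorField = {
  type: "array",
  title: "Color Selection",
  minItems: 1,
  maxItems: 3,
  items: {
    anyOf: [
      { const: "#FF0000", title: "Red" },
      { const: "#00FF00", title: "Green" },
      { const: "#0000FF", title: "Blue" },
    ],
  },
};

// Assumption: JSON-RPC `jsonrpc` and `id` fields are omitted for brevity.
const elicitRequest = {
  method: "elicitation/create",
  params: {
    message: "Choose your favorite colors",
    requestedSchema: {
      type: "object",
      properties: { colors: colorField }, // hypothetical field name
      required: ["colors"],
    },
  },
};

// Sample response: the client returns `const` values, not titles.
const elicitResult = {
  action: "accept",
  content: { colors: ["#FF0000", "#0000FF"] },
};

// Look up each value's title, falling back to the value itself.
const chosenTitles = elicitResult.content.colors.map(
  (v) => colorField.items.anyOf.find((o) => o.const === v)?.title ?? v,
);
console.log(elicitRequest.method, chosenTitles.join(", "));
```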

## Rationale

1. **Standards Compliance**: Aligns with the official JSON Schema specification, so the patterns work with existing JSON Schema validators.
2. **Flexibility**: Supports both plain enums and enums with display names, for single and multiple selection.
3. **Client Implementation**: The reference client shows that the additional overhead of implementing a group of checkboxes versus a single checkbox is minimal: [https://github.com/evalstate/fast-agent/pull/324/files](https://github.com/evalstate/fast-agent/pull/324/files)
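
As a rough illustration of the client overhead, a text UI could share one code path for both selection models and branch only on how a pick updates the state. This is not the fast-agent implementation; `applyPick`, `renderRows`, and the marker characters are hypothetical.

```typescript
// Hypothetical helper: single-select replaces, multi-select toggles.
function applyPick(
  current: string[],
  value: string,
  multiple: boolean,
): string[] {
  if (!multiple) return [value];
  return current.includes(value)
    ? current.filter((v) => v !== value)
    : [...current, value];
}

// Hypothetical helper: "[x]" for checkboxes, "(x)" for radio buttons.
function renderRows(
  values: string[],
  selected: string[],
  multiple: boolean,
): string[] {
  const [left, right] = multiple ? ["[", "]"] : ["(", ")"];
  return values.map(
    (v) => `${left}${selected.includes(v) ? "x" : " "}${right} ${v}`,
  );
}

const picked = applyPick(["Red"], "Blue", true);
console.log(renderRows(["Red", "Green", "Blue"], picked, true).join("\n"));
```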

## Backwards Compatibility

The `LegacyEnumSchema` type maintains backwards compatibility during the migration period. Existing implementations using `enumNames` will continue to work until a protocol-wide deprecation strategy is implemented and this schema is removed.
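
Moving from the legacy form to the titled form changes only how titles are attached, not which values a client may return. A small sketch of that property, using the legacy and titled color examples above; `allowedValues` is a hypothetical helper.

```typescript
// Trimmed for illustration: optional metadata fields are omitted.
type LegacyOrTitled =
  | { type: "string"; enum: string[]; enumNames?: string[] }
  | { type: "string"; oneOf: Array<{ const: string; title: string }> };

// Hypothetical helper: the values a response may contain.
function allowedValues(schema: LegacyOrTitled): string[] {
  return "oneOf" in schema ? schema.oneOf.map((o) => o.const) : schema.enum;
}

const legacyValues = allowedValues({
  type: "string",
  enum: ["#FF0000", "#00FF00", "#0000FF"],
  enumNames: ["Red", "Green", "Blue"],
});
const titledValues = allowedValues({
  type: "string",
  oneOf: [
    { const: "#FF0000", title: "Red" },
    { const: "#00FF00", title: "Green" },
    { const: "#0000FF", title: "Blue" },
  ],
});
console.log(legacyValues.join() === titledValues.join()); // true
```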

## Reference Implementation

* **Schema Changes:** [https://github.com/modelcontextprotocol/modelcontextprotocol/pull/1148](https://github.com/modelcontextprotocol/modelcontextprotocol/pull/1148)
* **TypeScript SDK Changes:** [https://github.com/modelcontextprotocol/typescript-sdk/pull/1077](https://github.com/modelcontextprotocol/typescript-sdk/pull/1077)
* **Python SDK Changes:** [https://github.com/modelcontextprotocol/python-sdk/pull/1246](https://github.com/modelcontextprotocol/python-sdk/pull/1246)
* **Client Implementation:** [https://github.com/evalstate/fast-agent/pull/324/files](https://github.com/evalstate/fast-agent/pull/324/files)
* **Working Demo:** [https://asciinema.org/a/anBvJdqEmTjw0JkKYOooQa5Ta](https://asciinema.org/a/anBvJdqEmTjw0JkKYOooQa5Ta)

## Security Considerations

No security implications identified. This change is purely about schema structure and standards compliance.

## Appendix

### Validations

Using stored validations in the JSON Schema Validator at [https://www.jsonschemavalidator.net/](https://www.jsonschemavalidator.net/) we validate:

* All of the example instance schemas from this document against the proposed JSON meta-schema `EnumSchema` in the next section.
* Valid and invalid values against the example instance schemas from this document.

#### Legacy Single Selection

* `EnumSchema` validating a [legacy single select instance schema with titles](https://www.jsonschemavalidator.net/s/lsK7Bn0C)
* The legacy titled single select instance schema validating [a correct single selection](https://www.jsonschemavalidator.net/s/GSk7rnRe)
* The legacy titled single select instance schema validating [an incorrect single selection](https://www.jsonschemavalidator.net/s/3kYvxsVP)

#### Single Selection

* `EnumSchema` validating a [single select instance schema without titles](https://www.jsonschemavalidator.net/s/MBlHW5IQ)
* `EnumSchema` validating a [single select instance schema with titles](https://www.jsonschemavalidator.net/s/s38xt4JV)
* The untitled single select instance schema validating [a correct single selection](https://www.jsonschemavalidator.net/s/M0hkYoeG)
* The untitled single select instance schema invalidating [an incorrect single selection](https://www.jsonschemavalidator.net/s/3Try4BCt)
* The titled single select instance schema validating [a correct single selection](https://www.jsonschemavalidator.net/s/4oDbv9yt)
* The titled single select instance schema invalidating [an incorrect single selection](https://www.jsonschemavalidator.net/s/A2KlNzLH)

#### Multiple Selection

* `EnumSchema` validating the [multi-select instance schema without titles](https://www.jsonschemavalidator.net/s/4uc3Ndsq)
* `EnumSchema` validating the [multi-select instance schema with titles](https://www.jsonschemavalidator.net/s/TmkIqqXI)
* The untitled multi-select instance schema validating [a correct multiple selection](https://www.jsonschemavalidator.net/s/IE8Bkvtg)
* The untitled multi-select instance schema invalidating [an incorrect multiple selection](https://www.jsonschemavalidator.net/s/8tlqjUgW)
* The titled multi-select instance schema validating [a correct multiple selection](https://www.jsonschemavalidator.net/s/Nb1Rw1qa)
* The titled multi-select instance schema invalidating [an incorrect multiple selection](https://www.jsonschemavalidator.net/s/MRfyqrVC)

### JSON meta-schema

This is our proposal for the replacement of the current `EnumSchema` in the specification’s `schema.json`.

```json theme={null}
{
  "$schema": "https://json-schema.org/draft-07/schema",
  "definitions": {
    // New Definitions Follow
    "UntitledSingleSelectEnumSchema": {
      "type": "object",
      "properties": {
        "type": { "const": "string" },
        "title": { "type": "string" },
        "description": { "type": "string" },
        "enum": {
          "type": "array",
          "items": { "type": "string" },
          "minItems": 1
        }
      },
      "required": ["type", "enum"],
      "additionalProperties": false
    },

    "UntitledMultiSelectEnumSchema": {
      "type": "object",
      "properties": {
        "type": { "const": "array" },
        "title": { "type": "string" },
        "description": { "type": "string" },
        "minItems": {
          "type": "number",
          "minimum": 0
        },
        "maxItems": {
          "type": "number",
          "minimum": 0
        },
        "items": {
          "type": "object",
          "properties": {
            "type": { "const": "string" },
            "enum": {
              "type": "array",
              "items": { "type": "string" },
              "minItems": 1
            }
          },
          "required": ["type", "enum"],
          "additionalProperties": false
        }
      },
      "required": ["type", "items"],
      "additionalProperties": false
    },

    "TitledSingleSelectEnumSchema": {
      "type": "object",
      "required": ["type", "anyOf"],
      "properties": {
        "type": { "const": "string" },
        "title": { "type": "string" },
        "description": { "type": "string" },
        "anyOf": {
          "type": "array",
          "items": {
            "type": "object",
            "required": ["const", "title"],
            "properties": {
              "const": { "type": "string" },
              "title": { "type": "string" }
            },
            "additionalProperties": false
          }
        }
      },
      "additionalProperties": false
    },

    "TitledMultiSelectEnumSchema": {
      "type": "object",
      "required": ["type", "anyOf"],
      "properties": {
        "type": { "const": "array" },
        "title": { "type": "string" },
        "description": { "type": "string" },
        "anyOf": {
          "type": "array",
          "items": {
            "type": "object",
            "required": ["const", "title"],
            "properties": {
              "const": { "type": "string" },
              "title": { "type": "string" }
            },
            "additionalProperties": false
          }
        }
      },
      "additionalProperties": false
    },

    "LegacyEnumSchema": {
      "properties": {
        "type": {
          "type": "string",
          "const": "string"
        },
        "title": { "type": "string" },
        "description": { "type": "string" },
        "enum": {
          "type": "array",
          "items": { "type": "string" }
        },
        "enumNames": {
          "type": "array",
          "items": { "type": "string" }
        }
      },
      "required": ["enum", "type"],
      "type": "object"
    },

    "EnumSchema": {
      "oneOf": [
        { "$ref": "#/definitions/UntitledSingleSelectEnumSchema" },
        { "$ref": "#/definitions/UntitledMultiSelectEnumSchema" },
        { "$ref": "#/definitions/TitledSingleSelectEnumSchema" },
        { "$ref": "#/definitions/TitledMultiSelectEnumSchema" },
        { "$ref": "#/definitions/LegacyEnumSchema" }
      ]
    }
  }
}
```
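
The branches of `EnumSchema` overlap: `enumNames` is optional, so a plain `enum` schema satisfies both `UntitledSingleSelectEnumSchema` and `LegacyEnumSchema`. This matters for how the branches are combined, since `oneOf` requires exactly one matching branch while `anyOf` requires at least one. The sketch below uses hypothetical, simplified predicates in place of a real JSON Schema validator.

```typescript
type Candidate = Record<string, unknown>;

function isStringArray(value: unknown): value is string[] {
  return Array.isArray(value) && value.every((v) => typeof v === "string");
}

// Hypothetical, simplified check for LegacyEnumSchema.
function matchesLegacy(s: Candidate): boolean {
  return s["type"] === "string" && isStringArray(s["enum"]);
}

// Hypothetical, simplified check for UntitledSingleSelectEnumSchema.
// Rejecting `enumNames` stands in for `additionalProperties: false`.
function matchesUntitledSingle(s: Candidate): boolean {
  const values = s["enum"];
  return (
    s["type"] === "string" &&
    isStringArray(values) &&
    values.length >= 1 &&
    !("enumNames" in s)
  );
}

// Number of branches the candidate schema satisfies.
function countMatches(s: Candidate): number {
  return [matchesUntitledSingle, matchesLegacy].filter((m) => m(s)).length;
}

const matches = countMatches({ type: "string", enum: ["Red", "Green"] });
console.log("oneOf accepts:", matches === 1); // oneOf accepts: false
console.log("anyOf accepts:", matches >= 1); // anyOf accepts: true
```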