# SEP-1577: Sampling With Tools
Source: https://modelcontextprotocol.io/seps/1577--sampling-with-tools

Final

Standards Track

> [!NOTE]
>
> This SEP has reached Final status and is preserved as a historical record of
> the design as accepted. Changes made to the protocol after finalization are
> not reflected here. Refer to the [current
> specification](/specification/latest) and its changelog for authoritative
> requirements.

| Field | Value |
| - | - |
| **SEP** | 1577 |
| **Title** | Sampling With Tools |
| **Status** | Final |
| **Type** | Standards Track |
| **Created** | 2025-09-30 |
| **Author(s)** | Olivier Chafik ([@ochafik](https://github.com/ochafik)) |
| **Sponsor** | None |
| **PR** | [#1577](https://github.com/modelcontextprotocol/modelcontextprotocol/pull/1577) |

***

## Abstract

This SEP adds `tools` & `toolChoice` params to `sampling/createMessage` and soft-deprecates `includeContext` (fences `thisServer` & `allServers` behind a capability). This allows MCP servers to run their own agentic loops using the client's tokens (still under user supervision), and reduces the complexity of client implementations (context support becomes explicitly optional).

## Motivation

* [Sampling](https://modelcontextprotocol.io/specification/2025-06-18/client/sampling) doesn't support tool calling, although it's a cornerstone of modern agentic behaviour. Without explicit support for it, MCP servers that use Sampling must either emulate tool calling w/ complex prompting / custom parsing of the outputs, or limit themselves to simpler, non-agentic requests. Adding support for tool calling could unlock many novel use cases in the MCP ecosystem.

* Context inclusion is ambiguously defined (see [this doc](https://docs.google.com/document/d/1KUsloHpsjR4fdXdJuofb9jUuK0XWi88clbRm9sWE510/edit?tab=t.0#heading=h.edw7oyac2e87)), which makes sampling particularly tricky to implement fully. Along with the other precautions needed for sampling (unaffected by this SEP), this may have contributed to the [low adoption of the feature in clients](https://modelcontextprotocol.io/clients#feature-support-matrix) (the feature was introduced in the MCP Nov 2024 spec).

Please note some related work:

* [MCP Sampling](https://docs.google.com/document/d/1KUsloHpsjR4fdXdJuofb9jUuK0XWi88clbRm9sWE510/edit?tab=t.0#heading=h.5diekssgi3pq) (@jerome3o-anthropic): extremely similar proposal:
  * Adds the same tool semantics
  * Deprecates `includeContext` (the doc explains why its semantics are ambiguous)
  * (goes further to suggest explicit context sharing, which is out of scope for this proposal)
* [Allow Prompt/Sampling Messages to contain multiple content blocks. #198](https://github.com/modelcontextprotocol/modelcontextprotocol/pull/198)
  * In this PR we've made `{CreateMessageResult,SamplingMessage}.content` accept either a single content block or an array of content blocks. The `result.content` change is backwards incompatible but is required to support parallel tool calls. The `SamplingMessage.content` change then makes it much more natural to write a tool loop (see example in reference implementation: [toolLoopSampling.ts](https://github.com/modelcontextprotocol/typescript-sdk/blob/d372eff7a764c72619b15a9f31c2756fa402fa14/src/examples/server/toolLoopSampling.ts))

In the "Possible Follow ups" section below, we give examples of features that were kept out of scope for this SEP, but with which we took care to keep it reasonably compatible.

## Specification

### Overview

* Add traditional tool call support in [CreateMessageRequest](https://modelcontextprotocol.io/specification/2025-06-18/schema#createmessagerequest) w/ `tools` (w/ JSON schemas) & `toolChoice` params, requiring a server-side tool loop
  * Sampling may now yield ToolCallBlock responses
  * Server needs to call tools by itself
  * Server calls sampling again with ToolResultParamBlock to inject tool results
  * `toolChoice.mode` can be `“auto" | "required" | "none"` to allow common structured outputs use case (see below for possible follow up improvements)
  * Fenced by new capability (`sampling { tools {} }`)
* Fix/update underspecified strings in [CreateMessageResult](https://modelcontextprotocol.io/specification/2025-06-18/schema#createmessageresult):
  * `stopReason: "endTurn" | "stopSequence" | "toolUse" | "maxToken" | string` (explicit enums + open string for compat)
  * `role: "assistant"`
* Soft-deprecate [CreateMessageRequest.params.includeContext](https://modelcontextprotocol.io/specification/2025-06-18/schema#createmessagerequest) != `"none"` (now fenced by capability)
  * Incentivize context-free sampling implementation
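A minimal sketch of such a server-side tool loop, not the reference implementation. The types are trimmed versions of the schema in this SEP (text and tool blocks only, other request params omitted); `toolLoop`, `CreateMessage`, `ToolHandlers`, `maxTurns` and `fakeClient` are hypothetical names, and `createMessage` stands in for whatever sends `sampling/createMessage` to the client.

```typescript
// Trimmed versions of the SEP types (image / audio content omitted).
type TextContent = { type: "text"; text: string };
type ToolUseContent = { type: "tool_use"; id: string; name: string; input: object };
type ToolResultContent = {
  type: "tool_result";
  toolUseId: string;
  content: TextContent[];
  structuredContent: object;
  isError?: boolean;
};
type AssistantContent = TextContent | ToolUseContent;
type SamplingMessage =
  | { role: "user"; content: TextContent[] | ToolResultContent[] }
  | { role: "assistant"; content: AssistantContent[] };
type Tool = { name: string; inputSchema: object };
type Params = {
  messages: SamplingMessage[];
  tools: Tool[];
  toolChoice: { mode: "auto" | "required" | "none" };
};
type Result = { role: "assistant"; content: AssistantContent | AssistantContent[] };

// Hypothetical: transport to the client, and the server's own tool implementations.
type CreateMessage = (params: Params) => Promise<Result>;
type ToolHandlers = Record<string, (input: object) => object>;

async function toolLoop(
  createMessage: CreateMessage,
  tools: Tool[],
  handlers: ToolHandlers,
  question: string,
  maxTurns = 5, // Assumed safety bound, not part of the SEP.
): Promise<string> {
  const messages: SamplingMessage[] = [
    { role: "user", content: [{ type: "text", text: question }] },
  ];
  for (let turn = 0; turn < maxTurns; turn++) {
    const result = await createMessage({ messages, tools, toolChoice: { mode: "auto" } });
    const blocks = Array.isArray(result.content) ? result.content : [result.content];
    messages.push({ role: "assistant", content: blocks });

    const calls = blocks.filter((b): b is ToolUseContent => b.type === "tool_use");
    if (calls.length === 0) {
      // No tool requested: the text blocks are the final answer.
      return blocks.map((b) => (b.type === "text" ? b.text : "")).join("");
    }
    // Answer every (possibly parallel) call in a single user message.
    const results = calls.map((call): ToolResultContent => {
      const handler = handlers[call.name];
      const output = handler ? handler(call.input) : { error: `unknown tool ${call.name}` };
      return {
        type: "tool_result",
        toolUseId: call.id,
        content: [{ type: "text", text: JSON.stringify(output) }],
        structuredContent: output,
        isError: !handler,
      };
    });
    messages.push({ role: "user", content: results });
  }
  throw new Error("tool loop did not finish within maxTurns");
}

// Hypothetical client stub: asks for one tool call, then answers.
const fakeClient: CreateMessage = async ({ messages }) =>
  messages.length === 1
    ? {
        role: "assistant",
        content: [{ type: "tool_use", id: "call_1", name: "get_weather", input: { location: "London" } }],
      }
    : { role: "assistant", content: { type: "text", text: `done after ${messages.length} messages` } };

const weatherTools: Tool[] = [{ name: "get_weather", inputSchema: { type: "object" } }];
const weatherHandlers: ToolHandlers = { get_weather: () => ({ temperature: 20 }) };

toolLoop(fakeClient, weatherTools, weatherHandlers, "what is the temperature in london?")
  .then(console.log); // prints "done after 3 messages"
```

The client only runs inference here; tool execution and the conversation state stay on the server.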

### Protocol changes

* `sampling/createMessage`
  * ~~MUST throw an error when `includeContext is “thisServer” | “allServers”` but `clientCapabilities.sampling.context` is missing~~
  * MUST throw an error when `tool` or `toolChoice` are defined but `clientCapabilities.sampling.tools` is missing
  * Servers SHOULD avoid `[includeContext](https://modelcontextprotocol.io/specification/2025-06-18/schema#createmessagerequest)` != ‘none’`as values`“thisServer”`and`“allServers”\` may be removed in future spec releases.
  * `CreateMessageRequest.messages` MUST balance any “assistant” message w/ a `ToolUseContent` (and `id: $id1`) w/ a “user” message w/ a ToolResultContent (and `tool_result_id: $id1`)
    * Note: this is a requirement for Claude API implementation (parallel tool call must all be responded to in one go)
  * SamplingMessage with tool result content blocks MUST NOT contain other content types.
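The MUST rules above could be checked by a client roughly as follows. This is a sketch: `validateRequest` and its error strings are hypothetical, the block types are trimmed, and it assumes "balanced" means the results appear in the message immediately after the tool calls (one reading of the "in one go" note).

```typescript
// Trimmed content blocks: only the fields needed for validation.
type Block =
  | { type: "text"; text: string }
  | { type: "tool_use"; id: string }
  | { type: "tool_result"; toolUseId: string };
type Message = { role: "user" | "assistant"; content: Block | Block[] };
type Params = { messages: Message[]; tools?: object[]; toolChoice?: object };
type ClientCapabilities = { sampling?: { context?: object; tools?: object } };

const blocksOf = (m: Message): Block[] =>
  Array.isArray(m.content) ? m.content : [m.content];

// Hypothetical helper: returns one string per violated rule.
function validateRequest(params: Params, caps: ClientCapabilities): string[] {
  const errors: string[] = [];
  const usesTools = params.tools !== undefined || params.toolChoice !== undefined;
  if (usesTools && caps.sampling?.tools === undefined) {
    errors.push("sampling.tools capability missing");
  }
  params.messages.forEach((message, i) => {
    const blocks = blocksOf(message);
    const resultCount = blocks.filter((b) => b.type === "tool_result").length;
    if (resultCount > 0 && resultCount !== blocks.length) {
      errors.push(`message ${i} mixes tool results with other content`);
    }
    if (message.role !== "assistant") return;

    // Assumption: results must be in the very next message, from the user.
    const next = params.messages[i + 1];
    const replies = next && next.role === "user" ? blocksOf(next) : [];
    for (const b of blocks) {
      if (b.type !== "tool_use") continue;
      const id = b.id;
      if (!replies.some((r) => r.type === "tool_result" && r.toolUseId === id)) {
        errors.push(`tool_use ${id} has no matching tool_result`);
      }
    }
  });
  return errors;
}

// Two parallel calls, only one of which is answered.
const unbalanced: Params = {
  tools: [],
  messages: [
    { role: "assistant", content: [{ type: "tool_use", id: "a" }, { type: "tool_use", id: "b" }] },
    { role: "user", content: { type: "tool_result", toolUseId: "a" } },
  ],
};
console.log(validateRequest(unbalanced, { sampling: { tools: {} } }).join("\n"));
// prints "tool_use b has no matching tool_result"
```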

### Schema changes

* [ClientCapabilities](https://modelcontextprotocol.io/specification/2025-06-18/schema#clientcapabilities)

  ```typescript theme={null}
  interface ClientCapabilities {
    ...
    sampling?: {
      context?: object; // NEW: Allows CreateMessageRequest.params.includeContext != "none"
      tools?: object;   // NEW: Allows CreateMessageRequest.params.{tools,toolChoice}
    };
  }
  ```

* [CreateMessageRequest](https://modelcontextprotocol.io/specification/2025-06-18/schema#createmessagerequest) (use existing [Tool](https://modelcontextprotocol.io/specification/2025-06-18/schema#tool))

  ```typescript theme={null}
  interface CreateMessageRequest {
    method: “sampling/createMessage”;
    params: {
      ...
      messages: SamplingMessage[]; // Note: type updated, see below
      
      tools?: Tool[] // NEW (existing type)

      toolChoice?: ToolChoice // NEW
    };
  }

  interface ToolChoice { // NEW
    mode?: “auto” | "required" | "none";
    // disable_parallel_tool_use?: boolean; // Update (Nov 10): removed, see below
  }
  ```

  * Notes:
    * OpenAI vs. Anthropic API idioms to avoid parallel tool calls:
      * OpenAI: `parallel_tool_calls: false` (top-level param)
      * Anthropic: `tool_choice.disable_parallel_tool_use: true`
        * Preferred here, as the default value if unset is false (i.e. parallel tool calls are allowed)
    * OpenAI vs. Anthropic API re/ `tool_choice` `"none"` vs. `tools`:
      * OpenAI: `tools: [$Foo], tool_choice: "none"` forbids any tool call
        * Preferred behaviour here
      * Anthropic: `tools: [$Foo], tool_choice: {mode: "none"}` may still call tool `Foo`
    * Gemini vs. OAI / Anthropic re/ `disable_parallel_tool_use`:
      * The Gemini API currently has no way to disable parallel tool calls (unlike the OAI / Anthropic APIs). Removing this flag for now, to be reintroduced when Gemini has a way of supporting it. Otherwise, clients would get unexpected multiple tool calls (or, if implemented that way, unexpected failures / costly retries until a single tool call is emitted)
      * Gemini API's [Function calling modes](https://ai.google.dev/gemini-api/docs/function-calling?example=meeting#function_calling_modes) have an `ANY` value that should match the proposed `required`

* [SamplingMessage](https://modelcontextprotocol.io/specification/2025-06-18/schema#samplingmessage):

  ```typescript theme={null}
  /*
    BEFORE:
    
    interface SamplingMessage {
      content: TextContent | ImageContent | AudioContent
      role: Role;
    }
  */

  type SamplingMessage = UserMessage | AssistantMessage; // NEW

  type AssistantMessageContent =
    TextContent | ImageContent | AudioContent | ToolUseContent;
  type UserMessageContent =
    TextContent | ImageContent | AudioContent | ToolResultContent;
  interface AssistantMessage {
    // NEW
    role: "assistant";
    content: AssistantMessageContent | AssistantMessageContent[];
  }

  interface ToolUseContent {
    // NEW
    type: "tool_use";
    name: string;
    id: string;
    input: object;
  }

  interface UserMessage {
    // NEW
    role: "user";
    content: UserMessageContent | UserMessageContent[];
  }

  interface ToolResultContent {
    // NEW
    _meta?: { [key: string]: unknown };
    type: "tool_result";
    toolUseId: string;
    content: ContentBlock[];
    structuredContent: object;
    isError?: boolean;
  }
  ```

* Notes:
  * Differences between APIs in how tool calling uses roles vs. content types:
    * OpenAI: `role: "system" | "user" | "assistant" | "tool"` (where `tool` is for tool results). Tool calls are nested in assistant messages, whose content is then typically null, although some "OpenAI compatible" APIs accept non-null values
      * ```typescript theme={null}
        [
          { role: "user", content: "what is the temperature in london?" },
          {
            role: "assistant",
            content: "Let me use a tool...",
            tool_calls: [
              {
                id: "call_1",
                type: "function",
                function: {
                  name: "get_weather",
                  arguments: '{"location": "London"}',
                },
              },
            ],
          },
          {
            role: "tool",
            content: '{"temperature": 20, "condition": "sunny"}',
            tool_call_id: "call_1",
          },
        ];
        ```
    * Claude API: `role: "user" | "assistant"`, tool use and result are passed through specially-typed message content parts:
      * ```typescript theme={null}
        [
          {
            "role": "user",
            "content": [
              {
                "type": "text",
                "text": "what is the temperature in london?"
              }
            ]
          },
          {
            "role": "assistant",
            "content": [
              {
                "type": "text",
                "text": "Let me use a tool..."
              },
              {
                "type": "tool_use",
                "id": "call_1",
                "name": "get_weather",
                "input": {"location": "London"}
              }
            ]
          },
          {
            "role": "user",
            "content": [
              {
                "type": "tool_result",
                "tool_call_id": "call_1",
                "content": {"temperature": 20, "condition": "sunny"}
              }
            ]
          }
        ]
        ```
    * Gemini API:
      * `function` role (similar to OAI's `tool` role)
      * No tool call id concept ([function calling](https://ai.google.dev/gemini-api/docs/function-calling?example=meeting#parallel_function_calling)): Gemini requires tool results to be provided in the exact same order as the tool use parts. An implementation could generate the tool call ids and use them to reorder the tool results if needed.

* [CreateMessageResult](https://modelcontextprotocol.io/specification/2025-06-18/schema#createmessageresult)

  ```typescript theme={null}
  /*
    BEFORE:

    interface CreateMessageResult {
      _meta?: { [key: string]: unknown };
      content: TextContent | ImageContent | AudioContent;
      role: Role;
      stopReason?: string;
      [key: string]: unknown;
  }
  */
  interface CreateMessageResult {
    _meta?: { [key: string]: unknown };

    content: AssistantMessageContent | AssistantMessageContent[] // UPDATED

    role: "assistant"; // UPDATED

    stopReason?: “endTurn" | "stopSequence" | “toolUse" | “maxToken" | string // UPDATED

    [key: string]: unknown;
  }
  ```

  * Notes:
    * Backwards compatibility issue: returning CreateMessageResult.content as an array of contents OR a single content is problematic, so we propose:
      * `sampling/createMessage` MUST NOT return an array in `CreateMessageResult.content` before spec version Nov 2025.
        * This guarantees wire-level backwards-compatibility
      * Existing code that uses sampling may break w/ new SDK releases, as it will need to check whether `content` is an array or a single block and act accordingly.
      * This seems reasonable(?)
    * The `CreateMessageResult.stopReason` field is currently defined as an open `string`, and the spec only mentions `endTurn` as an example value.
    * OpenAI vs. Anthropic API idioms
      * Finish/stop reason
        * OpenAI’s [ChatCompletion](https://platform.openai.com/docs/api-reference/chat/object): `finish_reason: “stop” | “length” | “tool_use”` (…?)
        * [Anthropic](https://docs.claude.com/en/api/handling-stop-reasons): `stop_reason: “end_turn” | “max_tokens” | “stop_sequence” | “tool_use” | “pause_turn” | “refusal”`
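The schema notes above imply a few small adapters: normalizing single-or-array `content`, refusing arrays on pre-Nov 2025 spec versions, mapping provider stop reasons, and reordering tool results for order-based APIs such as Gemini. A sketch, where all function names and the `arraysAllowed` flag are hypothetical and the Anthropic-to-MCP mapping is an assumption based on the similar names:

```typescript
// Server side: treat single-block and array content uniformly.
function toBlocks<T>(content: T | T[]): T[] {
  return Array.isArray(content) ? content : [content];
}

// Client side: `arraysAllowed` (hypothetical) is false before spec version Nov 2025.
function toWireContent<T>(blocks: T[], arraysAllowed: boolean): T | T[] {
  if (blocks.length === 1) return blocks[0];
  if (!arraysAllowed) throw new Error("array content not allowed for this spec version");
  return blocks;
}

// Assumed mapping from Anthropic stop_reason values to the enum in this SEP.
const STOP_REASONS: Record<string, string> = {
  end_turn: "endTurn",
  stop_sequence: "stopSequence",
  tool_use: "toolUse",
  max_tokens: "maxToken",
};

// Unmapped values pass through, since stopReason stays an open string.
function toStopReason(providerReason: string): string {
  return STOP_REASONS[providerReason] ?? providerReason;
}

// Put results in the same order as the tool use blocks, matching on ids.
function orderResults<R extends { toolUseId: string }>(
  uses: { id: string }[],
  results: R[],
): R[] {
  return uses.map((use) => {
    const match = results.find((r) => r.toolUseId === use.id);
    if (!match) throw new Error(`missing result for ${use.id}`);
    return match;
  });
}

const ordered = orderResults(
  [{ id: "call_1" }, { id: "call_2" }],
  [{ toolUseId: "call_2" }, { toolUseId: "call_1" }],
);
console.log(ordered.map((r) => r.toolUseId).join(",")); // prints "call_1,call_2"
console.log(toStopReason("refusal")); // prints "refusal"
```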

## Possible Follow ups

These are out of scope for this SEP, but care was taken not to preclude them, so where appropriate we give examples of how they could be implemented on top of / after this SEP.

### Streaming support

See: [Streaming tool use results #117](https://github.com/modelcontextprotocol/modelcontextprotocol/issues/117)

This could be important for some longer-running use cases or when latency is important, but would play better w/ streaming support in MCP tools.

A possible way to implement this would be to use notifications w/ a payload, and possibly create a new method `sampling/createMessageStreamed`. Both should be orthogonal to this SEP (but we'd need to create delta types for results, similar to the streaming modes of inference APIs such as the Claude API and OpenAI API).
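To illustrate what such delta types might look like, here is a sketch that folds streamed deltas back into content blocks. None of these delta shapes (`text_delta`, `tool_use_start`, `tool_input_delta`, `index`, `chunk`) are defined by this SEP; they are hypothetical.

```typescript
// Hypothetical delta types; `index` is the position of the block in the final content array.
type Delta =
  | { type: "text_delta"; index: number; chunk: string }
  | { type: "tool_use_start"; index: number; id: string; name: string }
  | { type: "tool_input_delta"; index: number; chunk: string };

type Block =
  | { type: "text"; text: string }
  | { type: "tool_use"; id: string; name: string; input: object };

type Pending = { tool?: { id: string; name: string }; buffer: string };

function assemble(deltas: Delta[]): Block[] {
  const parts: Pending[] = [];
  for (const delta of deltas) {
    if (!parts[delta.index]) parts[delta.index] = { buffer: "" };
    const part = parts[delta.index];
    if (delta.type === "tool_use_start") {
      part.tool = { id: delta.id, name: delta.name };
    } else {
      part.buffer += delta.chunk; // Text, or a fragment of the tool input JSON.
    }
  }
  // Tool input is only valid JSON once all fragments have arrived.
  return parts.map((p): Block =>
    p.tool
      ? { type: "tool_use", ...p.tool, input: JSON.parse(p.buffer || "{}") }
      : { type: "text", text: p.buffer },
  );
}

const assembled = assemble([
  { type: "text_delta", index: 0, chunk: "Let me use " },
  { type: "text_delta", index: 0, chunk: "a tool..." },
  { type: "tool_use_start", index: 1, id: "call_1", name: "get_weather" },
  { type: "tool_input_delta", index: 1, chunk: '{"location":' },
  { type: "tool_input_delta", index: 1, chunk: '"London"}' },
]);
console.log(JSON.stringify(assembled));
```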

### Cache friendliness updates

Two bits needed here:

* Introduce cache awareness
  * Implicit caching guidelines phrased as SHOULDs
  * Explicit cache points and TTL semantics [as in the Claude API](https://docs.claude.com/en/docs/build-with-claude/prompt-caching)? (incl. beta behaviour for longer caching)
    * Pros: easy to implement *for at least 1 implementor (Anthropic)*
    * Cons: if hard to implement for others, unlikely to get approval.
  * “Whole prompt” / prompt-prefix cache w/ an explicit key [as in the OpenAI API](https://platform.openai.com/docs/api-reference/responses/create#responses-create-prompt_cache_key)?
    * Pros:
      * simpler for users (no need to think about where the shared prefix stops)
      * implicitly supports updating the cache (maybe even as subtree)
    * Cons: possibly harder to implement / less storage-efficient
* Introduce an `allowed_tools` feature to enable / disable tools w/o breaking context caching
  * Relevant to this SEP as we may want to merge this feature [under the `tool_choice` field, similar to what OpenAI did](https://platform.openai.com/docs/guides/function-calling).

    ```typescript theme={null}
    interface ToolChoice { // NEW
      mode?: “auto” | "required";
      allowed_tools?: string[]
    }
    ```
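A rough sketch of why `allowed_tools` could be cache-friendly, assuming tool definitions are part of the cached prompt prefix: the `tools` array stays identical across requests and only the allowlist changes. `callableTools` and the tool names are hypothetical.

```typescript
type Tool = { name: string; inputSchema: object };
type ToolChoice = { mode?: "auto" | "required"; allowed_tools?: string[] };
type ToolParams = { tools: Tool[]; toolChoice: ToolChoice & { allowed_tools: string[] } };

function callableTools({ tools, toolChoice }: ToolParams): string[] {
  const allowed = toolChoice.allowed_tools;
  return tools
    .map((tool) => tool.name)
    .filter((toolName) => allowed.includes(toolName));
}

// Hypothetical tools, declared once and sent unchanged on every turn.
const declared: Tool[] = [
  { name: "search", inputSchema: { type: "object" } },
  { name: "write_file", inputSchema: { type: "object" } },
];
const turn1: ToolParams = { tools: declared, toolChoice: { allowed_tools: ["search"] } };
const turn2: ToolParams = { tools: declared, toolChoice: { allowed_tools: ["search", "write_file"] } };

console.log(callableTools(turn1).join(",")); // prints "search"
console.log(callableTools(turn2).join(",")); // prints "search,write_file"
```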

### Allow client to call the server’s tools by itself in an agentic loop

From the server’s perspective, that would remove the need to call tools by itself / inject tool results in follow-up sampling calls.

The MCP server would just allowlist its own tools in the sampling request, w/ a dedicated tool definition such as:

```typescript theme={null}
{
  type: "server-tool"; // MCP tool from same server.
  name: string;
}
```

Pros:

* Safe, limited to that server’s tools.
* If we propagate the `mcp-session-id`, we can keep and leverage any server-side session context / caching
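On the client side, such references might be resolved against the tools that the requesting server already lists, as in this sketch. `resolveTools`, `serverTools` and the tool names are hypothetical, and rejecting unknown names is an assumed policy.

```typescript
type Tool = { name: string; inputSchema: object };
type ServerToolRef = { type: "server-tool"; name: string };

// `serverTools` (hypothetical) holds only the tools of the server that sent the request.
function resolveTools(entries: (Tool | ServerToolRef)[], serverTools: Tool[]): Tool[] {
  return entries.map((entry) => {
    if ("inputSchema" in entry) return entry; // Inline definition, used as-is.
    const tool = serverTools.find((t) => t.name === entry.name);
    // Assumed policy: a reference to anything else is an error.
    if (!tool) throw new Error(`unknown server tool: ${entry.name}`);
    return tool;
  });
}

const listedByServer: Tool[] = [
  { name: "get_weather", inputSchema: { type: "object" } },
  { name: "delete_data", inputSchema: { type: "object" } },
];
const resolved = resolveTools([{ type: "server-tool", name: "get_weather" }], listedByServer);
console.log(resolved.map((t) => t.name).join(",")); // prints "get_weather"
```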

### Allow client to call any other MCP servers’ tools by itself in an agentic loop

Although this sounds similar to the previous one (which allows only the same server’s tools), this option wouldn’t need a protocol change / could be done entirely by the client as an implementation detail of its sampling support.

The end user would allowlist tools from any other MCP server for use in a sampling request, without the server having to ask for anything. The client would e.g. display a tool selection UI as part of the sampling approval flow, auto-enabling tools from the same server by default.

Pros:

* Technically no spec change needed (if anything, mention this as a freedom clients have)
* Possibly similar to the intended semantics of [CreateMessageRequest.params.includeContext](https://modelcontextprotocol.io/specification/2025-06-18/schema#createmessagerequest) = `thisServer` / `allServers`
  * `CreateMessageRequest.params.allowImplicitToolCalls = "none" | "thisServer" | "allServers"`
    (assuming we wanted to give the server any control over this)

Cons:

* High potential for privacy leaks / abuse (a classifier might be needed to mitigate it)
  * If the user approves Gmail MCP tool usage / delegation by mistake, the server gets access to their private emails through sampling
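One way a client might combine the server's `allowImplicitToolCalls` value with the user's allowlist is sketched here. `implicitTools`, `approved` and the server / tool names are hypothetical; same-server tools are enabled by default as suggested above, while other servers' tools need explicit approval.

```typescript
type Scope = "none" | "thisServer" | "allServers";
type ServerTool = { server: string; name: string };

// `approved` (hypothetical) holds "server/tool" keys picked by the user in the approval UI.
function implicitTools(
  scope: Scope,
  requester: string,
  available: ServerTool[],
  approved: string[],
): ServerTool[] {
  if (scope === "none") return [];
  return available.filter((tool) => {
    if (tool.server === requester) return true; // Same server: enabled by default.
    return scope === "allServers" && approved.includes(`${tool.server}/${tool.name}`);
  });
}

const available: ServerTool[] = [
  { server: "weather", name: "get_weather" },
  { server: "gmail", name: "read_mail" },
];
// Even with "allServers", the Gmail tool stays hidden until the user approves it.
const exposed = implicitTools("allServers", "weather", available, []);
console.log(exposed.map((t) => t.name).join(",")); // prints "get_weather"
```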

### Allow server to list & call clients’ tools (client/server → p2p)

If we say the client can now expose tools that the server can call, it opens a set of possibilities:

* The client can “forward” other servers’ tools (maybe w/ some namespacing for seamless aggregation)
  * The server can then call these tools as part of its tool loop.
* Client & Server semantics start to lose weight, we enter a more peer-to-peer, symmetrical relationship
  * Client could also ask a server for sampling, while we’re at it
  * Symmetry at the protocol layer, but still directionality at the transport layer (e.g. for HTTP transport, direction of POST requests still matters)
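The namespacing idea for forwarded tools could be as simple as prefixing each tool with its origin server. In this sketch the `__` separator and both helpers are hypothetical, and server names are assumed not to contain the separator or end with an underscore.

```typescript
const SEPARATOR = "__"; // Hypothetical convention, not defined by MCP.

// Name under which the client advertises a forwarded tool.
function qualify(server: string, tool: string): string {
  return `${server}${SEPARATOR}${tool}`;
}

// Route an incoming call back to its origin server (split on the first separator).
function route(qualified: string): { server: string; tool: string } {
  const at = qualified.indexOf(SEPARATOR);
  if (at < 0) throw new Error(`not a forwarded tool: ${qualified}`);
  return { server: qualified.slice(0, at), tool: qualified.slice(at + SEPARATOR.length) };
}

// Two servers exposing the same tool name no longer collide.
console.log(qualify("docs", "search")); // prints "docs__search"
console.log(qualify("mail", "search")); // prints "mail__search"
```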

### Simplify structured outputs use case

A major use case of sampling is to get outputs that conform to a given schema.

This is possible in [OpenAI’s API](https://platform.openai.com/docs/guides/structured-outputs) for instance.

The most common workaround is to provide a single tool and set `tool_choice: "required"`, which guarantees the output is a tool call whose inputs conform to the tool’s input schema.
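With this SEP's params, that workaround might look like the following sketch. The tool name `submit_answer`, its `items` property and `extractInput` are hypothetical, other request params are omitted, and the reply is hard-coded rather than sampled.

```typescript
type Block =
  | { type: "text"; text: string }
  | { type: "tool_use"; id: string; name: string; input: object };

// The desired array has to be wrapped in a named property (hypothetical: `items`).
const structuredParams = {
  messages: [{ role: "user", content: { type: "text", text: "List five colours" } }],
  tools: [
    {
      name: "submit_answer", // Hypothetical tool, never actually executed.
      inputSchema: {
        type: "object",
        properties: { items: { type: "array", minItems: 5, maxItems: 100 } },
        required: ["items"],
      },
    },
  ],
  toolChoice: { mode: "required" },
};

// The structured output is the input of the forced tool call.
function extractInput(content: Block | Block[], toolName: string): object {
  const blocks = Array.isArray(content) ? content : [content];
  for (const block of blocks) {
    if (block.type === "tool_use" && block.name === toolName) return block.input;
  }
  throw new Error(`no call to ${toolName} in the result`);
}

// Hard-coded stand-in for CreateMessageResult.content.
const reply: Block = {
  type: "tool_use",
  id: "call_1",
  name: "submit_answer",
  input: { items: ["red", "green", "blue", "cyan", "pink"] },
};
const answer = extractInput(reply, structuredParams.tools[0].name);
console.log(JSON.stringify(answer));
```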

While this SEP proposes we enable this `"required"`-based workaround, as a follow-up it would be great to provide more explicit / simpler JSON schema support. This would also allow schema types that tool inputs don't accept (they must be an object w/ properties, so one has to pick at least a name for the output, which takes some thought and interacts w/ the prompting strategy):

```typescript theme={null}
interface CreateMessageRequest {
  method: “sampling/createMessage”;
  params: {
    messages: SamplingMessage[];
    ...
    format: {
      type: "json_schema",
      "schema": {
        "type": "array",
        "minItems": 5,
        "maxItems": 100
      }
    }
  }
```