# SEP-1613: Establish JSON Schema 2020-12 as Default Dialect for MCP
Source: https://modelcontextprotocol.io/seps/1613-establish-json-schema-2020-12-as-default-dialect-f

> [!NOTE]
>
> This SEP has reached Final status and is preserved as a historical record of
> the design as accepted. Changes made to the protocol after finalization are
> not reflected here. Refer to the [current
> specification](/specification/latest) and its changelog for authoritative
> requirements.

| Field | Value |
| - | - |
| **SEP** | 1613 |
| **Title** | Establish JSON Schema 2020-12 as Default Dialect for MCP |
| **Status** | Final |
| **Type** | Standards Track |
| **Created** | 2025-10-06 |
| **Author(s)** | Ola Hungerford |
| **Sponsor** | None |
| **PR** | [#1613](https://github.com/modelcontextprotocol/modelcontextprotocol/pull/1613) |

***

## Abstract

This SEP establishes JSON Schema 2020-12 as the default dialect for embedded schemas within MCP messages (tool `inputSchema`/`outputSchema` and elicitation `requestedSchema` fields). Schemas may explicitly declare alternative dialects via the `$schema` field. This resolves ambiguity that has caused compatibility issues between implementations.

## Motivation

The MCP specification does not explicitly state which JSON Schema version to use for embedded schemas. This has caused:

* Validation failures between clients and servers assuming different versions
* Implementation divergence across SDK ecosystems
* Developer uncertainty, forcing arbitrary version choices

Community discussion (GitHub Discussion #366, PR #655) revealed that implementations were split between draft-07 and 2020-12, with multiple maintainers and community members expressing a strong preference for 2020-12 as the default.

## Specification

### 1. Default Dialect

Embedded JSON schemas within MCP messages **MUST** conform to [JSON Schema 2020-12](https://json-schema.org/draft/2020-12/schema) when no `$schema` field is present.

### 2. Explicit Dialect Declaration

Schemas **MAY** include an explicit `$schema` field to declare a different dialect, or to state the default explicitly as in this example:

```json
{
  "$schema": "https://json-schema.org/draft/2020-12/schema",
  "type": "object",
  "properties": {
    "name": { "type": "string" }
  }
}
```
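The default and explicit-declaration rules combine into a single lookup. A minimal sketch, where `resolve_dialect` is a hypothetical helper name rather than part of any SDK:

```python
DEFAULT_DIALECT = "https://json-schema.org/draft/2020-12/schema"


def resolve_dialect(schema):
    """Hypothetical helper: return the dialect URI that governs a schema."""
    # An explicit declaration takes precedence over the default.
    if isinstance(schema, dict) and "$schema" in schema:
        return schema["$schema"]
    # No `$schema` (including boolean schemas such as `true`): use 2020-12.
    return DEFAULT_DIALECT


print(resolve_dialect({"type": "object"}))
# https://json-schema.org/draft/2020-12/schema
print(resolve_dialect({"$schema": "http://json-schema.org/draft-07/schema#"}))
# http://json-schema.org/draft-07/schema#
```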

### 3. Schema Validation Requirements

* Schemas **MUST** be valid according to their declared or default dialect
* The `inputSchema` field **MUST NOT** be `null`

**For tools with no parameters**, use one of these valid approaches:

* `true` - accepts any input (most permissive)
* `{}` - equivalent to `true`, accepts any input
* `{ "type": "object" }` - accepts any object with any properties
* `{ "type": "object", "additionalProperties": false }` - accepts only empty objects `{}`

**Example** for a tool with no parameters:

```json
{
  "name": "get_current_time",
  "description": "Returns the current server time",
  "inputSchema": {
    "type": "object",
    "additionalProperties": false
  }
}
```
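The four no-parameter forms differ only in which arguments they let through. The sketch below compares them using `accepts`, a hypothetical toy checker that understands just these forms and is not a substitute for a real validator; the sample arguments are made up for illustration.

```python
def accepts(schema, value):
    """Hypothetical toy checker covering only the no-parameter schema forms."""
    if schema is None:
        raise ValueError("inputSchema must not be null")
    if isinstance(schema, bool):
        return schema  # `true` accepts everything
    if schema.get("type") == "object" and not isinstance(value, dict):
        return False
    if schema.get("additionalProperties") is False and isinstance(value, dict):
        # Assumes no `properties` are declared, so every key is "additional".
        return len(value) == 0
    return True


schemas = [
    True,
    {},
    {"type": "object"},
    {"type": "object", "additionalProperties": False},
]
samples = [{}, {"tz": "UTC"}, 42]  # empty object, non-empty object, non-object

results = [[accepts(s, v) for v in samples] for s in schemas]
for row in results:
    print(row)
# [True, True, True]
# [True, True, True]
# [True, True, False]
# [True, False, False]
```

Only the last form rejects unexpected arguments, which suits a tool like `get_current_time` that takes none.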

### 4. Scope of Application

This specification applies to:

* `tools/list` response: `inputSchema` and `outputSchema`
* `prompts/elicit` request: `requestedSchema`
* Future MCP features embedding JSON Schema definitions
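One way to apply the rule uniformly is to collect every in-scope schema before validating. A rough sketch, assuming `payload` is either a `tools/list` result (with a `tools` array) or the params of an elicitation request; `embedded_schemas` is a hypothetical helper.

```python
def embedded_schemas(payload):
    """Hypothetical helper: yield (location, schema) for each in-scope schema."""
    # Assumed shape of a `tools/list` result: {"tools": [{...}, ...]}
    for tool in payload.get("tools", []):
        for field in ("inputSchema", "outputSchema"):
            if field in tool:  # skip fields the tool does not define
                yield f"{tool['name']}.{field}", tool[field]
    # Assumed shape of elicitation params: {"requestedSchema": {...}, ...}
    if "requestedSchema" in payload:
        yield "requestedSchema", payload["requestedSchema"]


result = {
    "tools": [
        {
            "name": "get_current_time",
            "inputSchema": {"type": "object", "additionalProperties": False},
        }
    ]
}
print([location for location, _ in embedded_schemas(result)])
# ['get_current_time.inputSchema']
```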

### 5. Implementation Requirements

**Servers MUST:**

* Generate schemas conforming to 2020-12 by default
* Include explicit `$schema` when using non-default dialects

**Clients MUST:**

* Validate schemas according to their declared dialect, or the default dialect if none is declared
* Support at least JSON Schema 2020-12
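The server and client requirements above can be sketched as a pair of functions. The names `declare_dialect` and `select_validator` are hypothetical, the registry values are placeholder strings standing in for real validator objects, and raising on an unsupported dialect is an assumption, since this SEP does not prescribe that behavior.

```python
DRAFT_2020_12 = "https://json-schema.org/draft/2020-12/schema"
DRAFT_07 = "http://json-schema.org/draft-07/schema#"


def declare_dialect(schema, dialect):
    """Hypothetical server helper: add `$schema` for non-default dialects."""
    if dialect == DRAFT_2020_12:
        return dict(schema)  # the default needs no declaration
    return {**schema, "$schema": dialect}


def select_validator(schema, validators):
    """Hypothetical client helper: pick the validator for a schema's dialect."""
    dialect = schema.get("$schema", DRAFT_2020_12)
    if dialect not in validators:
        # Assumption: fail loudly rather than validate with the wrong rules.
        raise ValueError(f"unsupported dialect: {dialect}")
    return validators[dialect]


# Placeholder registry; 2020-12 is the one entry every client must have.
registry = {DRAFT_2020_12: "validator-2020-12", DRAFT_07: "validator-draft-07"}

legacy = declare_dialect({"type": "object"}, DRAFT_07)
print(select_validator(legacy, registry))  # validator-draft-07
print(select_validator({"type": "object"}, registry))  # validator-2020-12
```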

## Rationale

### Why 2020-12?

1. **Ecosystem alignment**: The Python SDK (via Pydantic) and the Go SDK already use or prefer 2020-12
2. **Modern features**: Better validation and composition support than draft-07, such as `prefixItems` and `unevaluatedProperties`
3. **Community preference**: Multiple maintainers and community members in the PR #655 discussion advocated for 2020-12 over draft-07
4. **Current standard**: 2020-12 is the stable version as of 2025

### Why allow explicit declaration?

* Supports migration paths for existing schemas
* Provides flexibility without protocol changes
* Follows JSON Schema best practices

### Alternatives considered

* **Draft-07 as default**: Rejected after community feedback; older version with fewer capabilities
* **No default**: Rejected as unnecessarily verbose; every schema would need a boilerplate `$schema` field
* **Multiple equal versions**: Rejected; creates unpredictability and fragmentation

## Backward Compatibility

This is technically a **clarification**, not a breaking change:

* Existing schemas without `$schema` default to 2020-12
* Servers can add an explicit `$schema` during the transition
* Basic schemas (using only `type`, `properties`, and `required`) work across versions

**Migration may be needed for schemas assuming draft-07 by default:**

* Schemas using `dependencies` (→ `dependentSchemas` + `dependentRequired`)
* Schemas using array-form `items` for positional array validation (→ `prefixItems`)
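Both rewrites are mechanical. A minimal sketch that handles only the top level of a schema (a real migration would also recurse into subschemas); `migrate_keywords` and the sample property names are hypothetical.

```python
import copy


def migrate_keywords(schema):
    """Hypothetical helper: rewrite top-level draft-07 keywords for 2020-12."""
    out = copy.deepcopy(schema)
    # `dependencies` mixed two meanings; 2020-12 splits them by value type.
    for name, dep in out.pop("dependencies", {}).items():
        key = "dependentRequired" if isinstance(dep, list) else "dependentSchemas"
        out.setdefault(key, {})[name] = dep
    # Array-form `items` becomes `prefixItems`.
    if isinstance(out.get("items"), list):
        out["prefixItems"] = out.pop("items")
        # `items` then takes over the role of `additionalItems`.
        if "additionalItems" in out:
            out["items"] = out.pop("additionalItems")
    return out


print(migrate_keywords({"dependencies": {"card": ["address"]}}))
# {'dependentRequired': {'card': ['address']}}
print(migrate_keywords({"items": [{"type": "string"}], "additionalItems": False}))
# {'prefixItems': [{'type': 'string'}], 'items': False}
```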

**Migration strategy:** Add an explicit `"$schema": "http://json-schema.org/draft-07/schema#"` during the transition, then update the schema to use 2020-12 keywords.
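The first half of that strategy could be automated with a heuristic that pins only schemas that appear to rely on draft-07 forms. This is a rough sketch with hypothetical helper names; the scan does not distinguish keywords from property names, so its results need review.

```python
DRAFT_07 = "http://json-schema.org/draft-07/schema#"


def uses_draft07_forms(node):
    """Hypothetical heuristic: look for `dependencies` or array-form `items`."""
    if isinstance(node, dict):
        # Caveat: a property literally named "dependencies" also matches.
        if "dependencies" in node or isinstance(node.get("items"), list):
            return True
        return any(uses_draft07_forms(child) for child in node.values())
    if isinstance(node, list):
        return any(uses_draft07_forms(child) for child in node)
    return False


def pin_draft07(schema):
    """Hypothetical helper: declare draft-07 on undeclared legacy schemas."""
    if "$schema" not in schema and uses_draft07_forms(schema):
        return {"$schema": DRAFT_07, **schema}
    return schema


legacy = {"properties": {"pair": {"items": [{"type": "string"}]}}}
print("$schema" in pin_draft07(legacy))  # True
print("$schema" in pin_draft07({"type": "object"}))  # False
```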

## Reference Implementation

### SDK Implementations

**Python SDK** - Already compatible:

* Uses Pydantic for schema generation
* Pydantic v2 generates 2020-12 schemas by default via `.model_json_schema()`

**Go SDK** - Implemented 2020-12:

* Explicit 2020-12 implementation completed
* Confirmed by @samthanawalla in the PR #655 discussion

**Other SDKs:**

* May require updates, but the examples above suggest that straightforward or out-of-the-box options should exist. I can add more examples here, or we can open follow-up issues after acceptance.

## Security Implications

Establishing 2020-12 as the default dialect has no identified security implications. The clarification reduces ambiguity that could lead to validation mismatches between implementations, and the added predictability is a minor security improvement.

As with any dependency, implementations should use well-maintained JSON Schema validator libraries and keep them updated.

## Related Work

### [SEP-1330: Elicitation Enum Schema Improvements](https://github.com/modelcontextprotocol/modelcontextprotocol/issues/1330)

**SEP-1330** proposes deprecating the non-standard `enumNames` property in favor of patterns compliant with JSON Schema 2020-12. Establishing 2020-12 as the default dialect directly enables that work.

**Implementation Consideration:**\
The SEP-1330 discussion raised some concern about the complexity of parsing advanced JSON Schema features like `oneOf` and `anyOf`. However, these features are part of the JSON Schema standard, and implementations can stay compliant without hand-rolled parsing by relying on mature, well-tested validator libraries.
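To illustrate where `oneOf` comes in, one standards-compliant way to label enum values is a `oneOf` of `const`/`title` pairs. The sketch below assumes `enumNames` lists one label per `enum` value in the same order; the helper name and sample values are hypothetical, and SEP-1330 remains the source for the exact patterns it proposes.

```python
def enum_names_to_one_of(schema):
    """Hypothetical helper: replace `enum` + `enumNames` with a titled `oneOf`."""
    values, titles = schema["enum"], schema["enumNames"]
    # Assumption: the two arrays are parallel (same length, same order).
    if len(values) != len(titles):
        raise ValueError("enum and enumNames must have the same length")
    out = {k: v for k, v in schema.items() if k not in ("enum", "enumNames")}
    out["oneOf"] = [
        {"const": value, "title": title} for value, title in zip(values, titles)
    ]
    return out


converted = enum_names_to_one_of(
    {"type": "string", "enum": ["r", "g"], "enumNames": ["Red", "Green"]}
)
print(converted["oneOf"])
# [{'const': 'r', 'title': 'Red'}, {'const': 'g', 'title': 'Green'}]
```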

### [SEP-834: Full JSON Schema 2020-12 Support](https://github.com/modelcontextprotocol/modelcontextprotocol/issues/834)

This SEP establishes the foundation (default dialect) while SEP-834 addresses comprehensive support for 2020-12 features.

## Open Questions

The schema for the spec itself references `draft-07`, and the `typescript-json-schema` package we use to generate it supports only draft-07.

Options:

1. Update the schema generation script to patch its output to 2020-12 (this is what I did in the current PR)
2. Switch to a different schema generator that supports 2020-12
3. Leave it as-is, since it arguably doesn't conflict with the spec

Personally, I'd prefer (1) in the short term and (2) as a follow-up.
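As a rough idea of what option (1) could involve (a sketch, not the script from the PR), a post-processing step might swap the `$schema` URI, rename `definitions` to `$defs`, and update local references. It assumes the generated schema keeps its definitions at the top level and uses no other keywords that changed between the two drafts; `patch_to_2020_12` and the `Tool` definition are hypothetical.

```python
OLD_PREFIX, NEW_PREFIX = "#/definitions/", "#/$defs/"


def _rewrite_refs(node):
    """Return a copy of `node` with local `$ref` values pointed at `$defs`."""
    if isinstance(node, list):
        return [_rewrite_refs(child) for child in node]
    if not isinstance(node, dict):
        return node
    out = {}
    for key, value in node.items():
        if key == "$ref" and isinstance(value, str) and value.startswith(OLD_PREFIX):
            out[key] = NEW_PREFIX + value[len(OLD_PREFIX):]
        else:
            out[key] = _rewrite_refs(value)
    return out


def patch_to_2020_12(schema):
    """Hypothetical post-generation patch from draft-07 to 2020-12."""
    out = _rewrite_refs(schema)
    # Assumption: definitions appear only at the top level.
    if "definitions" in out:
        out["$defs"] = out.pop("definitions")
    out["$schema"] = "https://json-schema.org/draft/2020-12/schema"
    return out


generated = {
    "$schema": "http://json-schema.org/draft-07/schema#",
    "definitions": {"Tool": {"type": "object"}},
    "items": {"$ref": "#/definitions/Tool"},
}
patched = patch_to_2020_12(generated)
print(patched["items"])  # {'$ref': '#/$defs/Tool'}
```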