# SEP-1686: Tasks
Source: https://modelcontextprotocol.io/seps/1686-tasks

> [!NOTE]
>
> This SEP has reached Final status and is preserved as a historical record of
> the design as accepted. Changes made to the protocol after finalization are
> not reflected here. Refer to the [current
> specification](/specification/latest) and its changelog for authoritative
> requirements.

| Field | Value |
| - | - |
| **SEP** | 1686 |
| **Title** | Tasks |
| **Status** | Final |
| **Type** | Standards Track |
| **Created** | 2025-10-20 |
| **Author(s)** | Surbhi Bansal, Luca Chang |
| **Sponsor** | None |
| **PR** | [#1686](https://github.com/modelcontextprotocol/modelcontextprotocol/pull/1686) |

***

## Abstract

> This SEP is preserved as a historical record of the experimental tasks feature shipped in the `2025-11-25` specification. The code examples below are non-normative pseudocode written against the v1 SDKs. The draft specification moves tasks out of the core protocol and into the `io.modelcontextprotocol/tasks` extension ([SEP-2663](./2663-tasks-extension.md)).

This SEP improves support for task-based workflows in the Model Context Protocol (MCP). It introduces the **task primitive** and an associated **task ID**, which can be used to query the state and results of a task for up to a server-defined duration after the task has completed. The primitive is designed to augment other requests (such as tool calls), enabling call-now, fetch-later execution patterns across all requests on servers that support it.

## Motivation

The current MCP specification supports tool calls that execute a request and eventually receive a response. A tool call can also carry a progress token that integrates with MCP’s progress-tracking functionality, enabling host applications to receive status updates via notifications. However, a client has no way to explicitly request the status of a tool call, so if the server drops a call, the client cannot tell whether a response or notification will ever arrive. Similarly, a client has no way to explicitly retrieve the result of a tool call after it has completed. If the result was dropped, the client must call the tool again, which is undesirable for tools expected to take minutes or more. This is particularly relevant for MCP servers abstracting existing workflow-based APIs, such as AWS Step Functions, Workflows for Google Cloud, or APIs representing CI/CD pipelines, among other applications.

Today, individual MCP servers can approximate this behavior through tool design, with certain compromises. For example, a server that exposes a `long_running_tool` could support this pattern by splitting it into three separate tools:

1. `start_long_running_tool`: This would start the work represented by `long_running_tool` and return a tracking token of some kind, such as a job ID.
2. `get_long_running_tool_status(token)`: This would accept the tracking token and return the current status of the tool call, informing the caller whether the operation is still ongoing.
3. `get_long_running_tool_result(token)`: This would accept the tracking token and return the result of the tool call, if it is available.

Representing a tool in this way seems to solve the use case, but it introduces a new problem: tools are generally expected to be orchestrated by an agent, and agent-driven polling is both unnecessarily expensive and inconsistent, since it relies on prompt engineering to steer an agent to poll at all. In the original `long_running_tool` case, the client had no way of knowing if a response would ever be received, while in the `start_long_running_tool` case, the application has no way of knowing if the agent will orchestrate tools according to the specific contract of the server.

It is also impossible for the host application to take ownership of this orchestration, because tool-splitting is convention-based and may be implemented differently across MCP servers. One server may have three tools for one conceptual operation (as in our example), while another may have more for complex, multi-step operations.

On the other hand, if active task polling is not needed, existing MCP servers can fully wrap a workflow API in a single tool call that polls for a result. This introduces an undesirable implementation cost: such an MCP server exists only to poll other systems.

**Affected Customer Use Cases**
These concerns are backed by real use cases that Amazon has seen both internally and with its external customers (identities redacted where non-public):

**1. Healthcare & Life Sciences Data Analysis**
***Challenge:*** Amazon’s customers in the healthcare and life sciences industry are attempting to use MCP to wrap existing computational tools to analyze molecular properties and predict drug interactions, processing hundreds of thousands of data points per job from chemical libraries through multiple inference models simultaneously. These complex, multi-step workflows require a way to actively check statuses, as they take upwards of several hours, making retries undesirable.
***Current Workaround:*** Not yet determined.
***Impact:*** Prevents integration with real-time research workflows, prevents interactive drug discovery platforms, and blocks automated research pipelines. These customers are looking for best practices for workflow-based tool calls and have noted the lack of first-class support in MCP as a concern. Without a solution for long-running tool calls, they will likely forgo MCP and continue using their existing platforms.
***Ideal:*** Concurrent, pollable tool calls for operations that run for a few minutes, and some form of push notification system to avoid blocking their agents on analyses that take hours. This SEP supports the former use case and offers a framework that could be extended to support the latter.

**2. Enterprise Automation Platforms**
***Challenge:*** Amazon’s large enterprise customers are looking to develop internal MCP platforms to automate SDLC processes across their organizations, extending to sales, customer service, legal, HR, and cross-divisional teams. They report long-running agent and agent-tool interactions that support complex business process automation.
***Current Workaround:*** Not yet determined. Considering an application-level system outside of MCP backed by webhooks.
***Impact:*** Because the host application is unaware of tool execution state, complex business process automation is blocked and sophisticated multi-step operations are limited. These customers want to dispatch processes concurrently and collect their results later. They cite the lack of explicit late retrieval as a concern and are considering elaborate application-level notification systems as a possible workaround.
***Ideal:*** Built-in mechanisms for actively checking the status of ongoing work, so that customers do not need to implement notification systems specific to their own tool conventions.

**3. Code Migration Workflows**
**_Challenge_:** Amazon has automated code migration and transformation tools to perform upgrades across its own codebases and those of external customers, and is attempting to wrap those tools in MCP servers. These migrations analyze dependencies, transform code to avoid deprecated runtime features, and validate changes across multiple repositories. These migrations range from minutes to hours depending on migration scope, complexity, and validation requirements.
***Current Workaround:*** Developers implement manual tracking by splitting a job into `create` and `get` tools, forcing models to manage state and repeatedly poll for completion.
***Impact:*** Poor developer experience, because this hand-rolled polling mechanism must be replicated across many tools. One team had to debug an issue where the model would hallucinate job names if it hadn’t listed them first. Validating that this does not happen across many tools in a large toolset is time-consuming and error-prone.
***Ideal:*** Native polling of tool state at the data layer, so that a tool can be pushed to the background without blocking other tasks in the chat session, while still supporting deterministic polling and result retrieval. The team needs the same pattern across many tools in their MCP servers and wants a common solution, which this SEP directly supports.

**4. Test Execution Platforms**
***Challenge:*** Amazon’s internal test infrastructure executes comprehensive test suites including thousands of cases, integration tests across services, and performance benchmarks. They have built an MCP server wrapping this existing infrastructure.
***Current Workaround:*** For streaming test logs, the MCP server exposes a tool that can read a range of log lines, as it cannot effectively notify the client when the execution is complete. There is not yet any workaround for executing test runs.
***Impact:*** Cannot run a test suite and stream its logs simultaneously without a single hours-long tool call, which would time out on either the client or the server. This prevents agents from looking into test failures in an incomplete test run until the entire test suite has completed, potentially hours later.
***Ideal:*** Support host application-driven tool polling for intermediate results, so a client can be notified when a long-running tool is complete. This SEP does not fully support this use case (it does enable polling), but the Task execution model can be extended to do so, as discussed in the “Future Work” section.

**5. Deep Research**
***Challenge:*** Deep research tools spawn multiple research agents to gather and summarize information about topics, going through several rounds of search and conversation turns internally to produce a final result for the caller application. The tool takes an extended amount of time to execute, and it is not always clear if the tool is still executing.
***Current Workaround:*** The research tool is split into a separate `create` tool to create a report job and a `get` tool to get the status/result of that job later.
***Impact:*** When these tools are used with host applications, the agent sometimes fails to call the `get` tool repeatedly. In particular, it calls the tool once and then ends its conversation turn, claiming to be "waiting" before calling the tool again, and it cannot resume until it receives a new user message. This also complicates expiration times, as it is not possible to predict when the client will retrieve the result. Adding a `wait` tool for the model works around the issue, but prevents the model from doing anything else concurrently.
***Ideal:*** Support polling a tool call’s state in a deterministic way and notify the model when a result is ready, so the tool result can be immediately retrieved and deleted from the server. Other than notifying the model (a host application concern), this SEP fully supports this use case.

**6. Agent-to-Agent Communication (Multi-Agent Systems)**
***Challenge:*** One of Amazon’s internal multi-agent systems for customer question answering faces scenarios where agents require significant processing time for complex reasoning, research, or analysis. When agents communicate through MCP, slow agents cause cascading delays throughout this system, as agents are forced to wait on their peers to complete their work.
***Current Workaround:*** Not yet determined.
***Impact:*** This communication pattern creates cascading delays, prevents parallel agent processing, and degrades system responsiveness for other time-sensitive interactions.
***Ideal:*** Some method to allow agents to perform other work concurrently and get notified once long-running tasks complete. This SEP supports this use case by enabling host applications to implement background polling for select tool calls without blocking agents.

These use cases demonstrate that a mechanism to actively track tool calls and defer results is a real requirement for these types of MCP deployments in production environments.

**Integration with Existing Architectures**
Many workflow-driven systems already provide active execution-tracking capabilities with built-in status metadata, monitoring, and data retention policies. This proposal enables MCP servers to expose these existing APIs with thin MCP wrappers while maintaining their existing reliability.

**Benefits for Existing Architectures:**

* **Leverage Existing State Management:** Systems like AWS Step Functions, Workflows for Google Cloud, and CI/CD platforms already maintain execution state, logs, and results. MCP servers can expose these systems' existing APIs without pushing the responsibility of polling to a fallible agent.
* **Preserve Native Monitoring:** Existing monitoring, alerting, and observability tools continue to work unchanged. The execution happens almost entirely within the existing workflow-management system.
* **Reduce Implementation Overhead:** Server implementers don't need to build new state management, persistence, or monitoring infrastructure. They can focus on the MCP protocol mapping of their existing APIs to tasks.

This SEP simplifies integration with existing workflows and allows workflow services to keep managing their own state while delivering a quality customer experience, rather than offloading polling to agents or building MCP servers that do nothing but poll other services.

## Specification

This SEP introduces a mechanism for requestors (which can be either clients or servers, depending on the direction of communication) to augment their requests with **tasks**. Tasks are durable state machines that carry information about the underlying execution state of the request they wrap, and are intended for requestor polling and deferred result retrieval. Each task is uniquely identifiable by a requestor-generated **task ID**.

### 1. User Interaction Model

Tasks are designed to be **application-driven**. Receivers tightly control which requests (if any) support task-based execution and manage the lifecycles of those tasks, while requestors are responsible for augmenting requests with tasks and for polling for the results of those tasks.

Implementations are free to expose tasks through any interface pattern that suits their needs; the protocol itself does not mandate any specific user interaction model.

### 2. Capabilities

Servers and clients that support task-augmented requests **MUST** declare a `tasks` capability during initialization. The `tasks` capability is structured by request category, with boolean properties indicating which specific request types support task augmentation.

Refer to [https://github.com/modelcontextprotocol/modelcontextprotocol/pull/1732](https://github.com/modelcontextprotocol/modelcontextprotocol/pull/1732) for details.

### 3. Protocol Messages

#### 3.1. Creating Tasks

To create a task, requestors send a request with the `modelcontextprotocol.io/task` key included in `_meta`, with a `taskId` value representing the task ID. Requestors **MAY** include a `keepAlive` value indicating how long (in milliseconds) after completion the requestor would like the task results to be kept.

**Request:**

```json theme={null}
{
  "jsonrpc": "2.0",
  "id": 1,
  "method": "some_method",
  "params": {
    "_meta": {
      "modelcontextprotocol.io/task": {
        "taskId": "786512e2-9e0d-44bd-8f29-789f320fe840",
        "keepAlive": 60000
      }
    }
  }
}
```
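
As a non-normative sketch, a requestor could add this metadata to any outgoing request with a small helper. The `withTask` function and the simplified `JsonRpcRequest` type are hypothetical and are not SDK APIs; only the `_meta` key and its fields come from this SEP.

```typescript
const TASK_KEY = "modelcontextprotocol.io/task";

// Simplified, hypothetical request type (not an SDK type).
interface JsonRpcRequest {
  jsonrpc: "2.0";
  id: number | string;
  method: string;
  params?: { _meta?: Record<string, unknown>; [key: string]: unknown };
}

// Hypothetical helper: returns a copy of the request with task metadata added.
function withTask(request: JsonRpcRequest, taskId: string, keepAlive?: number): JsonRpcRequest {
  // keepAlive is optional, so leave it out entirely when it is not requested.
  const task = keepAlive === undefined ? { taskId } : { taskId, keepAlive };
  return {
    ...request,
    params: {
      ...request.params,
      // Keep any existing _meta entries alongside the task key.
      _meta: { ...request.params?._meta, [TASK_KEY]: task },
    },
  };
}

const augmented = withTask(
  { jsonrpc: "2.0", id: 1, method: "some_method" },
  "786512e2-9e0d-44bd-8f29-789f320fe840",
  60000,
);
```

Merging into `_meta` rather than overwriting it keeps other metadata, such as a progress token, attached to the request.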

#### 3.2. Getting Tasks

To retrieve the state of a task, requestors send a `tasks/get` request:

**Request:**

```json theme={null}
{
  "jsonrpc": "2.0",
  "id": 3,
  "method": "tasks/get",
  "params": {
    "taskId": "786512e2-9e0d-44bd-8f29-789f320fe840",
    "_meta": {
      "modelcontextprotocol.io/related-task": {
        "taskId": "786512e2-9e0d-44bd-8f29-789f320fe840"
      }
    }
  }
}
```

**Response:**

```json theme={null}
{
  "jsonrpc": "2.0",
  "id": 3,
  "result": {
    "taskId": "786512e2-9e0d-44bd-8f29-789f320fe840",
    "keepAlive": 30000,
    "pollFrequency": 5000,
    "status": "submitted",
    "_meta": {
      "modelcontextprotocol.io/related-task": {
        "taskId": "786512e2-9e0d-44bd-8f29-789f320fe840"
      }
    }
  }
}
```

#### 3.3. Retrieving Task Results

To retrieve the result of a completed task, requestors send a `tasks/result` request:

**Request:**

```json theme={null}
{
  "jsonrpc": "2.0",
  "id": 4,
  "method": "tasks/result",
  "params": {
    "taskId": "786512e2-9e0d-44bd-8f29-789f320fe840",
    "_meta": {
      "modelcontextprotocol.io/related-task": {
        "taskId": "786512e2-9e0d-44bd-8f29-789f320fe840"
      }
    }
  }
}
```

**Response:**

```json theme={null}
{
  "jsonrpc": "2.0",
  "id": 4,
  "result": {
    "content": [
      {
        "type": "text",
        "text": "Current weather in New York:\nTemperature: 72°F\nConditions: Partly cloudy"
      }
    ],
    "isError": false,
    "_meta": {
      "modelcontextprotocol.io/related-task": {
        "taskId": "786512e2-9e0d-44bd-8f29-789f320fe840"
      }
    }
  }
}
```
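
Taken together, `tasks/get` and `tasks/result` give the requestor a deterministic poll-then-fetch loop. The following is a minimal sketch, assuming a hypothetical `send` function that issues a JSON-RPC request and resolves with its `result`; the `pollForResult` name and the 1000 ms fallback interval are also assumptions.

```typescript
type TaskStatus =
  | "submitted" | "working" | "input_required"
  | "completed" | "failed" | "cancelled" | "unknown";

interface TaskState {
  taskId: string;
  status: TaskStatus;
  keepAlive: number | null;
  pollFrequency?: number;
  error?: string;
}

// Hypothetical transport: sends a request and resolves with its `result`.
type Send = (method: string, params: Record<string, unknown>) => Promise<unknown>;

const TERMINAL = new Set<TaskStatus>(["completed", "failed", "cancelled", "unknown"]);
const sleep = (ms: number) => new Promise<void>((resolve) => setTimeout(resolve, ms));

// Hypothetical helper; the 1000 ms default interval is an assumption.
async function pollForResult(send: Send, taskId: string, defaultIntervalMs = 1000): Promise<unknown> {
  const params = { taskId, _meta: { "modelcontextprotocol.io/related-task": { taskId } } };

  let state = (await send("tasks/get", params)) as TaskState;
  while (!TERMINAL.has(state.status)) {
    // Prefer the receiver's suggested interval when it provides one.
    await sleep(state.pollFrequency ?? defaultIntervalMs);
    state = (await send("tasks/get", params)) as TaskState;
  }

  // Results are only available for completed tasks.
  if (state.status !== "completed") {
    throw new Error(`Task ended as '${state.status}': ${state.error ?? "no details"}`);
  }
  return send("tasks/result", params);
}
```

Because the host application runs this loop, no model turn is spent deciding when to poll again.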

#### 3.4. Task Creation Notification

When a receiver creates a task, it **MUST** send a `notifications/tasks/created` notification to inform the requestor that the task has been created and polling can begin.

**Notification:**

```json theme={null}
{
  "jsonrpc": "2.0",
  "method": "notifications/tasks/created",
  "params": {
    "_meta": {
      "modelcontextprotocol.io/related-task": {
        "taskId": "786512e2-9e0d-44bd-8f29-789f320fe840"
      }
    }
  }
}
```

The task ID is conveyed through the `modelcontextprotocol.io/related-task` metadata key. The notification parameters are otherwise empty.

This notification resolves the race condition where a requestor might attempt to poll for a task before the receiver has finished creating it. By sending this notification immediately after task creation, the receiver signals that the task is ready to be queried via `tasks/get`.

Receivers that do not support tasks (and thus ignore task metadata in requests) will not send this notification, allowing requestors to fall back to waiting for the original request response.
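
One way a requestor might implement this fallback is to race the creation notification against the original response. In this sketch, `startTask`, `onNotification`, and `sendRequest` are hypothetical names, and the message type is simplified to the fields the race needs.

```typescript
const RELATED_TASK_KEY = "modelcontextprotocol.io/related-task";

// Simplified, hypothetical notification type.
interface IncomingNotification {
  method: string;
  params?: { _meta?: Record<string, { taskId?: string } | undefined> };
}

type Outcome<T> = { mode: "poll" } | { mode: "direct"; result: T };

// Callbacks waiting for notifications/tasks/created, keyed by task ID.
const waiters = new Map<string, () => void>();

// Hypothetical hook, called by the transport for each incoming notification.
function onNotification(message: IncomingNotification): void {
  if (message.method !== "notifications/tasks/created") return;
  const taskId = message.params?._meta?.[RELATED_TASK_KEY]?.taskId;
  if (taskId !== undefined) waiters.get(taskId)?.();
}

// Hypothetical helper: resolves with whichever signal arrives first.
async function startTask<T>(taskId: string, sendRequest: () => Promise<T>): Promise<Outcome<T>> {
  // Register before sending so an early notification is not missed.
  const created = new Promise<Outcome<T>>((resolve) => {
    waiters.set(taskId, () => resolve({ mode: "poll" }));
  });
  const answered = sendRequest().then((result): Outcome<T> => ({ mode: "direct", result }));
  try {
    return await Promise.race([created, answered]);
  } finally {
    waiters.delete(taskId);
  }
}
```

A `poll` outcome means `tasks/get` can be called safely, while a `direct` outcome means the response arrived first and no polling is needed.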

#### 3.5. Listing Tasks

To retrieve a list of tasks, requestors send a `tasks/list` request. This operation supports pagination.

**Request:**

```json theme={null}
{
  "jsonrpc": "2.0",
  "id": 5,
  "method": "tasks/list",
  "params": {
    "cursor": "optional-cursor-value"
  }
}
```

**Response:**

```json theme={null}
{
  "jsonrpc": "2.0",
  "id": 5,
  "result": {
    "tasks": [
      {
        "taskId": "786512e2-9e0d-44bd-8f29-789f320fe840",
        "status": "working",
        "keepAlive": 30000,
        "pollFrequency": 5000
      },
      {
        "taskId": "abc123-def456-ghi789",
        "status": "completed",
        "keepAlive": 60000
      }
    ],
    "nextCursor": "next-page-cursor"
  }
}
```
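
To collect every task, a requestor can echo each `nextCursor` back until the field is absent. A minimal sketch, assuming a hypothetical `listPage` callback that sends one `tasks/list` request (the type and function names are illustrative):

```typescript
interface TaskSummary {
  taskId: string;
  status: string;
  keepAlive: number | null;
  pollFrequency?: number;
}

interface ListTasksPage {
  tasks: TaskSummary[];
  nextCursor?: string;
}

// Hypothetical transport callback: sends one tasks/list request.
type ListPage = (params: { cursor?: string }) => Promise<ListTasksPage>;

// Hypothetical helper: follows cursors until the receiver stops returning one.
async function listAllTasks(listPage: ListPage): Promise<TaskSummary[]> {
  const all: TaskSummary[] = [];
  let cursor: string | undefined;
  do {
    // The first request omits the cursor; later ones pass it back unmodified.
    const page: ListTasksPage = await listPage(cursor === undefined ? {} : { cursor });
    all.push(...page.tasks);
    cursor = page.nextCursor;
  } while (cursor !== undefined);
  return all;
}
```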

#### 3.6. Deleting Tasks

To explicitly delete a task and its associated results, requestors send a `tasks/delete` request.

**Request:**

```json theme={null}
{
  "jsonrpc": "2.0",
  "id": 6,
  "method": "tasks/delete",
  "params": {
    "taskId": "786512e2-9e0d-44bd-8f29-789f320fe840",
    "_meta": {
      "modelcontextprotocol.io/related-task": {
        "taskId": "786512e2-9e0d-44bd-8f29-789f320fe840"
      }
    }
  }
}
```

**Response:**

```json theme={null}
{
  "jsonrpc": "2.0",
  "id": 6,
  "result": {
    "_meta": {
      "modelcontextprotocol.io/related-task": {
        "taskId": "786512e2-9e0d-44bd-8f29-789f320fe840"
      }
    }
  }
}
```

### 4. Behavior Requirements

These requirements apply to all parties that support receiving task-augmented requests.

#### 4.1. Task Support and Handling

1. Receivers that do not support task augmentation on a request **MUST** process the request normally, ignoring any task metadata in `_meta`.
2. Receivers that support task augmentation **MAY** choose which request types support tasks.

#### 4.2. Task ID Requirements

1. Task IDs **MUST** be string values.
2. Task IDs **SHOULD** be unique across all tasks controlled by the receiver.
3. The receiver of a request with a task ID in its `_meta` **MAY** validate that the provided task ID has not already been associated with a task controlled by that receiver.
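
A receiver that opts into uniqueness validation might check incoming IDs as in this sketch. `JsonRpcError`, `createTask`, and the in-memory map are hypothetical. The duplicate-ID code follows Section 7.1.

```typescript
// Hypothetical error type carrying a JSON-RPC error code.
class JsonRpcError extends Error {
  code: number;
  constructor(code: number, message: string) {
    super(message);
    this.code = code;
  }
}

// Hypothetical in-memory store of tasks controlled by this receiver.
const taskStore = new Map<string, { status: string }>();

function createTask(taskId: string): void {
  // Optional check: reject IDs already associated with another task.
  if (taskStore.has(taskId)) {
    throw new JsonRpcError(-32602, `Task ID already exists: ${taskId}`);
  }
  taskStore.set(taskId, { status: "submitted" });
}
```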

#### 4.3. Task Status Lifecycle

1. Tasks **MUST** begin in the `submitted` status when created.
2. Receivers **MUST** only transition tasks through the following valid paths:
   1. From `submitted`: may move to `working`, `input_required`, `completed`, `failed`, `cancelled`, or `unknown`
   2. From `working`: may move to `input_required`, `completed`, `failed`, `cancelled`, or `unknown`
   3. From `input_required`: may move to `working`, `completed`, `failed`, `cancelled`, or `unknown`
   4. Tasks in `completed`, `failed`, `cancelled`, or `unknown` status **MUST NOT** transition to any other status (terminal states)
3. Receivers **MAY** move directly from `submitted` to `completed` if execution completes immediately.
4. The `unknown` status is a terminal fallback state for unexpected error conditions. Receivers **SHOULD** use `failed` with an error message instead when possible.

**Task Status State Diagram:**

```mermaid theme={null}
stateDiagram-v2
    [*] --> submitted

    submitted --> working
    submitted --> input_required
    submitted --> terminal

    working --> input_required
    working --> terminal

    input_required --> working
    input_required --> terminal

    terminal --> [*]

    note right of terminal
        Terminal states:
        • completed
        • failed
        • cancelled
        • unknown
    end note
```
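
The lifecycle rules can be encoded as a lookup table so that a receiver rejects invalid moves in one place. The table below is transcribed from the rules in this section; the `transition` helper is a hypothetical illustration.

```typescript
type TaskStatus =
  | "submitted" | "working" | "input_required"
  | "completed" | "failed" | "cancelled" | "unknown";

const TERMINAL: readonly TaskStatus[] = ["completed", "failed", "cancelled", "unknown"];

// Allowed next states for each status; terminal states have none.
const TRANSITIONS: Record<TaskStatus, readonly TaskStatus[]> = {
  submitted: ["working", "input_required", ...TERMINAL],
  working: ["input_required", ...TERMINAL],
  input_required: ["working", ...TERMINAL],
  completed: [],
  failed: [],
  cancelled: [],
  unknown: [],
};

// Hypothetical helper: returns the new status or throws on an invalid move.
function transition(from: TaskStatus, to: TaskStatus): TaskStatus {
  if (!TRANSITIONS[from].includes(to)) {
    throw new Error(`Invalid task transition: ${from} -> ${to}`);
  }
  return to;
}
```

No status lists `submitted` as a destination, so a task can only be in that state at creation.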

#### 4.4. Input Required Status

1. When a receiver sends a request associated with a task (e.g., elicitation, sampling), the receiver **MUST** move the task to the `input_required` status.
2. The receiver **MUST** include the `modelcontextprotocol.io/related-task` metadata in the request to associate it with the task.
3. When the receiver receives all required responses, the task **MAY** transition out of `input_required` status (typically back to `working`).
4. If multiple related requests are pending, the task **SHOULD** remain in `input_required` status until all are resolved.
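
One way to satisfy these rules is to track outstanding request IDs per task and leave `input_required` only when none remain. This sketch uses a hypothetical `InputTracker` class, models only the two statuses involved, and assumes the task always returns to `working`.

```typescript
type RequestId = number | string;

// Hypothetical per-task tracker for related requests sent by the receiver.
class InputTracker {
  status: "working" | "input_required" = "working";
  private pending = new Set<RequestId>();

  // Called when an elicitation or sampling request is sent for this task.
  requestSent(id: RequestId): void {
    this.pending.add(id);
    this.status = "input_required";
  }

  // Called when a response arrives; IDs that were never sent are ignored.
  responseReceived(id: RequestId): void {
    if (this.pending.delete(id) && this.pending.size === 0) {
      // Assumption: resume work once the last pending request is resolved.
      this.status = "working";
    }
  }
}
```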

#### 4.5. Keep-Alive and Resource Management

1. Receivers **MAY** override the requested `keepAlive` duration.
2. Receivers **MUST** include the actual `keepAlive` duration (or `null` for unlimited) in `tasks/get` responses.
3. After a task reaches a terminal status (`completed`, `failed`, or `cancelled`) and its `keepAlive` duration has elapsed, receivers **MAY** delete the task and its results.
4. Receivers **MAY** include a `pollFrequency` value (in milliseconds) in `tasks/get` responses to suggest polling intervals. Requestors **SHOULD** respect this value when provided.
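
As an illustration, a receiver could override `keepAlive` by capping it and measure expiry from the moment the task became terminal. Both function names are hypothetical; Section 8.2 says receivers **SHOULD** enforce maximum `keepAlive` durations.

```typescript
// Cap the requested duration; a null cap means no limit.
function resolveKeepAlive(requested: number | undefined, cap: number | null): number | null {
  if (cap === null) return requested ?? null;
  return Math.min(requested ?? cap, cap);
}

// Hypothetical check: may the task and its results be deleted at time `now`?
// `terminalAt` is undefined while the task has not reached a terminal status.
function isPurgeable(terminalAt: number | undefined, keepAlive: number | null, now: number): boolean {
  if (terminalAt === undefined || keepAlive === null) return false;
  return now - terminalAt >= keepAlive;
}

// A 60000 ms request against an example 30000 ms cap.
const actualKeepAlive = resolveKeepAlive(60000, 30000); // 30000
```

A cap like this would produce the behavior in Sections 3.1 and 3.2, where the requestor asks for `60000` and `tasks/get` reports `30000`.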

#### 4.6. Result Retrieval

1. Receivers **MUST** only return results from `tasks/result` when the task status is `completed`.
2. Receivers **MUST** return an error if `tasks/result` is called for a task in any other status.
3. Requestors **MAY** call `tasks/result` multiple times for the same task while it remains available.
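
A receiver-side handler for these rules might look like the following sketch. The store and `handleTasksResult` are hypothetical; the error code and messages mirror the examples in Section 7.1.

```typescript
// Hypothetical stored task shape.
interface StoredTask {
  status: string;
  result?: Record<string, unknown>;
}

type Reply =
  | { result: Record<string, unknown> }
  | { error: { code: number; message: string } };

// Hypothetical tasks/result handler. It never removes the stored result,
// so repeated calls return the same value.
function handleTasksResult(store: Map<string, StoredTask>, taskId: string): Reply {
  const task = store.get(taskId);
  if (task === undefined) {
    return { error: { code: -32602, message: "Failed to retrieve task: Task not found" } };
  }
  if (task.status !== "completed") {
    const message = `Cannot retrieve result: Task status is '${task.status}', not 'completed'`;
    return { error: { code: -32602, message } };
  }
  // Return the original result, merged with the related-task metadata.
  const existingMeta = task.result?._meta as Record<string, unknown> | undefined;
  const _meta = { ...existingMeta, "modelcontextprotocol.io/related-task": { taskId } };
  return { result: { ...task.result, _meta } };
}
```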

#### 4.7. Associating Task-Related Messages

1. All requests, notifications, and responses related to a task **MUST** include the `modelcontextprotocol.io/related-task` key in their `_meta`, with the value set to an object with a `taskId` matching the associated task ID.
2. For example, an elicitation that a task-augmented tool call depends on **MUST** share the same related task ID with that tool call's task.
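
The association can be written on the sending side and read back on the receiving side. In this sketch, `tagWithTask` and `relatedTaskId` are hypothetical helpers that operate on a `params` or `result` object, and the elicitation payload is reduced to an illustrative `message` field.

```typescript
const RELATED_TASK_KEY = "modelcontextprotocol.io/related-task";

// A message body: `params` for requests and notifications, `result` for responses.
type MessageBody = { _meta?: Record<string, unknown>; [key: string]: unknown };

// Hypothetical helper: attaches the related-task key without dropping other metadata.
function tagWithTask(body: MessageBody, taskId: string): MessageBody {
  return { ...body, _meta: { ...body._meta, [RELATED_TASK_KEY]: { taskId } } };
}

// Hypothetical helper: returns the related task ID, or undefined if there is none.
function relatedTaskId(body: MessageBody): string | undefined {
  const related = body._meta?.[RELATED_TASK_KEY] as { taskId?: unknown } | undefined;
  return typeof related?.taskId === "string" ? related.taskId : undefined;
}

// The elicitation reuses the task ID of the tool call that depends on it.
const toolCallTaskId = "786512e2-9e0d-44bd-8f29-789f320fe840";
const elicitationParams = tagWithTask({ message: "Which region?" }, toolCallTaskId);
```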

#### 4.8. Task Cancellation

1. When a receiver receives a `notifications/cancelled` notification for the JSON-RPC request ID of a task-augmented request, the receiver **SHOULD** immediately move the task to the `cancelled` status and cease all processing associated with that task.
2. Due to the asynchronous nature of notifications, receivers **MAY** not cancel task processing instantaneously. Receivers **SHOULD** make a best-effort attempt to halt execution as quickly as possible.
3. If a `notifications/cancelled` notification arrives after a task has already reached a terminal status (`completed`, `failed`, `cancelled`, or `unknown`), receivers **SHOULD** ignore the notification.
4. After a task reaches `cancelled` status and its `keepAlive` duration has elapsed, receivers **MAY** delete the task and its metadata.
5. Requestors **MAY** send `notifications/cancelled` at any time during task execution, including when the task is in `input_required` status. If a task is cancelled while in `input_required` status, receivers **SHOULD** also disregard any pending responses to associated requests.
6. Because notifications do not provide confirmation of receipt, requestors **SHOULD** continue to poll with `tasks/get` after sending a cancellation notification to confirm the task has transitioned to `cancelled` status. If the task does not transition to `cancelled` within a reasonable timeframe, requestors **MAY** assume the cancellation was not processed.
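
Cancellation refers to the JSON-RPC request ID rather than the task ID, so a receiver needs a mapping between the two. A minimal receiver-side sketch, assuming a hypothetical `byRequestId` map and using an `AbortController` as one possible way to signal running work:

```typescript
type TaskStatus =
  | "submitted" | "working" | "input_required"
  | "completed" | "failed" | "cancelled" | "unknown";

const TERMINAL = new Set<TaskStatus>(["completed", "failed", "cancelled", "unknown"]);

// Hypothetical record; the work is assumed to observe `controller.signal`.
interface RunningTask {
  status: TaskStatus;
  controller: AbortController;
}

// Hypothetical index from JSON-RPC request ID to the task it created.
const byRequestId = new Map<number | string, RunningTask>();

// Hypothetical handler for notifications/cancelled.
function onCancelled(requestId: number | string): void {
  const task = byRequestId.get(requestId);
  // Ignore unknown requests and tasks that are already terminal.
  if (task === undefined || TERMINAL.has(task.status)) return;
  task.status = "cancelled";
  // Best effort: the work stops the next time it checks the signal.
  task.controller.abort();
}
```

Updating the status before the work has actually stopped lets the requestor's next `tasks/get` confirm the cancellation promptly.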

#### 4.9. Task Listing

1. Receivers **SHOULD** use cursor-based pagination to limit the number of tasks returned in a single response.
2. Receivers **MUST** include a `nextCursor` in the response if more tasks are available.
3. Requestors **MUST** treat cursors as opaque tokens and not attempt to parse or modify them.
4. If a task is retrievable via `tasks/get` for a requestor, it **MUST** be retrievable via `tasks/list` for that requestor.
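
This SEP leaves the cursor format to the receiver. One option, sketched below with hypothetical names, is keyset pagination over sorted task IDs, with cursors held on the receiver as opaque tokens. Only IDs are returned here for brevity, and `pageSize` is assumed to be at least 1.

```typescript
// Hypothetical store mapping each issued cursor to the last ID of its page.
const cursors = new Map<string, string>();

function listTaskIds(
  allIds: string[],
  pageSize: number,
  cursor?: string,
): { ids: string[]; nextCursor?: string } {
  let remaining = [...allIds].sort();
  if (cursor !== undefined) {
    const after = cursors.get(cursor);
    if (after === undefined) {
      // Unknown cursors are reported as Invalid params.
      throw Object.assign(new Error("Invalid cursor"), { code: -32602 });
    }
    remaining = remaining.filter((id) => id > after);
  }

  const ids = remaining.slice(0, pageSize);
  if (remaining.length <= pageSize) return { ids };

  // More tasks remain, so a nextCursor must be included.
  const nextCursor = `cursor-${cursors.size + 1}`;
  cursors.set(nextCursor, ids[ids.length - 1]);
  return { ids, nextCursor };
}
```

Unlike a numeric offset, a keyset cursor does not skip entries when earlier tasks expire between pages. A real receiver would also need to expire stored cursors.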

#### 4.10. Task Deletion

1. Receivers **MAY** accept or reject delete requests for any task at their discretion.
2. If a receiver accepts a delete request, it **SHOULD** delete the task and all associated results and metadata.
3. Receivers **MAY** choose not to support deletion at all, or only support deletion for tasks in certain statuses (e.g., only terminal statuses).
4. Requestors **SHOULD** delete tasks containing sensitive data promptly rather than relying solely on `keepAlive` expiration for cleanup.
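
For example, a receiver that only allows deleting terminal tasks might handle `tasks/delete` as follows. The handler name and store are hypothetical, and since this SEP does not assign error codes for `tasks/delete`, the sketch returns only an error message.

```typescript
const TERMINAL = new Set(["completed", "failed", "cancelled", "unknown"]);

type DeleteReply =
  | { result: { _meta: Record<string, { taskId: string }> } }
  | { error: { message: string } };

// Hypothetical handler implementing a "terminal statuses only" policy.
function handleTasksDelete(store: Map<string, { status: string }>, taskId: string): DeleteReply {
  const task = store.get(taskId);
  if (task === undefined) {
    return { error: { message: "Task not found" } };
  }
  if (!TERMINAL.has(task.status)) {
    return { error: { message: `Cannot delete task in status '${task.status}'` } };
  }
  // Assumption: results and metadata are stored in the same entry as the task.
  store.delete(taskId);
  return { result: { _meta: { "modelcontextprotocol.io/related-task": { taskId } } } };
}
```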

### 5. Message Flow

Refer to [https://github.com/modelcontextprotocol/modelcontextprotocol/issues/1686#issuecomment-3452378176](https://github.com/modelcontextprotocol/modelcontextprotocol/issues/1686#issuecomment-3452378176) for details.

### 6. Data Types

#### Task

A task represents the execution state of a request. The task metadata includes:

* `taskId`: Unique identifier for the task
* `keepAlive`: Time in milliseconds that results will be kept available after completion
* `pollFrequency`: Suggested time in milliseconds between status checks
* `status`: Current state of the task execution

#### Task Status

Tasks can be in one of the following states:

* `submitted`: The request has been received and queued for execution
* `working`: The request is currently being processed
* `input_required`: The request is waiting on additional input from the requestor
* `completed`: The request completed successfully and results are available
* `failed`: The task lifecycle itself encountered an error, unrelated to the associated request logic
* `cancelled`: The request was cancelled before completion
* `unknown`: A terminal fallback state for unexpected error conditions when the receiver cannot determine the actual task state

#### Task Metadata

When augmenting a request with task execution, the `modelcontextprotocol.io/task` key is included in `_meta`:

```json theme={null}
{
  "modelcontextprotocol.io/task": {
    "taskId": "786512e2-9e0d-44bd-8f29-789f320fe840",
    "keepAlive": 60000
  }
}
```

Fields:

* `taskId` (string, required): Client-generated unique identifier for the task
* `keepAlive` (number, optional): Requested duration in milliseconds to retain results after completion

#### Task Creation Notification

When a receiver creates a task, it sends a `notifications/tasks/created` notification to signal that the task is ready for polling. The notification params contain only `_meta`, with the task ID conveyed through the `modelcontextprotocol.io/related-task` metadata key:

```json theme={null}
{
  "jsonrpc": "2.0",
  "method": "notifications/tasks/created",
  "params": {
    "_meta": {
      "modelcontextprotocol.io/related-task": {
        "taskId": "786512e2-9e0d-44bd-8f29-789f320fe840"
      }
    }
  }
}
```

This notification enables requestors to begin polling without encountering race conditions where the task might not yet exist on the receiver.

#### Task Get Request

The `tasks/get` request retrieves the current state of a task:

```typescript theme={null}
// Interface name is illustrative
interface TaskGetParams {
  taskId: string; // The task identifier to query
}
```

#### Task Get Response

The `tasks/get` response includes:

```typescript theme={null}
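type TaskStatus = "submitted" | "working" | "input_required" | "completed" | "failed" | "cancelled" | "unknown";

// Interface name is illustrative
interface TaskGetResult {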
  taskId: string; // The task identifier
  status: TaskStatus; // Current task state
  keepAlive: number | null; // Actual retention duration in milliseconds, null for unlimited
  pollFrequency?: number; // Suggested polling interval in milliseconds
  error?: string; // Error message if status is "failed"
}
```

#### Task Result Request

The `tasks/result` request retrieves the result of a completed task:

```typescript theme={null}
// Interface name is illustrative
interface TaskResultParams {
  taskId: string; // The task identifier to retrieve results for
}
```

#### Task Result Response

The `tasks/result` response returns the original result that would have been returned by the request:

```typescript theme={null}
// Interface name is illustrative
interface TaskResult {
  // The structure matches the result type of the original request
  // For example, a tools/call task would return CallToolResult structure
  [key: string]: unknown;
}
```

The result structure depends on the original request type. The receiver returns the same result structure that would have been returned if the request had been executed without task augmentation.

#### Task List Request

The `tasks/list` request retrieves a list of tasks:

```typescript theme={null}
// Interface name is illustrative
interface TaskListParams {
  cursor?: string; // Optional cursor for pagination
}
```

#### Task List Response

The `tasks/list` response includes:

```typescript theme={null}
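type TaskStatus = "submitted" | "working" | "input_required" | "completed" | "failed" | "cancelled" | "unknown";

// Interface name is illustrative
interface TaskListResult {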
  tasks: Array<{
    taskId: string;           // The task identifier
    status: TaskStatus;       // Current task state
    keepAlive: number | null; // Retention duration in milliseconds, null for unlimited
    pollFrequency?: number;   // Suggested polling interval in milliseconds
    error?: string;           // Error message if status is "failed"
  }>;
  nextCursor?: string;        // Cursor for next page, absent if no more results
}
```

#### Related Task Metadata

All requests, responses, and notifications associated with a task **MUST** include the `modelcontextprotocol.io/related-task` key in `_meta`:

```json theme={null}
{
  "modelcontextprotocol.io/related-task": {
    "taskId": "786512e2-9e0d-44bd-8f29-789f320fe840"
  }
}
```

This associates messages with their originating task across the entire request lifecycle.

### 7. Error Handling

Tasks use two error reporting mechanisms:

1. **Protocol Errors**: Standard JSON-RPC errors for protocol-level issues
2. **Task Execution Errors**: Errors in the underlying request execution, reported through task status

#### 7.1. Protocol Errors

Receivers **MUST** return standard JSON-RPC errors for the following protocol error cases:

* Invalid or nonexistent `taskId` in `tasks/get`, `tasks/list`, or `tasks/result`: `-32602` (Invalid params)
* Invalid or nonexistent cursor in `tasks/list`: `-32602` (Invalid params)
* Request with a `taskId` that was already used for a different task (if the receiver validates task ID uniqueness): `-32602` (Invalid params)
* Attempting to retrieve result when task is not in `completed` status: `-32602` (Invalid params)
* Internal errors: `-32603` (Internal error)

Receivers **SHOULD** provide informative error messages to describe the cause of errors.

**Example: Task not found**

```json theme={null}
{
  "jsonrpc": "2.0",
  "id": 70,
  "error": {
    "code": -32602,
    "message": "Failed to retrieve task: Task not found"
  }
}
```

**Example: Task expired**

```json theme={null}
{
  "jsonrpc": "2.0",
  "id": 71,
  "error": {
    "code": -32602,
    "message": "Failed to retrieve task: Task has expired"
  }
}
```

> NOTE: Receivers are not obligated to retain task metadata indefinitely. A receiver that has purged an expired task may return a "not found" error for it and remain compliant.

**Example: Result requested for incomplete task**

```json theme={null}
{
  "jsonrpc": "2.0",
  "id": 72,
  "error": {
    "code": -32602,
    "message": "Cannot retrieve result: Task status is 'working', not 'completed'"
  }
}
```

**Example: Duplicate task ID (if receiver validates uniqueness)**

```json theme={null}
{
  "jsonrpc": "2.0",
  "id": 73,
  "error": {
    "code": -32602,
    "message": "Task ID already exists: 786512e2-9e0d-44bd-8f29-789f320fe840"
  }
}
```
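
A receiver might map these cases onto a `tasks/result` handler as sketched below. The in-memory store, the `StoredTask` shape, and the `expiresAt` field are assumptions made for illustration; the messages reuse the examples in this section.

```typescript theme={null}
const INVALID_PARAMS = -32602;

// Hypothetical receiver-side record; expiresAt is null when retention is unlimited.
interface StoredTask {
  status: string;
  expiresAt: number | null;
  result?: unknown;
}

type RpcOutcome = { result: unknown } | { error: { code: number; message: string } };

function handleTasksResult(
  store: Map<string, StoredTask>,
  taskId: string,
  now: number,
): RpcOutcome {
  const invalid = (message: string): RpcOutcome => ({ error: { code: INVALID_PARAMS, message } });

  const task = store.get(taskId);
  // Also covers expired tasks that have already been purged from the store.
  if (task === undefined) return invalid("Failed to retrieve task: Task not found");
  if (task.expiresAt !== null && now >= task.expiresAt) {
    return invalid("Failed to retrieve task: Task has expired");
  }
  if (task.status !== "completed") {
    return invalid(`Cannot retrieve result: Task status is '${task.status}', not 'completed'`);
  }
  return { result: task.result };
}
```

Because all three failures share the code `-32602`, the message is the only thing that tells them apart.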

#### 7.2. Task Execution Errors

When the underlying request fails during execution, the task moves to the `failed` status. The `tasks/get` response **SHOULD** include an `error` field with details about the failure:

```typescript theme={null}
{
  taskId: string;
  status: "failed";
  keepAlive: number | null;
  pollFrequency?: number;
  error?: string;  // Description of what went wrong
}
```

**Example: Task with execution error**

```json theme={null}
{
  "jsonrpc": "2.0",
  "id": 4,
  "result": {
    "taskId": "786512e2-9e0d-44bd-8f29-789f320fe840",
    "status": "failed",
    "keepAlive": 30000,
    "error": "Tool execution failed: API rate limit exceeded"
  }
}
```

For tasks that wrap requests with their own error semantics (like `tools/call` with `isError: true`), the task should still reach `completed` status, and the error information is conveyed through the result structure of the original request type.
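
The distinction can be sketched as a wrapper that looks only at whether execution produced a result, not at what the result contains. It assumes execution failures surface as thrown exceptions; `runAsTask` and `TaskOutcome` are hypothetical names.

```typescript theme={null}
// Hypothetical terminal outcome recorded for a task.
type TaskOutcome<T> =
  | { status: "completed"; result: T }
  | { status: "failed"; error: string };

async function runAsTask<T>(execute: () => Promise<T>): Promise<TaskOutcome<T>> {
  try {
    // Any returned value counts as completion, even one with isError: true.
    return { status: "completed", result: await execute() };
  } catch (err) {
    // Assumption: a thrown exception means the underlying request failed to execute.
    return { status: "failed", error: err instanceof Error ? err.message : String(err) };
  }
}
```

Under this model, a tool that returns `{ isError: true }` yields a `completed` task whose error is read from `tasks/result`, while a tool that throws yields a `failed` task whose error is read from `tasks/get`.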

### 8. Security Considerations

#### 8.1. Task Isolation and Access Control

1. Receivers **SHOULD** scope task IDs to prevent unauthorized access:
   1. Bind tasks to the session that created them (if sessions are supported)
   2. Bind tasks to the authentication context (if authentication is used)
   3. Reject `tasks/get`, `tasks/list`, or `tasks/result` requests for tasks from different sessions or auth contexts
2. Receivers that do not implement session or authentication binding **SHOULD** document this limitation clearly, as task results may be accessible to any requestor that can guess the task ID.
3. Receivers **SHOULD** implement rate limiting on:
   1. Task creation to prevent resource exhaustion
   2. Task status polling to prevent denial of service
   3. Task result retrieval attempts
   4. Task listing requests to prevent denial of service
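
These recommendations could be approximated with an ownership table and a rate limiter, as in the sketch below. `RequestContext`, its fields, and both classes are hypothetical, and fixed-window counting is just one possible rate-limiting technique; the SEP does not prescribe one.

```typescript theme={null}
// Hypothetical identity of the caller; either field may be absent.
interface RequestContext {
  sessionId?: string;
  authSubject?: string;
}

class TaskOwnership {
  private owners = new Map<string, RequestContext>();

  // Refuses to rebind an existing ID, so one requestor cannot take over another's task.
  bind(taskId: string, ctx: RequestContext): boolean {
    if (this.owners.has(taskId)) return false;
    this.owners.set(taskId, { ...ctx });
    return true;
  }

  canAccess(taskId: string, ctx: RequestContext): boolean {
    const owner = this.owners.get(taskId);
    return (
      owner !== undefined &&
      owner.sessionId === ctx.sessionId &&
      owner.authSubject === ctx.authSubject
    );
  }

  // Task IDs that a tasks/list response may include for this caller.
  visibleTo(ctx: RequestContext): string[] {
    return Array.from(this.owners.keys()).filter((id) => this.canAccess(id, ctx));
  }
}

// Fixed-window limiter: allows `limit` calls (assumed >= 1) per key per window.
class FixedWindowLimiter {
  private windows = new Map<string, { start: number; count: number }>();
  private limit: number;
  private windowMs: number;

  constructor(limit: number, windowMs: number) {
    this.limit = limit;
    this.windowMs = windowMs;
  }

  allow(key: string, now: number): boolean {
    const current = this.windows.get(key);
    if (current === undefined || now - current.start >= this.windowMs) {
      this.windows.set(key, { start: now, count: 1 });
      return true;
    }
    if (current.count >= this.limit) return false;
    current.count += 1;
    return true;
  }
}
```

If neither sessions nor authentication are in use, every context is empty and `canAccess` succeeds for any caller that knows the task ID, which is the limitation receivers are asked to document.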

#### 8.2. Resource Management

> WARNING: Task results may persist longer than the original request execution time. For sensitive operations, requestors should carefully consider the security implications of extended result retention and may want to retrieve results promptly and request shorter `keepAlive` durations.

1. Receivers **SHOULD**:
   1. Enforce limits on concurrent tasks per requestor
   2. Enforce maximum `keepAlive` durations to prevent indefinite resource retention
   3. Clean up expired tasks promptly to free resources
2. Receivers **SHOULD**:
   1. Document maximum supported `keepAlive` duration
   2. Document maximum concurrent tasks per requestor
   3. Implement monitoring and alerting for resource usage
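
A minimal sketch of the three enforcement points follows, with retention measured from the moment a task finishes. The limit values, the `TrackedTask` shape, and the function names are illustrative assumptions.

```typescript theme={null}
// Assumed limits; a real receiver would choose and document its own.
const MAX_KEEP_ALIVE_MS = 3600000;
const MAX_CONCURRENT_TASKS = 10;

// Hypothetical record; finishedAt is unset while the task is still running.
interface TrackedTask {
  requestor: string;
  keepAlive: number;
  finishedAt?: number;
}

// Clamps the requested retention; omitted values get the maximum.
function effectiveKeepAlive(requested: number | undefined): number {
  if (requested === undefined) return MAX_KEEP_ALIVE_MS;
  return Math.min(Math.max(requested, 0), MAX_KEEP_ALIVE_MS);
}

// Only unfinished tasks count toward the concurrency limit.
function canCreateTask(tasks: Map<string, TrackedTask>, requestor: string): boolean {
  let active = 0;
  tasks.forEach((task) => {
    if (task.requestor === requestor && task.finishedAt === undefined) active += 1;
  });
  return active < MAX_CONCURRENT_TASKS;
}

// Deletes finished tasks whose retention has elapsed and returns how many were removed.
function purgeExpired(tasks: Map<string, TrackedTask>, now: number): number {
  let removed = 0;
  tasks.forEach((task, taskId) => {
    if (task.finishedAt !== undefined && now - task.finishedAt >= task.keepAlive) {
      tasks.delete(taskId);
      removed += 1;
    }
  });
  return removed;
}
```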

#### 8.3. Audit and Logging

1. Receivers **SHOULD**:
   1. Log task creation, completion, and retrieval events for audit purposes
   2. Include session/auth context in logs when available
   3. Monitor for suspicious patterns (e.g., many failed task lookups, excessive polling)
2. Requestors **SHOULD**:
   1. Log task lifecycle events for debugging and audit purposes
   2. Track task IDs and their associated operations
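
As one possible form of monitoring, a receiver could scan its audit log for sessions with many recent failed lookups, which may indicate task ID guessing. The event names, log shape, window, and threshold in this sketch are all assumptions.

```typescript theme={null}
// Hypothetical audit log entry; `at` is a timestamp in milliseconds.
interface AuditEntry {
  at: number;
  kind: "created" | "completed" | "retrieved" | "lookup_failed";
  taskId: string;
  sessionId?: string;
}

// Assumed tuning values.
const WINDOW_MS = 60000;
const MAX_FAILED_LOOKUPS = 20;

// Returns sessions whose failed lookups in the last window exceed the threshold.
function suspiciousSessions(log: AuditEntry[], now: number): string[] {
  const failures = new Map<string, number>();
  for (const entry of log) {
    if (entry.kind !== "lookup_failed" || now - entry.at > WINDOW_MS) continue;
    // Entries without session context are grouped under one bucket.
    const key = entry.sessionId ?? "anonymous";
    failures.set(key, (failures.get(key) ?? 0) + 1);
  }
  return Array.from(failures.entries())
    .filter(([, count]) => count > MAX_FAILED_LOOKUPS)
    .map(([key]) => key);
}
```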

## Rationale

### Design Decision: Generic Task Primitive

The decision to implement tasks as a generic request augmentation mechanism (rather than tool-specific or method-specific) was made to maximize protocol simplicity and flexibility.

Tasks are designed to work with any request type in the MCP protocol, not just tool calls. This means that `resources/read`, `prompts/get`, `sampling/createMessage`, and any future request types can all be augmented with task metadata. This approach provides significant benefits over a tool-specific design.

From a protocol perspective, this design eliminates the need for separate task implementations per request type. Instead of defining different async patterns for tools versus resources versus prompts, a single set of task management methods (`tasks/get` and `tasks/result`) works uniformly across all request types. This uniformity reduces cognitive load for implementers and creates a consistent experience for applications using the protocol.

The generic design also provides implementation flexibility. Servers can choose which requests support task augmentation without requiring protocol changes or version negotiation. If a server doesn't support tasks for a particular request type, it simply ignores the task metadata and processes the request normally. This allows servers to add task support to requests incrementally, starting with high-value operations and expanding over time based on actual usage patterns.

Architecturally, tasks are treated as metadata rather than a separate execution model. They augment existing requests rather than replacing them. The original request/response flow remains intact: the request still eventually receives a response, and tasks only add a polling-based mechanism for result retrieval. This design ensures that related messages (such as elicitations during task execution) can be associated consistently via the `modelcontextprotocol.io/related-task` metadata key, regardless of the underlying request type.
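
A server-side dispatcher along these lines might look like the following sketch, which wraps any handler without knowing its request type. The record shape and all function names are assumptions for illustration.

```typescript theme={null}
// Key under which the requestor places task metadata.
const TASK_META_KEY = "modelcontextprotocol.io/task";

type RpcParams = { _meta?: Record<string, unknown>; [key: string]: unknown };

// Hypothetical record backing tasks/get and tasks/result.
interface TaskRecord {
  status: "submitted" | "working" | "completed" | "failed";
  result?: unknown;
  error?: string;
}

async function dispatch(
  method: string,
  params: RpcParams,
  handler: (params: RpcParams) => Promise<unknown>,
  taskMethods: Set<string>, // Methods for which this server supports tasks
  tasks: Map<string, TaskRecord>,
  notifyCreated: (taskId: string) => void, // Sends notifications/tasks/created
): Promise<unknown> {
  const meta = params._meta?.[TASK_META_KEY] as { taskId?: string } | undefined;
  const taskId = meta?.taskId;

  // No task metadata, or no task support for this method: process normally.
  if (taskId === undefined || !taskMethods.has(method)) return handler(params);

  tasks.set(taskId, { status: "submitted" });
  notifyCreated(taskId);
  tasks.set(taskId, { status: "working" });
  try {
    const result = await handler(params);
    tasks.set(taskId, { status: "completed", result });
    return result; // The original request still receives its response.
  } catch (err) {
    tasks.set(taskId, { status: "failed", error: err instanceof Error ? err.message : String(err) });
    throw err;
  }
}
```

Adding a method name to `taskMethods` is enough to extend task support to another request type.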

### Design Decision: Metadata-Based Augmentation

Task information is carried in `_meta` rather than in dedicated request parameters to maintain a clear separation of concerns between request semantics and execution tracking.

Task information is orthogonal to request semantics. The task ID and `keepAlive` duration don't affect what the request does; they only affect how the result is retrieved and retained. A `tools/call` request performs the same operation whether or not it includes task metadata, which only provides an alternative mechanism for accessing the result.

By placing task information in `_meta`, we create a clear architectural boundary between "what to execute" (request parameters) and "how to track execution" (task metadata). This boundary makes it easier for implementers to reason about the protocol. Request parameters define the operation being performed, while metadata covers orthogonal concerns such as progress tracking, task management, and other execution-related information.

This approach is also naturally backward compatible. Servers that don't support tasks can ignore the `_meta` content without breaking request processing. The request parameters remain valid and complete, so the operation can proceed normally. No protocol version negotiation is required, because the new functionality is purely additive.
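
To make the boundary concrete, the sketch below augments `tools/call` parameters with a task and shows that removing `_meta` recovers the original operation. Both helper names are assumptions.

```typescript theme={null}
// Key under which the requestor places task metadata.
const TASK_META_KEY = "modelcontextprotocol.io/task";

type RpcParams = { _meta?: Record<string, unknown>; [key: string]: unknown };

// Adds "how to track execution" without touching "what to execute".
function augmentWithTask(params: RpcParams, taskId: string, keepAlive: number): RpcParams {
  return { ...params, _meta: { ...params._meta, [TASK_META_KEY]: { taskId, keepAlive } } };
}

// What remains for a server that ignores _meta entirely.
function operationOnly(params: RpcParams): Record<string, unknown> {
  const { _meta, ...operation } = params;
  return operation;
}

const plainCall = { name: "analyze_dataset", arguments: { dataset: "large_file.csv" } };
const taskCall = augmentWithTask(plainCall, "client-abc-123", 3600000);

console.log(JSON.stringify(operationOnly(taskCall)) === JSON.stringify(plainCall)); // true
```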

SDKs can provide ergonomic abstractions over the task primitive while maintaining the separation of concerns, for example:

```typescript theme={null}
// === MCP SDK (Pseudocode based loosely on modelcontextprotocol/typescript-sdk) ===

/**
 * NEW: A request that resolves to a result, either directly or by polling a task.
 */
class PendingRequest<TResult> {
  constructor(readonly protocol: Protocol, readonly result: Promise<TResult>, readonly taskId?: string) {}

  /**
   * Waits for a result, calling onTaskStatus if provided and a task was created.
   */
  async result({ onTaskStatus }): Promise<TResult> => {
    if (!onTaskStatus || !this.taskId) {
      // No task listener or task ID provided, just block for the result
      return await result;
    }

    // Whichever is successful first (or a failure if all fail) is returned.
    return Promise.any([
      result, // Blocks for result
      (async () => {
        // Blocks for a notifications/tasks/created with the provided task ID
        await this.protocol.waitForTask(this.taskId);
        return await taskHandler(this.taskId);
      })(),
    ]);
  }

  /**
   * Encapsulates polling for a result, calling onTaskStatus after querying the task.
   */
  private async taskHandler({ onTaskStatus }): Promise<TResult> => {
    // Poll for completion
    let task: Task;
    do {
      task = await this.protocol.getTask(this.taskId);
      await onTaskStatus(task);
      await sleep(task.pollFrequency ?? DEFAULT_POLLING_INTERNAL);
    } while (!task.isTerminal());

    // Process result
    return await this.protocol.getTaskResult(this.taskId);
  }
}

/**
 * Simplified/partial client session implementation for illustration purposes.
 * Extends a base class it shares with the server.
 */
class Client extends Protocol {
  /**
   * Existing request method, but with most implementation refactored to beginCallTool
   */
  async callTool<TResult>(
    params: CallToolRequest['params'],
    resultSchema: Schema<TResult>,
  ) {
    // Existing request methods can be changed to reuse new methods exposed for
    // separating request/response flows.
    const request = await this.beginCallTool(params, resultSchema);
    return request.result();
  }

  /**
   * NEW: Low-level method that starts a tool call and returns a PendingRequest
   * object for more granular control.
   */
  async beginCallTool<TResult>(
    params: CallToolRequest['params'],
    resultSchema: Schema<TResult>,
  ) {
    const request = await this.beginRequest({ method: 'tools/call', params }, resultSchema, options);
    return request;
  }
}

// === HOST APPLICATION ===

// Begin a tool call with task support
const pending: PendingRequest<CallToolResult> = await client.beginCallTool(
  {
    name: "analyze_dataset",
    arguments: { dataset: "large_file.csv" },
  },
  CallToolResultSchema,
  {
    keepAlive: 3600000,
  },
);

// Client code can assume tasks are supported, and the fallback case can be handled internally
const result = await pending.result({
  onTaskStatus: async (task) => {
    await sendLatestStateSomewhere(task);
  },
});
```

As the design does not alter the basic request semantics, the existing form would continue to work as well:

```typescript theme={null}
const result = await client.callTool(
  {
    name: "analyze_dataset",
    arguments: { dataset: "large_file.csv" },
  },
  CallToolResultSchema,
);
```

### Design Decision: Client-Generated Task IDs

The choice to have clients generate task IDs rather than having servers assign them provides several critical benefits:

**Idempotency and Fault Tolerance:**
The primary benefit is enabling idempotent task creation. When a client generates the task ID, it can safely retry a task-augmented request if it doesn't receive a response, because a server that validates task ID uniqueness will recognize the duplicate ID and return an error instead of starting a second task. This is essential for reliable operation over unreliable networks:

* If a request times out, the client can safely retry without creating duplicate tasks
* If a connection drops before the response arrives, the client can reconnect and retry
* A duplicate-ID error on retry confirms that the original request already created the task

With server-generated task IDs, a timeout or connection failure creates uncertainty: the client doesn't know whether the task was created and has no safe way to retry without potentially creating duplicate tasks.
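
A retry loop built on this property could look like the following sketch, assuming the server validates task ID uniqueness. `send`, `SendOutcome`, and matching on the example message text from section 7.1 are assumptions, since the specification does not fix error messages.

```typescript theme={null}
// Hypothetical result of sending one task-augmented request.
type SendOutcome =
  | { kind: "response"; result: unknown }
  | { kind: "error"; code: number; message: string }
  | { kind: "timeout" };

async function createTaskWithRetry(
  send: (taskId: string) => Promise<SendOutcome>,
  taskId: string, // Generated once by the client and reused for every attempt
  maxAttempts: number,
): Promise<"responded" | "already-created"> {
  for (let attempt = 1; attempt <= maxAttempts; attempt++) {
    const outcome = await send(taskId);
    if (outcome.kind === "response") return "responded";
    if (outcome.kind === "error") {
      // Assumption: duplicates are identified by code plus the example message prefix.
      const duplicate =
        outcome.code === -32602 && outcome.message.startsWith("Task ID already exists");
      // On a retry, a duplicate means an earlier attempt reached the server.
      if (duplicate && attempt > 1) return "already-created";
      throw new Error(outcome.message);
    }
    // Timeout: loop and resend with the same task ID.
  }
  throw new Error(`No response after ${maxAttempts} attempts`);
}
```

After `"already-created"`, the client can continue with `tasks/get` using the ID it already holds.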

**Simplicity for Clients:**
Client-generated task IDs simplify the client's implementation by eliminating the need to correlate the initial response with a task identifier. The client can immediately begin polling for task status using the task ID it generated, without needing to parse the response to extract a server-assigned identifier. This is particularly valuable for asynchronous programming models where the client may want to store the task ID before the response arrives.

**Trade-offs for Servers:**
The main trade-off is that servers wrapping existing workflow systems with their own task identifiers generally need to maintain a mapping between the client-provided task IDs and the underlying system's identifiers. For example, an MCP server wrapping AWS Step Functions might receive a client-generated task ID like `"client-abc-123"` and need to track that it corresponds to Step Functions execution ARN `"arn:aws:states:...:exec-xyz"`.

This requires:

* Persistent storage for the task ID mapping (typically a simple key-value store)
* Maintaining the mapping for the task's `keepAlive` duration
* Handling mapping lookups for task status and result retrieval

However, this complexity is typically minor compared to the overall work of integrating an existing workflow system into MCP. Most workflow systems already require state management for tracking execution, and maintaining a task ID mapping is a straightforward addition. The mapping structure is simple (a client task ID maps to an internal identifier) and can be implemented in the databases or key-value stores that such a server likely already uses for other state management.
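
A minimal sketch of such a mapping follows, using an in-memory `Map` in place of the persistent store a real server would need. The class, its methods, and starting the retention clock when the execution finishes are assumptions.

```typescript theme={null}
// Hypothetical mapping from client task IDs to the workflow system's identifiers.
class TaskIdMap {
  private entries = new Map<string, { executionId: string; expiresAt: number | null }>();

  // Returns false for a duplicate task ID so the caller can reply with -32602.
  register(taskId: string, executionId: string): boolean {
    if (this.entries.has(taskId)) return false;
    this.entries.set(taskId, { executionId, expiresAt: null });
    return true;
  }

  // Starts the retention period; a null keepAlive keeps the mapping indefinitely.
  markFinished(taskId: string, keepAlive: number | null, now: number): void {
    const entry = this.entries.get(taskId);
    if (entry !== undefined && keepAlive !== null) entry.expiresAt = now + keepAlive;
  }

  // Used by tasks/get and tasks/result; expired entries are removed on access.
  lookup(taskId: string, now: number): string | undefined {
    const entry = this.entries.get(taskId);
    if (entry === undefined) return undefined;
    if (entry.expiresAt !== null && now >= entry.expiresAt) {
      this.entries.delete(taskId);
      return undefined;
    }
    return entry.executionId;
  }
}
```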

### Design Decision: Task Creation Notification

The decision to use a `notifications/tasks/created` notification rather than altering the response semantics (as #1391 proposed) acknowledges the asynchronous nature of task creation and enables efficient race patterns between task-based polling and traditional request/response flows.

When a server creates a task, it must signal to the client that the task is ready for polling. There are at least two possible approaches: (1) the initial request could return synchronously with task metadata, or (2) the server could send a notification. This proposal uses notifications for several key reasons:

1. Notifications enable fire-and-forget request processing. The server can accept the request, begin processing it, and send the notification once the task is created, without blocking the initial request/response cycle. This is particularly important for servers that dispatch work to background systems or queues, which can acknowledge the request immediately and send the notification once the background system confirms task creation.
2. Notifications support the race pattern that enables graceful degradation. Clients can race between waiting for the original request's response and waiting for the `notifications/tasks/created` notification. If the server doesn't support tasks, no notification arrives and the original response wins. If the server does support tasks, the notification typically arrives first (or at about the same time), enabling polling to begin. A synchronous response would force clients to wait for the response before knowing whether to poll.
3. Notifications avoid ambiguity with existing protocol semantics. If the initial request response included task metadata and the client then polled for results, it would change the implied meaning of existing notification types:
   1. **Progress notifications**: The current MCP specification requires that progress notifications reference tokens that "are associated with an in-progress operation." While "operation" is not formally defined, the implied understanding is that an operation is bounded by a request/response pair, so progress notifications stop when the response is sent. With a synchronous response containing task metadata, progress notifications would need to continue while the task executes, expanding the implied meaning of "operation" to include asynchronous tasks that outlive the original request/response cycle. The notification-based approach avoids this semantic expansion by keeping progress notifications tied to the initial request's lifecycle, while future task-based progress can be cleanly associated via `modelcontextprotocol.io/related-task` metadata. We recommend that a future SEP clarify the definition of "operation" in the progress specification.
   2. **Cancellation semantics**: With the notification-based approach, `notifications/cancelled` clearly targets the original request ID and causes the associated task to move to `cancelled` status, maintaining a clean separation between request cancellation and task lifecycle management.
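
The cancellation behavior can be sketched as a lookup from request ID to task ID. The class and method names are hypothetical, and `completed`, `failed`, `cancelled`, and `unknown` are the terminal statuses named in Section 4.3.

```typescript theme={null}
type RequestId = string | number;

// Terminal statuses that a cancellation must not overwrite.
const FINAL_STATUSES = new Set(["completed", "failed", "cancelled", "unknown"]);

// Hypothetical server-side link between in-flight requests and their tasks.
class CancellationBridge {
  private taskByRequest = new Map<RequestId, string>();
  readonly statuses = new Map<string, string>();

  track(requestId: RequestId, taskId: string): void {
    this.taskByRequest.set(requestId, taskId);
    this.statuses.set(taskId, "submitted");
  }

  // Handles notifications/cancelled, which names the request rather than the task.
  onCancelled(params: { requestId: RequestId }): void {
    const taskId = this.taskByRequest.get(params.requestId);
    if (taskId === undefined) return; // Unknown request, or one without a task
    const current = this.statuses.get(taskId);
    if (current !== undefined && !FINAL_STATUSES.has(current)) {
      this.statuses.set(taskId, "cancelled");
    }
    this.taskByRequest.delete(params.requestId);
  }
}
```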

While the notification is required by the specification for servers that create tasks, there are edge cases where it may be unavailable:

* **Streamable HTTP (sHTTP) without stream support**: In environments where either the client or the server does not support SSE streams, notifications cannot be delivered. In such cases, clients may choose to proactively poll with `tasks/get` using exponential backoff, though this is nonstandard and may result in unnecessary polling attempts if the server doesn't support tasks.
* **Degraded connection scenarios**: If the notification is lost in transit, clients should implement reasonable timeout behavior and fall back to the original response.

The standard and recommended approach is to wait for the `notifications/tasks/created` notification before beginning polling. Proactive polling without waiting for the notification should be considered a fallback mechanism for constrained environments only.
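
For those constrained environments, the fallback might look like this sketch of capped exponential backoff. The delay values, the attempt limit, and the injected `getTask` and `sleep` functions are assumptions.

```typescript theme={null}
// Assumed backoff bounds, in milliseconds.
const INITIAL_DELAY_MS = 500;
const MAX_DELAY_MS = 8000;

async function pollUntilTaskExists<T>(
  getTask: () => Promise<T | undefined>, // Hypothetical: undefined when tasks/get returns an error
  sleep: (ms: number) => Promise<void>,
  maxAttempts: number,
): Promise<T | undefined> {
  let delay = INITIAL_DELAY_MS;
  for (let attempt = 0; attempt < maxAttempts; attempt++) {
    // Wait first, giving the server time to create the task.
    await sleep(delay);
    const task = await getTask();
    if (task !== undefined) return task;
    delay = Math.min(delay * 2, MAX_DELAY_MS);
  }
  // Give up; the caller relies on the original response instead.
  return undefined;
}
```

Bounding the number of attempts limits the wasted polling when the server turns out not to support tasks.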

### Design Decision: No Capabilities Declaration

Unlike other protocol features such as tools, resources, and prompts, tasks do not require capability negotiation. This decision was made to enable graceful degradation and per-request flexibility.

Task support can be determined implicitly through usage rather than explicitly through capability declarations. When a client sends a task-augmented request, the server will process it according to its capabilities. If the server doesn't support tasks for that request type, it simply ignores the task metadata and returns the result normally through the original request/response flow. The client can then detect the lack of task support by attempting to call `tasks/get` and handling any errors that result.

This approach eliminates the need for complex handshakes or feature detection protocols. Clients can optimistically try task augmentation and gracefully fall back to direct response handling if needed. This makes the protocol more resilient and easier to implement.
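
One way a client might interpret such a `tasks/get` probe is sketched below. It assumes that a server with no task support answers with the standard JSON-RPC `-32601` (Method not found) error; the type and function names are hypothetical.

```typescript theme={null}
const METHOD_NOT_FOUND = -32601;

// Hypothetical view of a tasks/get response.
type ProbeResponse =
  | { result: { taskId: string; status: string } }
  | { error: { code: number; message: string } };

function classifyTaskSupport(response: ProbeResponse): "supported" | "unsupported" | "unknown" {
  if ("result" in response) return "supported";
  // Assumption: servers without tasks do not implement tasks/get at all.
  if (response.error.code === METHOD_NOT_FOUND) return "unsupported";
  // Other errors (such as -32602) do not settle the question.
  return "unknown";
}
```

A `-32602` error is ambiguous because the task may not have been created yet, may have expired, or may belong to a request type for which the server ignores task metadata.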

Additionally, this design provides per-request flexibility that would be difficult to express through capabilities. A server might support tasks on some request types but not others, or support might vary based on runtime conditions such as resource availability or load. Requiring granular capability declarations per request type would significantly complicate the protocol without providing substantial benefits. The implicit detection model is simpler and more flexible.

### Alternative Designs Considered

**Tool-Specific Async Execution:**
An earlier version of this proposal (#1391) focused specifically on tool calls, introducing an `invocationMode` field on tool definitions to mark tools as supporting synchronous, asynchronous, or both execution modes. This approach would have added dedicated fields to the tool call request and response structures, with server-side capability declarations to indicate support for async tool execution.

While this design would have addressed the immediate need for long-running tool calls, it was rejected in favor of the more general task primitive for several reasons. First, it artificially limited the async execution pattern to tools, even though other request types have similar needs. Resources can be expensive to read, prompts can require complex processing, and sampling requests may involve lengthy user interactions. Creating separate async patterns for each request type would lead to protocol fragmentation and inconsistent implementations.

Second, the tool-specific approach required more complex capability negotiation and version handling. Servers would need to filter tool lists based on client capabilities, and SDKs would need to manage different invocation patterns for sync versus async tools. This complexity would ripple through every layer of the implementation stack.

Finally, the tool-specific design didn't address the broader architectural need for deferred result retrieval across all MCP request types. By generalizing to a task primitive that augments any request, this proposal provides a consistent pattern that can be applied uniformly across the protocol. More importantly, this foundation is extensible to future protocol messages and features such as subtasks, making it a more appropriate building block for the protocol's evolution.

**Transport-Layer Solutions:**
An alternative approach would be to solve this problem purely at the transport layer, without introducing a new data-layer primitive. Several proposals (#1335, #1442, #1597) address transport-specific concerns such as connection resilience, request retry semantics, and stream management for sHTTP. These are valuable improvements that can mitigate many of the scaling and reliability challenges associated with long-running requests.

However, transport-layer solutions alone are insufficient for the use cases this SEP addresses. Even with perfect transport-layer reliability, several data-layer concerns remain:

First, servers and clients need a way to communicate expectations about execution patterns. Without this, host applications cannot make informed UX decisions: should they block, show a spinner, or allow the user to continue working? An annotation alone could signal that a request might take a long time, but it provides no mechanism to actively check status or retrieve results later.

Second, transport-layer solutions cannot provide visibility into the execution state of a request that is still in progress. If a request stops sending progress notifications, the client cannot distinguish between "the server is doing expensive work" and "the request was lost." Transport-level retries can confirm the connection is alive, but cannot answer "is this specific request still executing?" This visibility is critical for operations where users need confidence their work is progressing.

Third, different transports would require different mechanisms for these concerns. The sHTTP proposals adjust stream management and retry semantics to fulfill these requirements, but stdio has no equivalent extension points. This creates transport-specific fragmentation where implementers must solve the same problems differently depending on their choice of transport. Data-layer operations provide consistent semantics across all transports.

Finally, deferred result retrieval and active status checks are data-layer concerns that cannot be addressed by transport improvements alone. The ability to retrieve a result multiple times, specify retention duration, and handle cleanup is orthogonal to how the underlying messages are delivered.

**Resource-Based Approaches:**
Another possible approach would be to leverage existing MCP resources for tracking long-running operations. For example, a tool could return a linked resource that communicates operation status, and clients could subscribe to that resource to receive updates when the operation completes. This would allow servers to represent task state using the resource primitive, potentially with annotations for suggested polling frequency.

While this approach is technically feasible and servers remain free to adopt such conventions, it suffers from limitations similar to those of the tool-splitting pattern described in the Motivation section. Like the `start_tool` and `get_tool` convention, a resource-based tracking system would be convention-based rather than standardized, which creates several challenges.

The most fundamental issue is the lack of a consistent way for clients to distinguish between ordinary resources (meant to be exposed to models) and status-tracking resources (meant to be polled by the application). Should a status resource be presented to the model? How should the client correlate a returned resource with the original tool call? Without standardization, different servers would implement different conventions, forcing clients, hosts, and models to handle each server's particular approach. Extending resources with task-like semantics (such as polling frequency, `keepAlive` durations, and explicit statuses) would give resources a new purpose that would be difficult to distinguish from their existing role as model-accessible content.

The resource subscription model has one additional issue: because it is push-based, it requires clients to wait for notifications of resource changes rather than actively polling for status. While this works for some use cases, it doesn't address scenarios where clients need to proactively and deterministically check whether work is still progressing, which is the original intent of this proposal.

The task primitive addresses these concerns by providing a standardized, protocol-level mechanism designed for this use case, with consistent semantics that any client can use without host applications needing to understand server-specific conventions. While resource-based tracking remains possible for servers that prefer it or already use it, this SEP provides a first-class alternative that meets the broader set of requirements identified previously.

### Backward Compatibility

This SEP introduces **no backward incompatibilities**. All existing MCP functionality remains unchanged:

**Compatibility Guarantees:**

* Existing requests work identically with or without task metadata
* Servers that don't understand tasks process requests normally
* No protocol version negotiation required
* No capability declarations needed

**Graceful Degradation:**

* Clients race between waiting for the original request's response and waiting for the `notifications/tasks/created` notification followed by polling
* Whichever completes first (original response or task-based retrieval) is used by the client
* If a server doesn't support tasks, no `notifications/tasks/created` is sent, and the original request's response is used
* If a server supports tasks, the `notifications/tasks/created` notification is sent, enabling the client to begin polling for results
* This race pattern ensures graceful degradation without requiring capability negotiation or version detection
* Partial support is possible: servers can support tasks on some requests but not others

**Adoption Path:**

* Servers can implement task support incrementally, starting with high-value request types
* Clients can opportunistically use tasks where supported
* No coordination required between client and server updates

## Future Work

The task primitive introduced in this SEP provides a foundation for several important extensions that will enhance MCP's workflow capabilities.

### Push Notifications

While this SEP focuses on client-driven polling, future work could introduce server-initiated notifications for task state changes. This would be particularly valuable for operations that take hours or longer, where continuous polling becomes impractical.

A notification-based approach would allow servers to proactively inform clients when:

* A task completes or fails
* A task reaches a milestone or significant state transition
* A task requires input (complementing the `input_required` status)

This could be implemented through webhook-style mechanisms or persistent notification channels, depending on the transport capabilities. The proposed task ID and status model provides the necessary infrastructure for servers to identify which tasks warrant notifications and for clients to correlate notifications with their outstanding tasks.

### Intermediate Results

The current task model returns results only upon completion. Future extensions could enable tasks to report intermediate results or progress artifacts during execution. This would support use cases where servers can produce partial outputs before final completion, such as:

* Streaming analysis results as they become available
* Reporting completed phases of multi-step operations
* Providing preview data while full processing continues

Intermediate results would build on the proposed task ID association mechanism, allowing servers to send multiple result notifications or response messages tied to the same task ID throughout its lifecycle.

### Nested Task Execution

A significant future enhancement is support for hierarchical task relationships, where a task can spawn subtasks as part of its execution. This would enable complex, multi-step workflows orchestrated by the server.

In a nested task model, a server could:

* Create subtasks in response to a parent task reaching a state that requires additional operations
* Communicate subtask requirements to the client, potentially including required tool calls or sampling requests
* Track subtask completion and use subtask results to advance the parent task
* Maintain provenance through task ID hierarchies, showing the relationship between parent and child tasks

For example, a complex analysis task might spawn several subtasks for data gathering, each represented by its own task ID but associated with the parent task. The parent task would remain in a pending state (potentially in a new `tool_required` status) until all required subtasks complete.

This hierarchical model would support sophisticated server-controlled workflows while maintaining the client's ability to monitor and retrieve results at any level of the task tree.
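
Since nested tasks are not defined by this SEP, the following is only a speculative sketch of how such a tree could be evaluated; the `TaskNode` shape and both functions are hypothetical.

```typescript theme={null}
// Hypothetical in-memory view of a task and its subtasks.
interface TaskNode {
  taskId: string;
  status: string;
  children: TaskNode[];
}

// A parent can advance once all of its direct subtasks have completed.
function canAdvance(task: TaskNode): boolean {
  return task.children.every((child) => child.status === "completed");
}

// Lists descendant task IDs, at any depth, whose status is not "completed".
function incompleteDescendants(task: TaskNode): string[] {
  const ids: string[] = [];
  for (const child of task.children) {
    if (child.status !== "completed") ids.push(child.taskId);
    ids.push(...incompleteDescendants(child));
  }
  return ids;
}
```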

<details>
  <summary>Example nested task flow</summary>

  ```mermaid theme={null}
  sequenceDiagram
      participant C as Client
      participant S as Server

      Note over C,S: Client Creates Parent Task
      C->>S: tools/call "deploy_application"<br/>_meta: {taskId: "deploy-123"}
      S--)C: notifications/tasks/created

      C->>S: tasks/get (taskId: "deploy-123")
      S->>C: status: working

      Note over S: Server determines subtasks needed

      Note over C,S: Server Responds with Subtask Requirements
      C->>S: tasks/get (taskId: "deploy-123")
      S->>C: status: working<br/>childTasks: [{<br/>  taskId: "build-456",<br/>  toolName: "run_build",<br/>  arguments: {...}<br/>}, {<br/>  taskId: "test-789",<br/>  toolName: "run_tests",<br/>  arguments: {...}<br/>}]

      Note over C: Client initiates subtasks

      C->>S: tools/call "run_build"<br/>_meta: {taskId: "build-456", parentTaskId: "deploy-123"}
      S--)C: notifications/tasks/created

      C->>S: tools/call "run_tests"<br/>_meta: {taskId: "test-789", parentTaskId: "deploy-123"}
      S--)C: notifications/tasks/created

      Note over C: Client polls subtasks

      C->>S: tasks/get (taskId: "build-456")
      S->>C: status: completed

      C->>S: tasks/get (taskId: "test-789")
      S->>C: status: completed

      Note over S: All subtasks complete, parent continues

      C->>S: tasks/get (taskId: "deploy-123")
      S->>C: status: completed

      C->>S: tasks/result (taskId: "deploy-123")
      S->>C: Deployment complete
  ```

  **Potential Data Model Extensions:**
  The task status response could be extended to include parent and child task relationships:

  ```typescript theme={null}
  {
    taskId: string;
    status: TaskStatus;
    keepAlive: number | null;
    pollFrequency?: number;
    error?: string;

    // Extensions for nested tasks
    parentTaskId?: string;        // ID of parent task, if this is a subtask
    childTasks?: Array<{          // Subtasks required by this task
      taskId: string;             // Pre-generated task ID for the subtask
      toolName: string;           // Tool to call for this subtask
      arguments?: object;         // Arguments for the tool call
    }>;
  }
  ```

  This would allow clients to:

  * Discover subtasks required by a parent task through the `childTasks` array
  * Initiate the required subtask tool calls using the pre-generated task IDs and provided arguments
  * Navigate the task hierarchy by following parent/child relationships via `parentTaskId`
  * Monitor all subtasks by polling each child task ID
  * Wait for all subtasks to complete before checking parent task completion

  The existing task metadata and status lifecycle are designed to be forward-compatible with these extensions.
</details>