# SEP-1699: Support SSE polling via server-side disconnect
Source: https://modelcontextprotocol.io/seps/1699-support-sse-polling-via-server-side-disconnect

> [!NOTE]
>
> This SEP has reached Final status and is preserved as a historical record of
> the design as accepted. Changes made to the protocol after finalization are
> not reflected here. Refer to the [current
> specification](/specification/latest) and its changelog for authoritative
> requirements.

| Field | Value |
| - | - |
| **SEP** | 1699 |
| **Title** | Support SSE polling via server-side disconnect |
| **Status** | Final |
| **Type** | Standards Track |
| **Created** | 2025-10-22 |
| **Author(s)** | Jonathan Hefner ([@jonathanhefner](https://github.com/jonathanhefner)) |
| **Sponsor** | None |
| **PR** | [#1699](https://github.com/modelcontextprotocol/modelcontextprotocol/pull/1699) |

***

## Abstract

This SEP proposes changes to the Streamable HTTP transport that let servers close long-running SSE connections at will while keeping the stream resumable by clients.

## Motivation

The Streamable HTTP transport spec [does not allow](https://github.com/modelcontextprotocol/modelcontextprotocol/blob/04c6e1f0ea6544c7df307fb2d7c637efe34f58d3/docs/specification/draft/basic/transports.mdx?plain=1#L109-L111) servers to close a connection while computing a result. In other words, unless the client disconnects first, the server must hold a potentially long-running connection open until the result is ready.

## Specification

When a server starts an SSE stream, it MUST immediately send an SSE event consisting of an [`id`](https://html.spec.whatwg.org/multipage/server-sent-events.html#:~:text=field%20name%20is%20%22id%22) and an empty [`data`](https://html.spec.whatwg.org/multipage/server-sent-events.html#:~:text=field%20name%20is%20%22data%22) string. This event primes the client to reconnect with that event ID in the `Last-Event-ID` header.
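
A minimal sketch of what this could look like on the server side, showing the priming event being emitted before any other work on the stream. The helpers `format_event` and `start_stream` and the `<stream_id>-<seq>` ID format are hypothetical; this SEP does not prescribe them.

```python
from typing import Iterable, Iterator


def format_event(event_id: str, data: str) -> str:
    """Hypothetical helper: serialize one SSE event to its wire format."""
    lines = [f"id: {event_id}"]
    # "".split("\n") is [""], so an empty payload still produces one data line.
    lines.extend(f"data: {part}" for part in data.split("\n"))
    # A blank line terminates the event.
    return "\n".join(lines) + "\n\n"


def start_stream(stream_id: str, messages: Iterable[str]) -> Iterator[str]:
    """Hypothetical helper: yield the priming event, then each message."""
    # Assumption: event IDs have the form "<stream_id>-<seq>".
    # The priming event is yielded before `messages` is first iterated.
    yield format_event(f"{stream_id}-0", "")
    for seq, message in enumerate(messages, start=1):
        yield format_event(f"{stream_id}-{seq}", message)


priming = next(start_stream("s1", []))  # "id: s1-0\ndata: \n\n"
```

Because `start_stream` is a generator, the priming event is available to write even when producing the first real message is slow.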

Note that the SSE standard explicitly [permits setting `data` to an empty string](https://html.spec.whatwg.org/multipage/server-sent-events.html#:~:text=data%20buffer%20is%20an%20empty%20string), and says that the appropriate client-side handling is to record the `id` for `Last-Event-ID` but otherwise ignore the event (i.e., not call the event handler callback).
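
The client-side handling can be sketched as a small line-based reader that always records the event ID but calls the handler only for non-empty payloads. The `SseReader` class and its methods are hypothetical, only the `id` and `data` fields are handled, and the input is assumed to be already decoded and split into lines.

```python
from typing import Callable, List


class SseReader:
    """Hypothetical reader: tracks the last event ID and skips empty payloads."""

    def __init__(self, on_message: Callable[[str], None]) -> None:
        self.last_event_id = ""
        self._on_message = on_message
        self._id_buffer = ""
        self._data: List[str] = []

    def feed_line(self, line: str) -> None:
        # Assumption: `line` has had its line terminator removed.
        if line == "":
            self._dispatch()
            return
        if line.startswith(":"):
            return  # Comment line.
        field, _, value = line.partition(":")
        if value.startswith(" "):
            value = value[1:]  # Strip a single leading space.
        if field == "id" and "\0" not in value:
            self._id_buffer = value
        elif field == "data":
            self._data.append(value)

    def _dispatch(self) -> None:
        # Record the ID first, whether or not the event carries a payload.
        self.last_event_id = self._id_buffer
        payload = "\n".join(self._data)
        self._data = []
        # Skips events with no data line and events with one empty data line.
        if payload:
            self._on_message(payload)


received: List[str] = []
reader = SseReader(received.append)
for text in ["id: s1-0", "data: ", ""]:
    reader.feed_line(text)
# reader.last_event_id is "s1-0" and received is still empty.
```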

At any point after the server has sent an event ID to the client, the server MAY disconnect at will. Specifically, [this part of the MCP spec](https://github.com/modelcontextprotocol/modelcontextprotocol/blob/04c6e1f0ea6544c7df307fb2d7c637efe34f58d3/docs/specification/draft/basic/transports.mdx?plain=1#L109-L111) will be changed from:

> The server **SHOULD NOT** close the SSE stream before sending the JSON-RPC *response* for the received JSON-RPC *request*

To:

> The server **MAY** close the connection before sending the JSON-RPC *response* if it has sent an SSE event with an event ID to the client
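
One way a server might apply this rule is sketched here: it closes only after an event ID has been written, keeps recording events while no client is connected, and replays them when the client returns with `Last-Event-ID`. The `ResumableStream` class, its in-memory log, and the ID format are assumptions for illustration; this SEP does not specify how events are stored.

```python
import json
from typing import Callable, List, Tuple

Writer = Callable[[str], None]  # Hypothetical: writes text to the open connection.


class ResumableStream:
    """Hypothetical per-stream event log that outlives any one connection."""

    def __init__(self, stream_id: str) -> None:
        self._stream_id = stream_id
        self._log: List[Tuple[str, str]] = []  # (event ID, wire text)
        self._id_sent = False

    def record(self, data: str) -> str:
        # Assumptions: IDs are "<stream_id>-<seq>" and data has no newlines.
        event_id = f"{self._stream_id}-{len(self._log)}"
        wire = f"id: {event_id}\ndata: {data}\n\n"
        self._log.append((event_id, wire))
        return wire

    def prime(self, write: Writer) -> None:
        write(self.record(""))
        self._id_sent = True

    def may_close(self) -> bool:
        # Closing early is allowed only once an event ID has been sent.
        return self._id_sent

    def resume(self, last_event_id: str, write: Writer) -> None:
        ids = [event_id for event_id, _ in self._log]
        # list.index raises ValueError if the ID is unknown to this stream.
        for _, wire in self._log[ids.index(last_event_id) + 1:]:
            write(wire)


stream = ResumableStream("s1")
first_connection: List[str] = []
stream.prime(first_connection.append)

# The server closes the first connection; the result is recorded afterwards.
stream.record(json.dumps({"jsonrpc": "2.0", "id": 1, "result": {}}))

# The client reconnects with "Last-Event-ID: s1-0" and receives the response.
second_connection: List[str] = []
stream.resume("s1-0", second_connection.append)
```

A production server would likely also bound the size or lifetime of the log, which this sketch leaves out.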

If a server disconnects, the client will treat the disconnection like a network failure and will attempt to reconnect. To prevent clients from reconnecting (polling) excessively, the server SHOULD send an SSE event with a [`retry`](https://html.spec.whatwg.org/multipage/server-sent-events.html#:~:text=field%20name%20is%20%22retry%22) field indicating how long, in milliseconds, the client should wait before reconnecting. Clients MUST respect the `retry` field.
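
A minimal sketch of the resulting client polling loop, assuming a hypothetical `connect` callable that sends the initial request when given `None`, reconnects with `Last-Event-ID` when given an ID, and yields parsed events until the connection ends. The `Event` type, `await_response`, the 1000 ms default delay, and the attempt limit are also assumptions, not part of this SEP.

```python
import json
import time
from dataclasses import dataclass
from typing import Any, Callable, Dict, Iterable, Optional


@dataclass
class Event:
    """Hypothetical parsed SSE event."""
    id: Optional[str] = None
    data: str = ""
    retry_ms: Optional[int] = None


def await_response(
    connect: Callable[[Optional[str]], Iterable[Event]],
    request_id: int,
    default_retry_ms: int = 1000,  # Assumed default until the server sends retry.
    max_attempts: int = 10,  # Assumed limit on connection attempts.
    sleep: Callable[[float], None] = time.sleep,
) -> Dict[str, Any]:
    last_event_id: Optional[str] = None
    retry_ms = default_retry_ms
    for attempt in range(max_attempts):
        if attempt > 0:
            sleep(retry_ms / 1000)  # Wait as long as the latest retry value asks.
        try:
            for event in connect(last_event_id):
                if event.id is not None:
                    last_event_id = event.id
                if event.retry_ms is not None:
                    retry_ms = event.retry_ms
                if not event.data:
                    continue  # Priming or retry-only event.
                message = json.loads(event.data)
                # Other messages on the stream are ignored in this sketch.
                if message.get("id") == request_id and "method" not in message:
                    return message
        except ConnectionError:
            pass  # A network failure takes the same path as a server-side close.
        if last_event_id is None:
            # Without an event ID there is nothing to resume from.
            raise ConnectionError("stream ended before any event ID arrived")
    raise TimeoutError("no response after the maximum number of attempts")
```

The loop makes no distinction between a clean close and a network error, which is what lets an at-will disconnect reuse the client's existing resumption path.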

## Rationale

Letting servers disconnect at will avoids long-running connections. Sending a `retry` field prevents the client from hammering the server with overly frequent reconnection attempts.

## Backward Compatibility

* **New Client + Old Server**: No changes. No backward incompatibility.
* **Old Client + New Server**: The client should treat an at-will disconnect like a network failure, and the `retry` field is already part of the SSE standard. No backward incompatibility if the client already implements SSE resumption correctly.

## Additional Information

This SEP supersedes (in part) [SEP-1335](https://github.com/modelcontextprotocol/modelcontextprotocol/issues/1335).