# SEP-1730: SDKs Tiering System
Source: https://modelcontextprotocol.io/seps/1730-sdks-tiering-system

Final

Standards Track

> [!NOTE]
>
> This SEP has reached Final status and is preserved as a historical record of
> the design as accepted. Changes made to the protocol after finalization are
> not reflected here. Refer to the [current
> specification](/specification/latest) and its changelog for authoritative
> requirements.

| Field | Value |
| - | - |
| **SEP** | 1730 |
| **Title** | SDKs Tiering System |
| **Status** | Final |
| **Type** | Standards Track |
| **Created** | 2025-10-29 |
| **Author(s)** | Inna Harper, Felix Weinberger |
| **Sponsor** | None |
| **PR** | [#1730](https://github.com/modelcontextprotocol/modelcontextprotocol/pull/1730) |

***

## Abstract

This SEP proposes a tiering system for Model Context Protocol (MCP) SDKs to establish clear expectations for feature support, maintenance commitments, and quality standards. The system defines three tiers of SDK support with objective, measurable criteria for classification.

## Motivation

The MCP ecosystem needs SDK harmonization to help users make informed decisions. Users currently face three challenges:

* **Feature Support Uncertainty**: No standardized way to know which SDKs support specific MCP features (e.g., OAuth, transports, and client/server/system features such as sampling)
* **Maintenance Expectations**: Unclear commitment levels for bug fixes, security patches, and feature updates
* **Implementation Timelines**: No visibility into when SDKs will support new protocol versions and features

## Specification

### Tier Definitions

#### Tier 1: Fully Supported

SDKs in this tier provide a full protocol implementation and are well supported.

**Requirements:**

* **Feature complete and full support of the protocol**
  * All conformance tests pass
  * New protocol features implemented before the new spec version is released (there is a two-week window between the Release Candidate and the new protocol version release)
* **SDK maintenance**
  * Acknowledge and triage issues within two business days
  * Resolve security and critical bugs within seven days
  * Stable release and SDK versioning clearly documented
* **Documentation**
  * Comprehensive documentation with examples for all features
  * Published dependency update policy
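
The two maintenance deadlines use different units, so a check for a single issue helps show how they might be measured. This is a minimal sketch, assuming business days are Monday to Friday with no holiday calendar, the seven-day limit is in calendar days, and both clocks start on the day the issue is opened. The function and parameter names are hypothetical.

```python
from datetime import date, timedelta
from typing import Optional


def business_days_between(start: date, end: date) -> int:
    """Count weekdays after `start`, up to and including `end`."""
    count = 0
    current = start
    while current < end:
        current += timedelta(days=1)
        # Assumption: Monday (0) to Friday (4) are business days, no holidays.
        if current.weekday() < 5:
            count += 1
    return count


def meets_tier1_deadlines(
    opened: date, triaged: date, resolved: Optional[date], critical: bool
) -> bool:
    """Hypothetical check of one issue against the Tier 1 deadlines."""
    if business_days_between(opened, triaged) > 2:
        return False
    if not critical:
        return True
    # Assumption: seven calendar days; an unresolved critical bug fails.
    return resolved is not None and (resolved - opened).days <= 7


# Opened on a Friday and triaged the next Tuesday: two business days.
on_time = meets_tier1_deadlines(
    date(2025, 11, 7), date(2025, 11, 11), date(2025, 11, 14), critical=True
)
```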

#### Tier 2: Commitment to Full Support

SDKs with established implementations actively working toward full protocol support.

**Requirements:**

* **Feature complete and full support of the protocol**
  * At least 80% of conformance tests pass
  * New protocol features implemented within six months
* **SDK maintenance**
  * Active issue tracking and management
  * At least one stable release
* **Documentation**
  * Basic documentation covering core features
  * Published dependency update policy
* **Commitment to move to Tier 1**
  * Published roadmap showing intent to achieve Tier 1 or, if the SDK will remain in Tier 2 indefinitely, a transparent roadmap explaining the direction of the SDK and the reasons it is not feature complete

#### Tier 3: Experimental

Early-stage or specialized SDKs exploring the protocol space.

**Characteristics:**

* No feature completeness guarantees
* No stable release requirement
* May focus on specific use cases or experimental features
* No timeline commitments for updates
* Suitable for niche implementations that may remain at this tier

### Conformance Testing

All SDKs must undergo conformance testing using protocol trace validation; for details, see the [Conformance Testing RFC (forthcoming)](https://github.com/modelcontextprotocol/modelcontextprotocol/issues/1627). Conformance testing is not the focus of this SEP. The initial version of tiering will use a simplified approach: each SDK provides an example server, and simplified conformance tests run against it.

```mermaid
sequenceDiagram
    participant SDK
    participant Test Suite
    participant Validator

    Test Suite->>SDK: Execute test scenario
    SDK->>Test Suite: Protocol messages
    Test Suite->>Validator: Submit trace
    Validator->>Test Suite: Compliance report
    Test Suite->>SDK: Pass/Fail result
```
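
The exchange in the diagram can be sketched as a small loop that records a trace and hands it to a validator. This is an illustration only, assuming the SDK under test can be modeled as a function from one JSON-RPC request to one response, and that the validator checks just three JSON-RPC 2.0 envelope rules. The names `stub_sdk`, `validate`, and `run_scenario` are hypothetical and do not come from the conformance RFC.

```python
from typing import Any, Callable

Message = dict[str, Any]


def stub_sdk(request: Message) -> Message:
    """Hypothetical stand-in for the SDK under test; it only answers ping."""
    if request["method"] == "ping":
        return {"jsonrpc": "2.0", "id": request["id"], "result": {}}
    error = {"code": -32601, "message": "Method not found"}
    return {"jsonrpc": "2.0", "id": request["id"], "error": error}


def validate(trace: list[tuple[Message, Message]]) -> list[str]:
    """Validator role: return a compliance report as a list of violations."""
    violations = []
    # Assumption: only envelope rules are checked, not MCP result schemas.
    for request, response in trace:
        method = request["method"]
        if response.get("jsonrpc") != "2.0":
            violations.append(f"{method}: wrong jsonrpc version")
        if response.get("id") != request["id"]:
            violations.append(f"{method}: response id does not match request")
        if ("result" in response) == ("error" in response):
            violations.append(f"{method}: need exactly one of result or error")
    return violations


def run_scenario(
    sdk: Callable[[Message], Message], requests: list[Message]
) -> tuple[bool, list[str]]:
    """Test suite role: execute the scenario, then submit the trace."""
    trace = [(request, sdk(request)) for request in requests]
    report = validate(trace)
    return not report, report


passed, report = run_scenario(stub_sdk, [{"jsonrpc": "2.0", "id": 1, "method": "ping"}])
```

Because the validator sees only the recorded messages, the same checks can apply to an SDK written in any language.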

**Compliance Scoring:**

* SDKs receive a percentage score based on test results
* Scores can be displayed as badges (e.g., "90% MCP Compliant")
* Tier 1: 100% compliance required
* Tier 2: At least 80% compliance required
* Tier 3: No minimum requirement
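
One way to turn test results into a badge and a tier ceiling is sketched here, assuming every test carries equal weight and the displayed percentage is rounded down. The SEP does not specify either point, and the function names are hypothetical.

```python
def compliance_percent(passed: int, total: int) -> int:
    """Whole-number score. Assumption: equal weights, rounded down."""
    if total <= 0:
        raise ValueError("at least one test is required")
    return passed * 100 // total


def badge(passed: int, total: int) -> str:
    """Badge text in the format of the example above."""
    return f"{compliance_percent(passed, total)}% MCP Compliant"


def best_tier_for_score(passed: int, total: int) -> int:
    """Highest tier the score permits; other tier requirements still apply."""
    percent = compliance_percent(passed, total)
    if percent == 100:
        return 1
    if percent >= 80:
        return 2
    return 3


print(badge(9, 10))  # 90% MCP Compliant
```

Rounding down keeps an SDK that passes 249 of 250 tests at 99%, so a 100% badge always means that every test passed.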

### Tier Advancement Process

1. **Self-Assessment:** Maintainers evaluate their SDK against tier criteria
2. **Application:** Maintainers submit a tier advancement request with evidence
3. **Review:** Community review period (2 weeks)
4. **Validation:** Automated conformance testing and GitHub issue statistics
5. **Decision:** Tier assignment by MCP maintainers
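
The five steps can be sketched as a linear state machine; `TierRequest` and its fields are hypothetical names.

```python
from dataclasses import dataclass, field
from datetime import date, timedelta
from enum import IntEnum
from typing import Optional

REVIEW_PERIOD = timedelta(weeks=2)


class Stage(IntEnum):
    SELF_ASSESSMENT = 1
    APPLICATION = 2
    REVIEW = 3
    VALIDATION = 4
    DECISION = 5


@dataclass
class TierRequest:
    """Hypothetical record of one tier advancement request."""

    sdk: str
    evidence: list[str] = field(default_factory=list)
    stage: Stage = Stage.SELF_ASSESSMENT
    review_started: Optional[date] = None

    def advance(self, today: date) -> bool:
        """Move to the next stage if allowed; return whether it moved."""
        if self.stage is Stage.DECISION:
            return False  # Final stage: MCP maintainers assign the tier.
        if self.stage is Stage.APPLICATION and not self.evidence:
            return False
        if self.stage is Stage.REVIEW and today - self.review_started < REVIEW_PERIOD:
            return False
        self.stage = Stage(self.stage + 1)
        if self.stage is Stage.REVIEW:
            # Record the day the review stage begins.
            self.review_started = today
        return True


request = TierRequest("SDK A", evidence=["conformance report"])
request.advance(date(2025, 11, 3))  # self-assessment to application
request.advance(date(2025, 11, 3))  # application to review
```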

### Tier Relegation Process

1. **Automated validation:**
   1. Tier 1: compliance tests fail continuously for four weeks
   2. Tier 2: 20% of compliance tests fail continuously for four weeks
2. **Issues:**
   1. Issues are not addressed within two months
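
A minimal sketch of these triggers follows. It assumes that either trigger is sufficient on its own, that scores are recorded as the best percentage seen in each week, that the Tier 2 rule fires when the score drops below the 80% the tier requires, and that two months is 60 days. All names are hypothetical.

```python
REQUIRED_SCORE = {1: 100, 2: 80}  # Tier 3 has no minimum and no lower tier.
FAILING_WEEKS = 4
STALE_ISSUE_DAYS = 60  # Assumption: "two months" is read as 60 days.


def should_relegate(
    tier: int, weekly_best_scores: list[int], oldest_unaddressed_days: int
) -> bool:
    """Hypothetical relegation check; scores are ordered oldest to newest."""
    if tier not in REQUIRED_SCORE:
        return False
    recent = weekly_best_scores[-FAILING_WEEKS:]
    # "Continuously" means no week in the window reached the required score.
    failing = len(recent) == FAILING_WEEKS and all(
        score < REQUIRED_SCORE[tier] for score in recent
    )
    return failing or oldest_unaddressed_days > STALE_ISSUE_DAYS


# A single passing week inside the window breaks the failing streak.
print(should_relegate(1, [98, 99, 100, 97], oldest_unaddressed_days=3))  # False
```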

### Requirements Matrix

| Feature | SDK A | SDK B | SDK C |
| :- | :- | :- | :- |
| **Protocol feature support (conformance tests)** | 85% | 60% | 100% |
| **GitHub support stats** | 10 days | 100 days | 5 days |
| **Documentation (self-reported)** | Good | Minimal | Good |
| **Tier (computed from above)** | Tier 2 | Tier 3 | Tier 1 |

## Rationale

### Why Three Tiers?

* **Tier 1** ensures users have a well-supported, fully featured SDK
* **Tier 2** provides a clear pathway for improving SDKs
* **Tier 3** allows experimentation without creating barriers to entry

### Why Time-Based Commitments?

While the community raised concerns about rigid timelines, time-based commitments provide:

* Clear expectations for users
* Measurable goals for maintainers
* Flexibility through tier progression

### Why Not Just Feature Matrices?

Feature matrices alone don't communicate:

* Maintenance commitment
* Quality standards
* Support expectations

The tiering system combines feature support with quality guarantees.

## Alternatives Considered

### 1. Feature Matrix Only

**Rejected because:** Doesn't communicate maintenance commitments or quality standards

### 2. Percentage-Based Scoring

**Rejected because:** Too granular and doesn't capture qualitative aspects like support

### 3. Properties-Based System

**Rejected because:** Multiple overlapping properties could confuse users

### 4. Latest Version Listing Only

**Rejected because:** Simply listing "supports MCP \<date>" fails to capture critical information:

* Version support may be incomplete (e.g., supports \<date> except OAuth)
* No indication of maintenance commitment or issue response times
* Lacks information about security patch timelines
* Doesn't communicate dependency update policies
* Version numbers alone don't indicate production readiness

### 5. No Formal System

**Rejected because:** The current ad hoc approach creates uncertainty for users

## Backward Compatibility

This proposal introduces a new classification system with no breaking changes:

* Existing SDKs continue to function
* Classification is initially opt-in
* Existing SDKs have a grace period to achieve tier status

## Security Implications

* Tier 1 SDKs must address security issues within 7 days
* SDKs in all tiers are encouraged to follow security best practices
* Conformance tests include security validation

## Implementation Plan

* [ ] Finalize simplified conformance test suite - Nov 4, 2025
* [ ] SDK maintainers self-assess and apply for tiers - Nov 14, 2025
* [ ] Initial tier assignments - before the November spec release
* [ ] Implement full compliance tests
* [ ] Implement automatic issue tracking analysis for SDKs

## Community Impact

### SDK Maintainers

* Clear goals for improvement
* Recognition for quality implementations
* Structured pathway for advancement

### SDK Users

* Informed selection of SDKs
* Clear expectations for support
* Confidence in Tier 1 implementations

### Ecosystem

* Improved overall SDK quality
* Standardized feature support
* Healthy competition between implementations

## References

* [SDK Maintainer Meeting Notes (#1648)](https://github.com/modelcontextprotocol/modelcontextprotocol/issues/1648)
* [SDK Harmonization Goals (#1444)](https://github.com/modelcontextprotocol/modelcontextprotocol/issues/1444)
* [Conformance Testing SEP (DRAFT)](https://github.com/modelcontextprotocol/modelcontextprotocol/issues/1627)

## Appendix

### Simplified Conformance Tests

We are working on a [comprehensive proposal for conformance testing](https://github.com/modelcontextprotocol/modelcontextprotocol/issues/1627), but it will take some time to implement. In the meantime, we want at least some automated way to check whether an SDK has a full set of features. We will start with the server feature set, as we have many more servers than clients and the vast majority of developers using SDKs are server implementers.

The most straightforward approach is to have an example server for each SDK, similar to the [Everything Server](https://github.com/modelcontextprotocol/servers/tree/main/src/everything). A Conformance Test Client will then contain all the test cases we want to run, for example:

* Execute "hello world" tool
* Get prompt
* Get completion
* Get resource template
* Receive notifications
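
These cases might map onto MCP requests roughly as sketched here. The method names and result keys are from the MCP specification, but the mapping is an assumption (for example, reading "Get resource template" as `resources/templates/list`). The prompt name `greeting`, its argument `name`, and the `send` callback are hypothetical, and the transport is omitted.

```python
from typing import Any, Callable

Message = dict[str, Any]

# (method, params, key expected in the result)
# Assumption: "greeting" and "name" are made-up prompt identifiers.
CASES = [
    ("tools/call", {"name": "say_hello", "arguments": {}}, "content"),
    ("prompts/get", {"name": "greeting"}, "messages"),
    (
        "completion/complete",
        {
            "ref": {"type": "ref/prompt", "name": "greeting"},
            "argument": {"name": "name", "value": "A"},
        },
        "completion",
    ),
    ("resources/templates/list", {}, "resourceTemplates"),
]


def run_cases(send: Callable[[Message], list[Message]]) -> dict[str, bool]:
    """`send` (hypothetical) returns all server messages seen for a request."""
    results = {"notifications": False}
    for request_id, (method, params, key) in enumerate(CASES, start=1):
        request = {"jsonrpc": "2.0", "id": request_id, "method": method, "params": params}
        messages = send(request)
        results[method] = any(
            m.get("id") == request_id and key in m.get("result", {}) for m in messages
        )
        # A JSON-RPC notification has a method but no id.
        if any("method" in m and "id" not in m for m in messages):
            results["notifications"] = True
    return results


def tools_only_server(request: Message) -> list[Message]:
    """Stub that supports tools/call and rejects every other method."""
    reply: Message = {"jsonrpc": "2.0", "id": request["id"]}
    if request["method"] == "tools/call":
        reply["result"] = {"content": [{"type": "text", "text": "hello world"}]}
    else:
        reply["error"] = {"code": -32601, "message": "Method not found"}
    return [reply]


results = run_cases(tools_only_server)
```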

**What is needed from SDK maintainers:** implement an Everything server based on a spec. The spec will look like this:

* Tool "say_hello" to return simple text
* Tool "show_image" to return an image
* Tool "tool_with_logging" to return structured output in a format \<> and log three events: start, process, end
* Tool "tool_with_notifications" to return structured output in a format \<> and send two notifications \<>
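
The first three tools could behave as in this SDK-independent sketch, which builds MCP-shaped result objects directly instead of using any SDK's API. The greeting text, the SVG image, the `info` log level, and the `emit` callback are assumptions. The structured output format is left unspecified in the list, so an empty object stands in for it, and "tool_with_notifications" is omitted because its notifications are also unspecified.

```python
import base64
import json
from typing import Any, Callable

Message = dict[str, Any]
Emit = Callable[[Message], None]  # Hypothetical hook that sends a notification.


def say_hello(emit: Emit) -> Message:
    # Assumption: the exact greeting text is illustrative.
    return {"content": [{"type": "text", "text": "hello world"}]}


def show_image(emit: Emit) -> Message:
    # Assumption: any small image will do; image data is base64-encoded.
    svg = b'<svg xmlns="http://www.w3.org/2000/svg" width="1" height="1"/>'
    data = base64.b64encode(svg).decode("ascii")
    return {"content": [{"type": "image", "data": data, "mimeType": "image/svg+xml"}]}


def tool_with_logging(emit: Emit) -> Message:
    for event in ("start", "process", "end"):
        params = {"level": "info", "data": event}  # Assumption: info level.
        emit({"jsonrpc": "2.0", "method": "notifications/message", "params": params})
    output: Message = {}  # Placeholder: the SEP does not give the format.
    return {
        "content": [{"type": "text", "text": json.dumps(output)}],
        "structuredContent": output,
    }


TOOLS = {tool.__name__: tool for tool in (say_hello, show_image, tool_with_logging)}

sent: list[Message] = []
result = TOOLS["tool_with_logging"](sent.append)
```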

Given a well-defined spec for the server and the SDK documentation, the server should be easy to implement with the help of any coding agent. We want to check it into each SDK's repo, where it will also serve as an example for server implementers.

Once each SDK has an Everything server, we will run the Conformance Test Client against it.