# SEP-1850: PR-Based SEP Workflow
Source: https://modelcontextprotocol.io/seps/1850-pr-based-sep-workflow

> [!NOTE]
>
> This SEP has reached Final status and is preserved as a historical record of
> the design as accepted. Changes made to the protocol after finalization are
> not reflected here. Refer to the [current
> specification](/specification/latest) and its changelog for authoritative
> requirements.

| Field | Value |
| - | - |
| **SEP** | 1850 |
| **Title** | PR-Based SEP Workflow |
| **Status** | Final |
| **Type** | Process |
| **Created** | 2025-11-20 |
| **Accepted** | 2025-11-28, 8 Yes, 0 No, 0 Absent per vote in Discord. |
| **Author(s)** | Nick Cooper ([@nickcoai](https://github.com/nickcoai)), David Soria Parra ([@davidsp](https://github.com/davidsp)) |
| **Sponsor** | David Soria Parra ([@davidsp](https://github.com/davidsp)) |
| **PR** | [#1850](https://github.com/modelcontextprotocol/modelcontextprotocol/pull/1850) |

***

## Abstract

This SEP formalizes the pull request-based SEP workflow that stores proposals as markdown files in the `seps/` directory of the Model Context Protocol specification repository. The workflow assigns SEP numbers from pull request numbers, maintains version history in Git, and replaces the previous GitHub Issues-based process. This establishes a file-based approach as the canonical way to author, review, and accept SEPs.

## Motivation

The issue-based SEP process introduced several challenges:

* **Dispersed content**: Proposal content was scattered across GitHub issues, linked documents, and pull requests, making review and archival difficult.
* **Difficult collaboration**: Maintaining long-form specifications in issue bodies made iterative edits and multi-contributor collaboration harder.
* **Limited version control**: GitHub issues don't provide the same version control capabilities as Git-managed files.
* **Unclear status management**: The process lacked clear mechanisms for tracking status transitions and ensuring consistency between different sources of truth.

A file-based workflow addresses these challenges by:

* Keeping every SEP in version control alongside the specification itself
* Providing Git's built-in review tooling, history, and searchability
* Linking SEP numbers to pull requests to eliminate manual bookkeeping
* Surfacing all discussion in the pull request thread
* Using PR labels in conjunction with file status for better discoverability

## Specification

### 1. Canonical Location

* Every SEP lives in `seps/{NUMBER}-{slug}.md` in the specification repository
* The SEP number is always the pull request number that introduces the SEP file
* The `seps/` directory serves as the single source of truth for all SEPs
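
The naming rule above is mechanical enough to check in code. The following is a minimal sketch that accepts any slug (this SEP does not define a slug format). The helpers `parse_sep_path` and `matches_pr` are hypothetical, and the sample path is inferred from this SEP's number and title.

```python
import re

SEP_PATH = re.compile(
    r"seps/(?P<number>\d+)-(?P<slug>[^/]+)\.md"
)


def parse_sep_path(path: str) -> tuple[int, str]:
    """Hypothetical helper: split a SEP path into its number and slug."""
    match = SEP_PATH.fullmatch(path)
    if match is None:
        raise ValueError(f"not a SEP path: {path!r}")
    return int(match["number"]), match["slug"]


def matches_pr(path: str, pr_number: int) -> bool:
    """Hypothetical helper: the number in the file name must equal the PR number."""
    number, _slug = parse_sep_path(path)
    return number == pr_number


# Sample path, assumed from this SEP's number and title.
print(parse_sep_path("seps/1850-pr-based-sep-workflow.md"))
# (1850, 'pr-based-sep-workflow')
```

Files such as `seps/README.md` do not match the pattern, so a check like this would need to skip them.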

### 2. Author Workflow

1. **Draft the proposal** in `seps/0000-{slug}.md` using `0000` as a placeholder number
2. **Open a pull request** containing the draft SEP and any supporting materials
3. **Request a sponsor** from the Maintainers list; tag potential sponsors from [MAINTAINERS.md](https://github.com/modelcontextprotocol/modelcontextprotocol/blob/main/MAINTAINERS.md)
4. **After the PR number is known**, amend the commit to rename the file to `{PR-number}-{slug}.md` and update the header (`SEP-{PR-number}` and `PR: #{PR-number}`)
5. **Wait for sponsor assignment**: Once a sponsor agrees, they will assign themselves and update the status to `Draft`
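
Step 4 touches three places: the file name, the title, and the `PR` field. A minimal sketch of that renumbering, assuming the draft uses `0000` in all three and writes its header as `- **PR**: ...`. The function `assign_number`, the slug `my-idea`, and the PR number `1234` are hypothetical.

```python
import re

PLACEHOLDER = "0000"


def assign_number(filename: str, text: str, pr_number: int) -> tuple[str, str]:
    """Hypothetical helper: return the renamed file and the updated SEP text."""
    prefix = f"{PLACEHOLDER}-"
    if not filename.startswith(prefix):
        raise ValueError(f"{filename!r} is not a placeholder draft")
    new_name = f"{pr_number}-{filename[len(prefix):]}"

    # Update the title line, e.g. "# SEP-0000: ..." becomes "# SEP-1234: ...".
    new_text = text.replace(f"# SEP-{PLACEHOLDER}:", f"# SEP-{pr_number}:", 1)

    # Assumption: the PR field ends in the placeholder, either as "#0000"
    # or as a URL ending in "/pull/0000".
    new_text = re.sub(
        rf"^(- \*\*PR\*\*: .*?){PLACEHOLDER}$",
        rf"\g<1>{pr_number}",
        new_text,
        count=1,
        flags=re.MULTILINE,
    )
    return new_name, new_text


# Hypothetical draft and PR number.
draft = "# SEP-0000: My Idea\n\n- **PR**: #0000\n"
name, updated = assign_number("0000-my-idea.md", draft, 1234)
print(name)  # 1234-my-idea.md
```

In Git terms, the rename is typically a `git mv` followed by `git commit --amend`. Because the amended commit replaces one that was already pushed, updating the pull request needs a force push such as `git push --force-with-lease`.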

### 3. Sponsor Responsibilities

A sponsor is a Core Maintainer or Maintainer who champions the SEP through the review process. The sponsor's responsibilities include:

* **Reviewing the proposal** and providing constructive feedback
* **Requesting changes** based on community input
* **Managing status transitions** by:
  * Ensuring that the `Status` field in the SEP markdown file is accurate
  * Applying PR labels that match the file status
  * Communicating status changes via PR comments
* **Initiating formal review** when the SEP is ready (moving from `Draft` to `In-Review`)
* **Raising to Core-Maintainers** ensuring the SEP is presented at the Core Maintainer meeting and that author and sponsor present.
* **Ensuring quality standards** are met before advancing the proposal
* **Tracking implementation** progress and ensuring reference implementations are complete before `Final` status

### 4. Review Flow

Status progression follows: `Draft → In-Review → Accepted → Final`

Additional terminal states: `Rejected`, `Withdrawn`, `Superseded`, `Dormant`

**Dormant status**: If a SEP does not find a sponsor within six months, Core Maintainers may close the PR and mark the SEP as `dormant`.
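
A minimal sketch of the six-month check, with the start of the window passed in by the caller (this SEP does not say when the window starts). The helpers `add_months` and `eligible_for_dormant` are hypothetical.

```python
import calendar
from datetime import date
from typing import Optional


def add_months(start: date, months: int) -> date:
    """Hypothetical helper: add calendar months, clamping to the month's last day."""
    index = start.month - 1 + months
    year, month = start.year + index // 12, index % 12 + 1
    last_day = calendar.monthrange(year, month)[1]
    return date(year, month, min(start.day, last_day))


def eligible_for_dormant(window_start: date, sponsor: Optional[str], today: date) -> bool:
    """Hypothetical helper: True when an unsponsored SEP is past the window."""
    return sponsor is None and today > add_months(window_start, 6)


print(add_months(date(2025, 11, 20), 6))  # 2026-05-20
```

The check only reports eligibility; closing the PR remains at the discretion of the Core Maintainers.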

Reference implementations must be tracked via linked pull requests or issues and must be complete before marking a SEP as `Final`.
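
The review flow can be read as a small state machine. In this sketch, the main progression and the reference implementation gate come from the rules above. This SEP does not list which states lead to each additional terminal state, so the sketch covers only the main progression. The function `can_advance` is hypothetical.

```python
# Main progression: each status maps to its successor.
NEXT_STATUS = {
    "Draft": "In-Review",
    "In-Review": "Accepted",
    "Accepted": "Final",
}


def can_advance(
    current: str, target: str, implementation_complete: bool = False
) -> bool:
    """Hypothetical helper: decide whether a SEP can take the next step in the main progression."""
    if target != NEXT_STATUS.get(current):
        # Not the next step in the main progression.
        return False
    # Final additionally requires a complete reference implementation.
    return target != "Final" or implementation_complete


print(can_advance("Accepted", "Final"))  # False
print(can_advance("Accepted", "Final", implementation_complete=True))  # True
```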

### 5. Documentation

* `docs/community/sep-guidelines.mdx` serves as the contributor-facing instructions
* `seps/README.md` provides the concise reference for formatting, naming, sponsor responsibilities, and acceptance criteria
* Both documents must reflect this workflow and be kept in sync

### 6. SEP File Structure

Each SEP must include the following title, header fields, and sections:

```markdown
# SEP-{NUMBER}: {Title}

- **Status**: Draft | In-Review | Accepted | Rejected | Withdrawn | Final | Superseded | Dormant
- **Type**: Standards Track | Informational | Process
- **Created**: YYYY-MM-DD
- **Author(s)**: Name <email> (@github-username)
- **Sponsor**: @github-username (or "None" if seeking sponsor)
- **PR**: https://github.com/modelcontextprotocol/specification/pull/{NUMBER}

## Abstract

## Motivation

## Specification

## Rationale

## Backward Compatibility

## Security Implications

## Reference Implementation
```
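
Because the template is regular, conformance can be checked automatically. A minimal sketch, assuming header fields appear exactly as `- **Name**: value` before the first `##` heading. The field names, allowed values, and section names come from the template; `lint_sep` is a hypothetical helper, not tooling defined by this SEP.

```python
import re

REQUIRED_FIELDS = ["Status", "Type", "Created", "Author(s)", "Sponsor", "PR"]
REQUIRED_SECTIONS = [
    "Abstract", "Motivation", "Specification", "Rationale",
    "Backward Compatibility", "Security Implications",
    "Reference Implementation",
]
ALLOWED_VALUES = {
    "Status": {"Draft", "In-Review", "Accepted", "Rejected",
               "Withdrawn", "Final", "Superseded", "Dormant"},
    "Type": {"Standards Track", "Informational", "Process"},
}


def lint_sep(text: str) -> list[str]:
    """Hypothetical helper: list the ways a SEP departs from the template."""
    problems = []
    if not re.match(r"# SEP-\d+: \S", text):
        problems.append("missing or malformed title")

    # Assumption: header fields all precede the first second-level heading.
    header = text.split("\n## ", 1)[0]
    pairs = re.findall(r"^- \*\*(.+?)\*\*: (.+)$", header, flags=re.MULTILINE)
    fields = {name: value.strip() for name, value in pairs}

    for name in REQUIRED_FIELDS:
        if name not in fields:
            problems.append(f"missing field: {name}")
    for name, allowed in ALLOWED_VALUES.items():
        if name in fields and fields[name] not in allowed:
            problems.append(f"invalid {name}: {fields[name]}")
    if "Created" in fields and not re.fullmatch(r"\d{4}-\d{2}-\d{2}", fields["Created"]):
        problems.append("Created must be YYYY-MM-DD")

    headings = {h.strip() for h in re.findall(r"^## (.+)$", text, flags=re.MULTILINE)}
    for section in REQUIRED_SECTIONS:
        if section not in headings:
            problems.append(f"missing section: {section}")
    return problems
```

An empty list means no problems were found. The regular expressions do not understand fenced code blocks, so headings quoted inside a fence also count as sections; a stricter check would use a Markdown parser.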

### 7. Status Management via PR Labels

To improve discoverability and filtering:

* Sponsors must apply PR labels that match the SEP status (`draft`, `in-review`, `accepted`, `final`, etc.)
* The markdown `Status` field and the PR labels should be kept in sync
* The markdown file serves as the canonical record (versioned with the proposal)
* PR labels enable easy filtering and searching for SEPs by status
* Only sponsors should modify status fields and labels; authors should request changes through their sponsor
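
Since the file is canonical, synchronization runs in one direction: labels are derived from the `Status` field. A minimal sketch, assuming every status label is the lowercased status name (true of the four labels listed above, assumed for the rest) and that a PR carries exactly one status label. The function `label_changes` and the `documentation` label are hypothetical.

```python
STATUSES = [
    "Draft", "In-Review", "Accepted", "Rejected",
    "Withdrawn", "Final", "Superseded", "Dormant",
]
# Assumption: each status label is the lowercased status name.
STATUS_LABELS = {status.lower() for status in STATUSES}


def label_changes(file_status: str, pr_labels: set[str]) -> tuple[set[str], set[str]]:
    """Hypothetical helper: return (labels to add, labels to remove)."""
    wanted = file_status.lower()
    if wanted not in STATUS_LABELS:
        raise ValueError(f"unknown status: {file_status!r}")
    to_add = {wanted} - pr_labels
    # Only stale status labels are removed; unrelated labels are left alone.
    to_remove = (pr_labels & STATUS_LABELS) - {wanted}
    return to_add, to_remove


# "documentation" is a hypothetical non-status label.
print(label_changes("In-Review", {"draft", "documentation"}))
# ({'in-review'}, {'draft'})
```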

### 8. Legacy Considerations

* Contributors may open a GitHub Issue for early discussion, but the authoritative SEP text lives in `seps/`
* Issues should link to the relevant file once a pull request exists
* SEP numbers are derived from PR numbers, not issue numbers

## Rationale

### Why File-Based?

Storing SEPs as files keeps authoritative specs versioned with the code, mirroring the successful processes used for PEPs (Python Enhancement Proposals) and by other standards bodies. This approach:

* Provides built-in version control via Git
* Enables standard code review workflows
* Maintains clear history of all changes
* Supports multi-contributor collaboration
* Integrates naturally with the specification repository

### Why PR Numbers?

Using pull request numbers:

* Eliminates race conditions around manual numbering
* Creates natural traceability between proposal and discussion
* Prevents number conflicts
* Simplifies the contribution process
* Maintains a single discussion thread for review

### Why PR Labels?

Adding PR labels alongside the file status:

* Enables quick filtering of SEPs by status without opening files
* Provides immediate visibility of SEP states in PR lists
* Supports GitHub's search and filter capabilities
* Complements the canonical markdown status field
* Reduces friction for maintainers managing multiple SEPs

### Making This the Primary Process

Maintaining two overlapping canonical processes risked divergence and created confusion for contributors. Establishing the file-based approach as the primary method:

* Reduces cognitive overhead for new contributors
* Ensures consistency in the SEP corpus
* Simplifies maintenance for sponsors
* Aligns with industry best practices

## Backward Compatibility

* Existing issue-based SEPs remain valid and require no migration
* Historical GitHub Issue links continue to work
* Future SEPs should reference the new file locations in `seps/`
* Maintainers may backfill historical SEPs into `seps/` for archival purposes

## Security Implications

This SEP introduces no security considerations beyond those of the standard code review process for pull requests.

## Reference Implementation

* This pull request (#1850) implements the canonical instructions in both `seps/README.md` and `docs/community/sep-guidelines.mdx`
* The process has been updated to reflect the PR-based workflow with status management via labels
* This SEP document itself serves as an example of the new format

## Vote

This SEP was accepted unanimously by the MCP Core Maintainers with a vote of 8 yes's, 0 no's and 0 absent votes on Friday December 28th, 2025 in a Discord poll.