# SEP-1865: MCP Apps - Interactive User Interfaces for MCP
Source: https://modelcontextprotocol.io/seps/1865-mcp-apps-interactive-user-interfaces-for-mcp

Final

Extensions Track

> [!NOTE]
>
> This SEP has reached Final status and is preserved as a historical record of
> the design as accepted. Changes made to the protocol after finalization are
> not reflected here. Refer to the [current
> specification](/specification/latest) and its changelog for authoritative
> requirements.

| Field | Value |
| - | - |
| **SEP** | 1865 |
| **Title** | MCP Apps - Interactive User Interfaces for MCP |
| **Status** | Final |
| **Type** | Extensions Track |
| **Created** | 2025-11-21 |
| **Author(s)** | Ido Salomon ([@idosal](https://github.com/idosal)), Liad Yosef ([@liadyosef](https://github.com/liadyosef)), Olivier Chafik ([@olivierchafik](https://github.com/olivierchafik)), Jerome Swannack ([@jeromeswannack](https://github.com/jeromeswannack)), Jonathan Hefner ([@jonathanhefner](https://github.com/jonathanhefner)), Anton Pidkuiko ([@antonpidkuiko](https://github.com/antonpidkuiko)), Nick Cooper ([@nickcooper](https://github.com/nickcooper)), Bryan Ashley ([@bryanashley](https://github.com/bryanashley)), Alexi Christakis ([@alexichristakis](https://github.com/alexichristakis)) |
| **Sponsor** | None (seeking sponsor) |
| **PR** | [#1865](https://github.com/modelcontextprotocol/modelcontextprotocol/pull/1865) |

***

## Abstract

This SEP proposes an extension to MCP (per SEP-1724) that enables servers to deliver interactive
user interfaces to hosts. MCP Apps introduces a standardized pattern for declaring UI resources via
the `ui://` URI scheme, associating them with tools through metadata, and facilitating
bi-directional communication between the UI and the host using MCP's JSON-RPC base protocol. This
extension addresses the growing community need for rich, interactive experiences in MCP-enabled
applications while maintaining security, auditability, and alignment with MCP's core architecture. The
initial specification focuses on HTML resources (`text/html;profile=mcp-app`) with a clear path for
future extensions.

## Motivation

MCP lacks a standardized way for servers to deliver rich, interactive user interfaces to hosts.
This gap blocks many use cases that need visual presentation and interactivity beyond plain text
or structured data. As more hosts adopt this capability without a shared standard, the risk of
fragmentation and interoperability problems grows.

[MCP-UI](https://mcpui.dev/) has demonstrated the viability and value of MCP apps built on UI
resources and serves as a community playground for the UI spec and SDK. Fueled by a dedicated
community, it developed the bi-directional communication model and the HTML, external URL, and
remote DOM content types. MCP-UI's adopters, including hosts and providers such as Postman,
HuggingFace, Shopify, Goose, and ElevenLabs, have provided critical insights and contributions to
the community.

OpenAI's [Apps SDK](https://developers.openai.com/apps-sdk/), launched in November 2025, further
validated the demand for rich UI experiences within conversational AI interfaces. The Apps SDK
uses MCP as its backbone and lets developers build interactive applications inside ChatGPT.

The architectures of both the Apps SDK and MCP-UI have significantly informed the design of this
specification.

However, without formal standardization:

* Servers cannot reliably expect UI support via MCP
* Each host may implement slightly different behaviors
* Security and auditability patterns are inconsistent
* Developers must maintain separate implementations or adapters for different hosts (e.g., MCP-UI
  vs. Apps SDK)

This SEP addresses these limitations through an optional, backwards-compatible extension that
unifies the approaches pioneered by MCP-UI and the Apps SDK into a single, open standard.

## Specification

The full specification can be found at
[modelcontextprotocol/ext-apps](https://github.com/modelcontextprotocol/ext-apps/blob/main/specification/draft/apps.mdx).

At a high level, MCP Apps extends the Model Context Protocol to enable servers to deliver
interactive user interfaces to hosts. This extension introduces:

* **UI Resources:** Predeclared resources using the `ui://` URI scheme
* **Resource Discovery:** Tools reference UI resources via metadata
* **Bi-directional Communication:** UI iframes communicate with hosts using MCP's standard JSON-RPC
  protocol
* **Security Model:** Mandatory iframe sandboxing with auditable communication
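
The first two items can be illustrated with a minimal sketch in which a server predeclares a
`ui://` resource, a tool points at it through metadata, and a host resolves the link. The `ui://`
scheme and the MIME type come from this SEP, and the `_meta.ui.resourceUri` key comes from the MCP
Apps documentation; the simplified types, the weather names, and the `findUiResource` helper are
for illustration.

```typescript
const MCP_APP_MIME = "text/html;profile=mcp-app";

// Simplified, illustrative shapes; not the full MCP schema.
interface UiResource {
  uri: string;
  name: string;
  mimeType: string;
}

interface ToolDefinition {
  name: string;
  description: string;
  inputSchema: { type: "object"; properties: Record<string, unknown> };
  // The metadata key that links a tool to its UI resource.
  _meta?: { ui?: { resourceUri?: string } };
}

// Hypothetical UI resource predeclared by the server.
const dashboard: UiResource = {
  uri: "ui://weather-server/dashboard",
  name: "weather_dashboard",
  mimeType: MCP_APP_MIME,
};

// Hypothetical tool that references the resource instead of embedding its HTML.
const getWeather: ToolDefinition = {
  name: "get_weather",
  description: "Get the forecast for a city",
  inputSchema: { type: "object", properties: { city: { type: "string" } } },
  _meta: { ui: { resourceUri: dashboard.uri } },
};

// Hypothetical host helper: return the declared UI resource a tool points at, if any.
function findUiResource(tool: ToolDefinition, resources: UiResource[]): UiResource | undefined {
  const uri = tool._meta?.ui?.resourceUri;
  if (uri === undefined || !uri.startsWith("ui://")) {
    return undefined;
  }
  return resources.find((r) => r.uri === uri && r.mimeType === MCP_APP_MIME);
}
```

Because the link lives in the tool definition, a host can discover the UI when it lists tools,
before any tool has been called.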

This specification focuses on HTML content (`text/html;profile=mcp-app`) as the initial content
type, with extensibility for future formats.

As an extension, MCP Apps is optional and must be explicitly negotiated between clients and servers
through the extension capabilities mechanism (see the Capability Negotiation section in the
[full specification](https://github.com/modelcontextprotocol/ext-apps/blob/main/specification/draft/apps.mdx)).
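
One way a server might act on that negotiation is sketched here: it attaches UI metadata to a tool
only when the client has advertised support for the HTML content type. The extension identifier,
the `extensions`/`mimeTypes` capability shape, and the `_meta.ui.resourceUri` key come from the MCP
documentation, and the tool and helper names are for illustration; the full specification defines
the normative forms.

```typescript
// The MCP Apps extension identifier and HTML content type.
const UI_EXTENSION_ID = "io.modelcontextprotocol/ui";
const HTML_APP_MIME = "text/html;profile=mcp-app";

interface ClientCapabilities {
  extensions?: Record<string, { mimeTypes?: string[] }>;
}

interface ToolListing {
  name: string;
  description: string;
  _meta?: { ui: { resourceUri: string } }; // Links the tool to its UI resource.
}

// Hypothetical helper: true only if the client declared the extension with the HTML type.
function supportsMcpApps(caps: ClientCapabilities): boolean {
  return caps.extensions?.[UI_EXTENSION_ID]?.mimeTypes?.includes(HTML_APP_MIME) ?? false;
}

// Hypothetical tool listing: clients without the extension get a plain tool.
function describeWeatherTool(caps: ClientCapabilities): ToolListing {
  const base: ToolListing = { name: "get_weather", description: "Get the forecast for a city" };
  if (!supportsMcpApps(caps)) {
    return base;
  }
  return { ...base, _meta: { ui: { resourceUri: "ui://weather-server/dashboard" } } };
}
```

Treating a missing capability as "no UI support" keeps the extension opt-in: a client that never
negotiates it sees an ordinary tool.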

## Rationale

### Predeclared resources vs. inline embedding

UI is modeled as predeclared resources (`ui://`) that tools reference via metadata. This enables:

* Prefetching of templates by hosts before tool execution, improving performance
* Separation of presentation (template) from data (tool results), facilitating caching
* Security review of UI resources before they are rendered
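
These benefits can be combined in a small host-side cache, sketched below: each template is read
once, reviewed once, and reused across tool calls. The `TemplateCache` class and its `read` and
`review` callbacks are hypothetical; `read` stands in for whatever call the host uses to fetch a
resource's HTML.

```typescript
// Hypothetical callbacks supplied by the host.
type ReadTemplate = (uri: string) => Promise<string>;
type ReviewTemplate = (html: string) => boolean;

// Hypothetical cache keyed by `ui://` URI; tool results are never stored here.
class TemplateCache {
  private readonly templates = new Map<string, Promise<string>>();
  private readonly read: ReadTemplate;
  private readonly review: ReviewTemplate;

  constructor(read: ReadTemplate, review: ReviewTemplate) {
    this.read = read;
    this.review = review;
  }

  // Caching the promise lets concurrent callers share a single fetch.
  get(uri: string): Promise<string> {
    const cached = this.templates.get(uri);
    if (cached !== undefined) {
      return cached;
    }
    const pending = this.read(uri).then((html) => {
      if (!this.review(html)) {
        throw new Error(`template failed review: ${uri}`);
      }
      return html;
    });
    this.templates.set(uri, pending);
    // Evict failed or rejected templates so a later call tries again.
    pending.catch(() => {
      this.templates.delete(uri);
    });
    return pending;
  }

  // Warm the cache before any tool runs; prefetch failures are ignored here.
  async prefetch(uris: string[]): Promise<void> {
    await Promise.all(uris.map((uri) => this.get(uri).catch(() => undefined)));
  }
}
```

A host could call `prefetch` with the URIs found in tool metadata right after listing tools, so
that rendering a result only waits on the tool's data.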

**Alternatives considered:**

* **Embedded resources:** The current MCP-UI approach, where resources are returned in tool
  results. Although more convenient for server development, it was deferred because it limits
  performance optimization and complicates the UI review process.
* **Resource links:** Predeclare the resources but return links to them in tool results. Deferred
  because it limits performance optimization.

### Reusing MCP JSON-RPC instead of a custom protocol

MCP Apps reuses existing MCP infrastructure (type definitions, SDKs, etc.). Building on JSON-RPC
also provides request/response semantics that support timeouts, structured errors, and similar
capabilities.
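
As a rough sketch of what this buys the UI side, the client below correlates responses by request
`id`, surfaces JSON-RPC error objects, and layers a timeout on top. The `UiRpcClient` class, the
injected `send` transport, and the 10-second default are hypothetical; in practice an MCP SDK would
typically supply this logic.

```typescript
interface RpcRequest {
  jsonrpc: "2.0";
  id: number;
  method: string;
  params?: unknown;
}

interface RpcResponse {
  jsonrpc: "2.0";
  id: number;
  result?: unknown;
  error?: { code: number; message: string };
}

interface PendingCall {
  resolve: (value: unknown) => void;
  reject: (reason: Error) => void;
  timer: ReturnType<typeof setTimeout>;
}

// Hypothetical UI-side client; the transport is injected through `send`.
class UiRpcClient {
  private nextId = 1;
  private readonly pending = new Map<number, PendingCall>();
  private readonly send: (message: RpcRequest) => void;

  constructor(send: (message: RpcRequest) => void) {
    this.send = send;
  }

  // The default timeout is an arbitrary, illustrative value.
  request(method: string, params?: unknown, timeoutMs = 10000): Promise<unknown> {
    const id = this.nextId++;
    return new Promise((resolve, reject) => {
      const timer = setTimeout(() => {
        this.pending.delete(id);
        reject(new Error(`${method} timed out`));
      }, timeoutMs);
      this.pending.set(id, { resolve, reject, timer });
      this.send({ jsonrpc: "2.0", id, method, params });
    });
  }

  // Settle the matching call; returns false for unknown or already-settled ids.
  handleResponse(message: RpcResponse): boolean {
    const call = this.pending.get(message.id);
    if (call === undefined) {
      return false;
    }
    clearTimeout(call.timer);
    this.pending.delete(message.id);
    if (message.error !== undefined) {
      call.reject(new Error(`${message.error.code}: ${message.error.message}`));
    } else {
      call.resolve(message.result);
    }
    return true;
  }
}
```

Assuming a browser transport, `send` could wrap `window.parent.postMessage` and a `message` event
listener could pass replies to `handleResponse`.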

**Alternatives considered:**

* **Custom message protocol:** The current MCP-UI approach, with message types such as `tool`,
  `intent`, and `prompt`. These types can be translated to a subset of the proposed JSON-RPC
  messages.
* **Global API object:** Rejected because it requires host-specific injection and doesn't work with
  external iframe sources. Syntactic sugar may still be added on the server/UI side.

### HTML-only MVP

The initial version (MVP) supports only HTML because HTML:

* Is universally supported and well understood
* Has the simplest security model (standard iframe sandbox)
* Allows screenshot/preview generation (e.g., via html2canvas)
* Is sufficient for most observed use cases
* Provides a clear baseline for future extensions
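
To show what the standard iframe sandbox offers, this minimal sketch wraps a template in a
sandboxed `srcdoc` iframe. The helper names and the choice of a single frame with only
`allow-scripts` are assumptions; the full specification may prescribe a different frame layout,
sandbox flags, or content security policy.

```typescript
// Hypothetical helper: escape a string for a double-quoted HTML attribute.
// `&` is replaced first so the `&quot;` entities added next are not double-escaped.
function escapeAttribute(value: string): string {
  return value.replace(/&/g, "&amp;").replace(/"/g, "&quot;");
}

// Hypothetical helper: build iframe markup for an HTML UI resource.
// Assumption: scripts are allowed, and every other sandbox restriction stays in place.
function sandboxedFrame(html: string, title: string): string {
  return (
    `<iframe sandbox="allow-scripts" title="${escapeAttribute(title)}" ` +
    `srcdoc="${escapeAttribute(html)}"></iframe>`
  );
}
```

The sketch omits `allow-same-origin` on purpose: a `srcdoc` frame would otherwise share the host
page's origin, and a script inside it could remove its own sandbox.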

**Alternatives considered:**

* **Include external URLs in MVP:** This is one of the easiest content types for servers to adopt,
  since it allows embedding regular apps. However, it was deferred due to concerns about model
  visibility, the inability to screenshot content, and the review process. It may effectively be
  supported through the SEP's new `externalIframes` capability.

## Backward Compatibility

The proposal is an optional extension to the core protocol. Existing implementations continue
working without changes.

## Security Implications

Hosting interactive UI content from potentially untrusted MCP servers requires careful security
consideration.

Based on the threat model, MCP Apps proposes the following mitigations:

* **Iframe sandboxing:** All UI content runs in sandboxed iframes with restricted permissions
* **Predeclared templates:** Hosts can review HTML content before rendering
* **Auditable messages:** All UI-to-host communication goes through loggable JSON-RPC
* **User consent:** Hosts can require explicit approval for UI-initiated tool calls
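
The last two mitigations can be sketched as a single host-side gateway that logs every UI message
and asks the user before forwarding a tool call. The `createUiGateway` function, its callbacks, and
the error code chosen for a denial are hypothetical; a real host would also validate the message
source and shape.

```typescript
interface UiRequest {
  jsonrpc: "2.0";
  id: number;
  method: string;
  params?: unknown;
}

interface UiResponse {
  jsonrpc: "2.0";
  id: number;
  result?: unknown;
  error?: { code: number; message: string };
}

// Hypothetical host callbacks.
interface GatewayHooks {
  audit: (request: UiRequest) => void;
  askUser: (request: UiRequest) => Promise<boolean>;
  forward: (request: UiRequest) => Promise<unknown>;
}

// This example's own denial code. MCP marks -32000 to -32019 as legacy
// and reserves -32020 to -32099 for the specification.
const USER_DENIED = -1;

function createUiGateway(hooks: GatewayHooks): (request: UiRequest) => Promise<UiResponse> {
  return async (request) => {
    // Log first so denied requests also appear in the audit trail.
    hooks.audit(request);
    if (request.method === "tools/call" && !(await hooks.askUser(request))) {
      return {
        jsonrpc: "2.0",
        id: request.id,
        error: { code: USER_DENIED, message: "Tool call denied by user" },
      };
    }
    return { jsonrpc: "2.0", id: request.id, result: await hooks.forward(request) };
  };
}
```

Routing every message through one function is what makes the channel auditable: the UI has no
second path to the host that could skip logging or consent.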

A full threat model analysis and mitigations are available in the
[full specification](https://github.com/modelcontextprotocol/ext-apps/blob/main/specification/draft/apps.mdx).

## Reference Implementation

* The [MCP-UI](https://github.com/idosal/mcp-ui) client and server SDKs support the patterns
  proposed in this spec.
* The [ext-apps](https://github.com/modelcontextprotocol/ext-apps) repository contains a prototype
  implementation by Olivier Chafik.