# SEP-2085: Governance Succession and Amendment Procedures
Source: https://modelcontextprotocol.io/seps/2085-governance-succession-and-amendment

> [!NOTE]
>
> This SEP has reached Final status and is preserved as a historical record of
> the design as accepted. Changes made to the protocol after finalization are
> not reflected here. Refer to the [current
> specification](/specification/latest) and its changelog for authoritative
> requirements.

| Field | Value |
| - | - |
| **SEP** | 2085 |
| **Title** | Governance Succession and Amendment Procedures |
| **Status** | Final |
| **Type** | Process |
| **Created** | 2025-12-05 |
| **Author(s)** | David Soria Parra ([@dsp-ant](https://github.com/dsp-ant)) |
| **Sponsor** | David Soria Parra ([@dsp-ant](https://github.com/dsp-ant)) |
| **PR** | [#2085](https://github.com/modelcontextprotocol/modelcontextprotocol/pull/2085) |

***

## Abstract

This SEP establishes formal procedures for Lead Maintainer succession and governance amendment within the Model Context Protocol (MCP) project. It defines how leadership transitions when a Lead Maintainer leaves their role and sets the requirements for proposing and approving changes to the governance structure itself.

## Motivation

The current MCP governance structure defines roles and responsibilities but lacks explicit procedures for two critical scenarios:

1. **Leadership Succession**: The governance document identifies Justin Spahr-Summers and David Soria Parra as Lead Maintainers (BDFLs) but does not specify what happens if one or both leave their roles. Without a defined succession process, an unexpected departure could create uncertainty about project leadership and decision-making authority.

2. **Governance Evolution**: As the MCP project and its community grow, the governance structure may need to adapt. There is currently no defined process for amending the governance document itself, which could lead to ad hoc changes made without proper community input, or to uncertainty about who has the authority to make them.

Establishing these procedures now, while project leadership is stable, ensures continuity and provides clear guidance before either scenario arises.

## Specification

The following sections shall be added to the MCP Governance document.

### Succession

If a Lead Maintainer leaves their role for any reason, the succession process begins upon their written notice or, if unable to provide notice, upon a determination by the remaining Lead Maintainer(s) or Core Maintainers that the Lead Maintainer is unable to continue serving.

If one or more Lead Maintainer(s) remain, they shall appoint a successor (by majority vote if multiple), and the remaining Lead Maintainer(s) will continue to govern until a successor is appointed.

If no Lead Maintainers remain, the Core Maintainers shall appoint a successor by majority vote within 30 days, and the project operates by two-thirds vote of Core Maintainers until a new Lead Maintainer is appointed.
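
The succession rules amount to a two-branch decision, which the following non-normative sketch (not part of the text added to the Governance document) makes concrete. `SuccessionPlan`, `plan_succession`, and their fields are hypothetical names. The vote counts are for the case where every member of the voting body casts a vote.

```python
from dataclasses import dataclass
from typing import Optional


@dataclass(frozen=True)
class SuccessionPlan:
    """Hypothetical summary of the rules that apply during a vacancy."""

    governing_body: str           # appoints the successor and governs meanwhile
    votes_to_appoint: int         # approvals needed to appoint a successor
    interim_votes: Optional[int]  # approvals per interim decision, if specified
    deadline_days: Optional[int]  # days allowed for the appointment, if specified


def majority(members: int) -> int:
    # Strictly more than half.
    return members // 2 + 1


def two_thirds(members: int) -> int:
    # Two-thirds rounded up to a whole vote, i.e. ceil(2 * members / 3).
    return (2 * members + 2) // 3


def plan_succession(remaining_leads: int, core_count: int) -> SuccessionPlan:
    if remaining_leads >= 1:
        # Remaining Lead Maintainers keep governing; no deadline is specified.
        return SuccessionPlan("Lead Maintainers", majority(remaining_leads), None, None)
    # No Lead Maintainers remain: Core Maintainers appoint within 30 days.
    return SuccessionPlan(
        "Core Maintainers",
        majority(core_count),
        two_thirds(core_count),
        30,
    )


# Hypothetical case: no Lead Maintainers remain and there are seven Core Maintainers.
plan = plan_succession(0, 7)
print(plan.votes_to_appoint, plan.interim_votes, plan.deadline_days)  # 4 5 30
```

With seven Core Maintainers all voting, appointing a successor takes fewer votes than an interim decision, and when exactly two Lead Maintainers remain and both vote, a majority means both must agree.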

### Amendment

Amendments to this governance structure may only be proposed by Lead Maintainers. Any proposed amendment must be approved by a two-thirds (2/3) majority of all Core Maintainers to take effect.

Amendment proposals shall:

1. Be submitted in writing with clear rationale for the proposed change
2. Include specific language describing the modification to existing governance provisions
3. Allow for a minimum comment period of five (5) days before voting
4. Be decided by recorded vote of Core Maintainers
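
The amendment requirements can be read as a checklist followed by a threshold test, as in this non-normative sketch (not part of the text added to the Governance document). `Proposal`, `amendment_passes`, and the maintainer names are hypothetical. The sketch assumes the five days are calendar days counted from submission and that exactly two-thirds is sufficient; it checks only that the rationale and amendment language are present, not that they are clear.

```python
from dataclasses import dataclass
from datetime import date, timedelta


@dataclass(frozen=True)
class Proposal:
    """Hypothetical record of a written amendment proposal."""

    proposer_is_lead: bool
    rationale: str
    amendment_text: str
    submitted: date


def amendment_passes(
    proposal: Proposal,
    vote_date: date,
    recorded_votes: dict[str, bool],
    core_maintainers: set[str],
) -> bool:
    if not core_maintainers or not proposal.proposer_is_lead:
        return False  # only Lead Maintainers may propose amendments
    if not proposal.rationale.strip() or not proposal.amendment_text.strip():
        return False  # rationale and specific language are both required
    # Assumption: five calendar days counted from submission.
    if vote_date - proposal.submitted < timedelta(days=5):
        return False
    # Count approvals from Core Maintainers only; a missing vote is not an approval.
    approvals = sum(1 for name in core_maintainers if recorded_votes.get(name, False))
    # The denominator is all Core Maintainers, not just those who voted.
    # Assumption: exactly two-thirds is enough.
    return 3 * approvals >= 2 * len(core_maintainers)


# Hypothetical case with six Core Maintainers.
core = {"a", "b", "c", "d", "e", "f"}
proposal = Proposal(True, "Reason for the change", "Revised wording", date(2026, 3, 2))
four_yes = {"a": True, "b": True, "c": True, "d": True, "e": False}
three_yes = {"a": True, "b": True, "c": True}

print(amendment_passes(proposal, date(2026, 3, 7), four_yes, core))   # True
print(amendment_passes(proposal, date(2026, 3, 7), three_yes, core))  # False
print(amendment_passes(proposal, date(2026, 3, 6), four_yes, core))   # False
```

Because the threshold is measured against all Core Maintainers, an abstention or absence has the same effect as a vote against: the second call fails even though every recorded vote is in favor.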

## Rationale

### Succession Process Design

The succession process is designed with several principles in mind:

* **Continuity**: Remaining Lead Maintainers continue to govern and can appoint successors without disrupting project governance.
* **Fallback Authority**: If all Lead Maintainers depart, Core Maintainers have clear authority to select new leadership, preventing a governance vacuum.
* **Time-Bound Process**: When no Lead Maintainers remain, the 30-day limit ensures succession happens promptly while allowing adequate time for deliberation.
* **Supermajority Interim Governance**: Requiring a two-thirds vote while no Lead Maintainer is in place ensures that major decisions made during the transition have broad support.

### Amendment Process Design

The amendment process balances stability with adaptability:

* **Lead Maintainer Proposal Authority**: Limiting proposal authority to Lead Maintainers prevents churn from frequent amendment proposals while ensuring that those most deeply invested in the project can drive necessary changes.
* **Core Maintainer Approval**: Requiring two-thirds Core Maintainer approval ensures amendments have broad support from those actively governing the project.
* **Comment Period**: The five-day minimum comment period allows affected parties to review a proposal and provide input before the vote.
* **Recorded Votes**: Recording each vote ensures accountability and provides a historical record of governance decisions.

### Alternatives Considered

**Succession by Election**: An open election process was considered but rejected as potentially disruptive and slow during a critical transition. The adopted process allows quick succession while the existing maintainer structure continues to act as a check.

**Amendment by Any Maintainer**: Allowing any maintainer to propose amendments was considered but rejected because it could lead to governance instability. Restricting proposals to Lead Maintainers balances stability with the ability to evolve.

**Longer Comment Periods**: Longer comment periods (e.g., 30 days) were considered but deemed excessive for a project that already has regular bi-weekly Core Maintainer meetings. Five days allows for at least one meeting cycle while enabling timely decisions.

## Backward Compatibility

This SEP adds new procedures without modifying existing governance structures, so it raises no backward compatibility concerns.

## Security Implications

This SEP has no direct security implications. Clear succession procedures do support security indirectly by ensuring that someone remains responsible for stewarding the project at all times, including for security-related decisions.

## Reference Implementation

Upon acceptance, this SEP will be implemented by adding the Succession and Amendment sections to `docs/community/governance.mdx`. The new sections will be inserted after the "Lead Maintainers (BDFL)" section and before the "Decision Process" section.

A draft pull request implementing these changes will be linked here once available.