# SEP-2106: Tools `inputSchema` & `outputSchema` Conform to JSON Schema 2020-12
Source: https://modelcontextprotocol.io/seps/2106-json-schema-2020-12

Final

Standards Track

> [!NOTE]
>
> This SEP has reached Final status and is preserved as a historical record of
> the design as accepted. Changes made to the protocol after finalization are
> not reflected here. Refer to the [current
> specification](/specification/latest) and its changelog for authoritative
> requirements.

| Field | Value |
| - | - |
| **SEP** | 2106 |
| **Title** | Tools `inputSchema` & `outputSchema` Conform to JSON Schema 2020-12 |
| **Status** | Final |
| **Type** | Standards Track |
| **Created** | 2026-01-06 |
| **Author(s)** | John McBride ([@jpmcb](https://github.com/jpmcb)), original proposal; Ola Hungerford ([@olaservo](https://github.com/olaservo)), current shepherd, post-SEP-1850 conversion |
| **Sponsor** | Ola Hungerford ([@olaservo](https://github.com/olaservo)) |
| **PR** | [#2106](https://github.com/modelcontextprotocol/modelcontextprotocol/pull/2106) |

***

## Abstract

This SEP proposes loosening the restrictions on `inputSchema`, `outputSchema`, and `structuredContent` to better support JSON Schema 2020-12. Specifically:

* **`inputSchema`**: Keeps `type: "object"` required (since tool arguments are objects), but allows any additional JSON Schema keywords, including composition keywords (`anyOf`, `oneOf`, `allOf`, etc.)
* **`outputSchema`**: Fully supports JSON Schema 2020-12, since MCP servers may return any valid JSON
* **`structuredContent`**: Accepts any JSON value that validates against `outputSchema`

This proposal lets MCP servers use the full expressiveness of JSON Schema 2020-12 while keeping existing object-only schemas and responses valid.

## Motivation

The current MCP specification restricts tool schemas in ways that conflict with full JSON Schema support:

1. **`inputSchema` restriction**: Only the `type`, `properties`, and `required` fields are allowed. This rules out composition keywords such as `anyOf`, `oneOf`, and `allOf`, which are needed to describe objects with alternative or combined shapes.

2. **`outputSchema` restriction**: It is likewise limited to `type: "object"` with only `properties` and `required`, even though the specification claims to support "JSON Schema."

3. **`structuredContent` restriction**: It is defined as `{ [key: string]: unknown }` (an object with string keys), which prevents returning arrays, a common API response pattern.

### Real-World Impact

Consider a weather API tool that returns hourly forecasts:

```json theme={null}
[
  { "hour": "09:00", "temp": 68, "conditions": "sunny" },
  { "hour": "10:00", "temp": 72, "conditions": "partly cloudy" },
  { "hour": "11:00", "temp": 75, "conditions": "cloudy" }
]
```

Currently, this natural array response is **impossible** because `structuredContent` must be an object. Developers are forced to wrap arrays in unnecessary container objects:

```json theme={null}
{
  "forecasts": [
    { "hour": "09:00", "temp": 68, "conditions": "sunny" },
    ...
  ]
}
```

This artificial constraint:

* Adds unnecessary nesting to responses
* Conflicts with common REST API patterns
* Prevents direct schema validation of array responses

### Schema Composition Use Cases

The current `inputSchema` restriction prevents legitimate schema patterns. With this SEP, tools can use composition keywords alongside `type: "object"`:

```json theme={null}
{
  "type": "object",
  "oneOf": [
    { "properties": { "id": { "type": "string" } }, "required": ["id"] },
    { "properties": { "name": { "type": "string" } }, "required": ["name"] }
  ]
}
```

This pattern lets a tool accept either an ID-based or a name-based lookup. It is a common API design, but it is currently unsupported because the schema allows only the `type`, `properties`, and `required` fields.
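
`oneOf` means "exactly one branch matches", which is easy to confuse with `anyOf`. The following is a minimal sketch of how the schema above evaluates, hand-written for these two branches only. The function names are hypothetical, and a real implementation would delegate to a JSON Schema validator.

```typescript
type Args = Record<string, unknown>;

// Hypothetical branch checks: each key is required and must be a string.
const matchesIdBranch = (args: Args): boolean => typeof args.id === "string";
const matchesNameBranch = (args: Args): boolean => typeof args.name === "string";

// Hypothetical helper mirroring `type: "object"` plus the two-branch `oneOf`.
function isValidLookup(value: unknown): boolean {
  // `type: "object"` excludes null, arrays, and primitives.
  if (typeof value !== "object" || value === null || Array.isArray(value)) {
    return false;
  }
  const args = value as Args;
  const branches = [matchesIdBranch, matchesNameBranch];
  // `oneOf` passes only when exactly one branch matches.
  return branches.filter((matches) => matches(args)).length === 1;
}
```

Under these semantics, `{ "id": "u1" }` and `{ "name": "Alice" }` are valid, while `{}` and `{ "id": "u1", "name": "Alice" }` are not. A tool that should accept both keys at once would use `anyOf` instead.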

## Specification

### 1. Loosen inputSchema

**Current definition:**

```typescript theme={null}
inputSchema: {
  type: "object";
  properties?: { [key: string]: object };
  required?: string[];
};
```

**Proposed definition:**

```typescript theme={null}
inputSchema: {
  $schema?: string;
  type: "object";
  [key: string]: unknown;
};
```

The `inputSchema` field retains the `type: "object"` requirement (since tool arguments are always objects), but now accepts any additional JSON Schema properties. This enables:

* Composition keywords: `anyOf`, `oneOf`, `allOf`, `not`
* Conditional schemas: `if`/`then`/`else`
* Reference schemas: `$ref`, `$defs`
* Any other valid JSON Schema 2020-12 keywords
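
As a sketch of what the loosened type admits, the schema below combines a conditional with a same-document reference. The `InputSchema` alias mirrors the proposed definition; the search tool and its `mode`, `query`, and `range` parameters are hypothetical.

```typescript
// Mirrors the proposed definition of `inputSchema`.
type InputSchema = {
  $schema?: string;
  type: "object";
  [key: string]: unknown;
};

// Hypothetical search tool: which argument is required depends on `mode`.
const searchInput: InputSchema = {
  $schema: "https://json-schema.org/draft/2020-12/schema",
  type: "object",
  properties: {
    mode: { enum: ["text", "range"] },
    query: { type: "string" },
    range: { $ref: "#/$defs/Range" }, // same-document reference
  },
  required: ["mode"],
  // When mode is "range", `range` is required; otherwise `query` is.
  if: { properties: { mode: { const: "range" } }, required: ["mode"] },
  then: { required: ["range"] },
  else: { required: ["query"] },
  $defs: {
    Range: {
      type: "object",
      properties: { from: { type: "integer" }, to: { type: "integer" } },
      required: ["from", "to"],
    },
  },
};
```

The `if`, `then`, `else`, and `$defs` keys have no place in the current definition; the index signature is what admits them.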

### 2. Loosen outputSchema

**Current definition:**

```typescript theme={null}
outputSchema?: {
  type: "object";
  properties?: { [key: string]: object };
  required?: string[];
};
```

**Proposed definition:**

```typescript theme={null}
outputSchema?: {
  $schema?: string;
  [key: string]: unknown;
};
```

The `outputSchema` field accepts any valid JSON Schema 2020-12 object, enabling schemas that validate arrays, primitives, or complex compositions. Unlike `inputSchema`, there is no `type: "object"` requirement since tool outputs can be any valid JSON.
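
The difference between the two fields can be sketched as runtime shape checks. The helper names are hypothetical, and the checks cover only the envelope given by the proposed definitions, not full meta-schema validation.

```typescript
type SchemaObject = { $schema?: string; [key: string]: unknown };

// Hypothetical check for the proposed `outputSchema` shape: any JSON object,
// with `$schema` either absent or a string.
function isOutputSchemaShape(value: unknown): value is SchemaObject {
  if (typeof value !== "object" || value === null || Array.isArray(value)) {
    return false;
  }
  const dialect = (value as Record<string, unknown>).$schema;
  return dialect === undefined || typeof dialect === "string";
}

// Hypothetical check for the proposed `inputSchema` shape: the same envelope,
// plus the root `type: "object"` requirement.
function isInputSchemaShape(value: unknown): boolean {
  return isOutputSchemaShape(value) && value.type === "object";
}
```

A schema such as `{ "type": "array" }` passes the output check and fails the input check. The boolean schemas `true` and `false`, although valid in JSON Schema, fail both because the proposed definitions are object types.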

### 3. Loosen structuredContent

**Current definition:**

```typescript theme={null}
structuredContent?: { [key: string]: unknown };
```

**Proposed definition:**

```typescript theme={null}
structuredContent?: unknown;
```

The `structuredContent` field accepts any valid JSON value that conforms to the tool's `outputSchema`. This includes:

* Objects: `{ "key": "value" }`
* Arrays: `[1, 2, 3]` or `[{ "id": "abc" }, { "id": "xyz" }]`
* Primitives: `"string"`, `42`, `true`, `null`
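
Because `null`, `false`, `0`, and `""` become legal values, a truthiness test can no longer tell whether the field is present. The sketch below shows one way to classify a result; the trimmed-down `ToolResult` interface and the function name are assumptions for illustration.

```typescript
// Hypothetical, trimmed-down result type: only the field under discussion.
interface ToolResult {
  structuredContent?: unknown;
}

type ContentKind = "absent" | "null" | "array" | "object" | "primitive";

// Hypothetical helper that classifies `structuredContent` by JSON kind.
function classifyStructuredContent(result: ToolResult): ContentKind {
  const value = result.structuredContent;
  // JSON has no `undefined`, so it can only mean the field was omitted.
  if (value === undefined) return "absent";
  // Check null and arrays first: `typeof` reports "object" for both.
  if (value === null) return "null";
  if (Array.isArray(value)) return "array";
  return typeof value === "object" ? "object" : "primitive";
}
```

A result of `{ structuredContent: 0 }` is classified as `"primitive"`, whereas `if (result.structuredContent)` would treat it as missing.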

### 4. Documentation Updates

Update `docs/specification/draft/server/tools.mdx`:

* Remove the statement that `structuredContent` is "returned as a JSON object"
* Clarify that `structuredContent` can be any JSON value conforming to `outputSchema`
* Add examples demonstrating array responses

### 5. Examples

#### Tool returning an array of objects

```json theme={null}
{
  "name": "list_users",
  "description": "List all users in the system",
  "inputSchema": {
    "type": "object",
    "properties": {
      "limit": { "type": "integer", "minimum": 1, "maximum": 100 }
    }
  },
  "outputSchema": {
    "type": "array",
    "items": {
      "type": "object",
      "properties": {
        "id": { "type": "string" },
        "name": { "type": "string" },
        "email": { "type": "string", "format": "email" }
      },
      "required": ["id", "name"]
    }
  }
}
```

Response:

```json theme={null}
{
  "content": [
    {
      "type": "text",
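      "text": "Found 2 users: Alice (u1, alice@example.com) and Bob (u2, bob@example.com)."
    },
    {
      "type": "text",
      "text": "[{\"id\":\"u1\",\"name\":\"Alice\",\"email\":\"alice@example.com\"},{\"id\":\"u2\",\"name\":\"Bob\",\"email\":\"bob@example.com\"}]"
    }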
  ],
  "structuredContent": [
    { "id": "u1", "name": "Alice", "email": "alice@example.com" },
    { "id": "u2", "name": "Bob", "email": "bob@example.com" }
  ]
}
```
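
To show what it means for this response to conform, here is a hand-written sketch of the checks that the `list_users` `outputSchema` implies. The type and function names are hypothetical, and production code would use a general-purpose validator instead.

```typescript
// Hypothetical type mirroring the `items` subschema.
interface User {
  id: string;
  name: string;
  email?: string;
}

// Checks one element: `id` and `name` are required, `email` is optional.
function isUser(value: unknown): value is User {
  if (typeof value !== "object" || value === null || Array.isArray(value)) {
    return false;
  }
  const item = value as Record<string, unknown>;
  return (
    typeof item.id === "string" &&
    typeof item.name === "string" &&
    // Only the type of `email` is checked here; its `format` is not asserted.
    (item.email === undefined || typeof item.email === "string")
  );
}

// Checks the root: `type: "array"` whose every element matches `items`.
function isUserList(value: unknown): value is User[] {
  return Array.isArray(value) && value.every(isUser);
}
```

The sketch skips `"format": "email"` because JSON Schema 2020-12 treats `format` as an annotation unless assertion is explicitly enabled.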

#### Tool with a composition schema

```json theme={null}
{
  "name": "find_resource",
  "description": "Find a resource by ID or name",
  "inputSchema": {
    "type": "object",
    "oneOf": [
      {
        "properties": { "id": { "type": "string", "format": "uuid" } },
        "required": ["id"]
      },
      {
        "properties": { "name": { "type": "string", "minLength": 1 } },
        "required": ["name"]
      }
    ]
  }
}
```

## Rationale

### Why not just allow arrays?

Extending `structuredContent` to allow arrays would be an incomplete solution. The root cause is that the schema types are artificially restricted to `type: "object"`, so an array result still could not be described by `outputSchema`. By allowing any valid JSON Schema, we:

1. Enable the full power of JSON Schema 2020-12
2. Align with the specification's claim of JSON Schema support
3. Provide a consistent, principled approach rather than piecemeal fixes

### Why not require a wrapper object?

Requiring arrays to be wrapped in objects (e.g., `{ "items": [...] }`) was considered but rejected because:

1. It adds unnecessary complexity to responses
2. It conflicts with common API design patterns
3. It prevents direct schema validation of the actual response structure
4. JSON Schema already handles array validation elegantly

### Real-World API Patterns

Many production APIs return arrays directly:

* **GitHub Events API**: Returns arrays of event objects
* **AccuWeather Search API**: Returns arrays of location matches
* **REST collection endpoints**: Standard `GET /users` returns `[{...}, {...}]`

Forcing wrapper objects creates friction for developers integrating existing APIs with MCP. Generic JSON Schema validation libraries should work without MCP-specific customization.

### Alignment with JSON Schema 2020-12

JSON Schema 2020-12 already defines keywords for schema composition and validation. Removing the artificial restrictions aligns MCP with industry standards (OpenAPI 3.1 uses JSON Schema 2020-12) and lets developers reuse their existing JSON Schema knowledge and tooling.

### SDK Ecosystem Evidence

The friction caused by current restrictions is not theoretical. FastMCP, one of the most popular Python SDKs for MCP, has implemented extensive workarounds:

1. **Explicit error messages** acknowledge the limitation:

   ```python theme={null}
   raise ValueError(
       f"Output schemas must represent object types due to MCP spec limitations."
   )
   ```

2. **Auto-wrapping infrastructure** adds complexity:
   * A `_WrappedResult` dataclass wraps non-object returns
   * A custom `x-fastmcp-wrap-result` extension enables client-side unwrapping
   * Both SDK and client need matching wrap/unwrap logic

3. **Real bugs** have resulted from these workarounds:
   * Issue #2455: `$ref` schemas without `type: object` broke every tool on the server
   * Issue #2421: Unexpected `{"result": ...}` wrapping confused users

These workarounds and bugs show that the current restrictions create real ecosystem friction, which SEP-2106 would eliminate.
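
The auto-wrapping pattern can be sketched as follows. This is not FastMCP's code: only the `result` key and the `x-fastmcp-wrap-result` name come from the description above, while the function names and the shape of the wrapped schema are assumptions.

```typescript
type Schema = Record<string, unknown>;

const WRAP_KEY = "x-fastmcp-wrap-result";

// Server side (hypothetical): advertise an object schema for non-object output.
function wrapSchema(schema: Schema): Schema {
  if (schema.type === "object") return schema;
  // Assumed shape of the wrapper schema.
  return {
    type: "object",
    properties: { result: schema },
    required: ["result"],
    [WRAP_KEY]: true,
  };
}

// Server side (hypothetical): nest the value to match the advertised schema.
function wrapValue(advertised: Schema, value: unknown): unknown {
  return advertised[WRAP_KEY] === true ? { result: value } : value;
}

// Client side (hypothetical): undo the nesting when the marker is present.
function unwrapValue(advertised: Schema, content: unknown): unknown {
  return advertised[WRAP_KEY] === true
    ? (content as { result: unknown }).result
    : content;
}
```

A client that does not recognize the marker sees `{ "result": ... }` instead of the original value, which is why both sides need matching logic.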

### OpenAPI Precedent

The OpenAPI specification went through a similar evolution. OpenAPI 3.0 used an "extended subset" of JSON Schema with custom restrictions (like requiring `nullable: true` instead of allowing `"null"` as a type).
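
The two ways of expressing a nullable value differ only slightly, but the gap forces tools to translate between them. A minimal sketch of that translation, assuming a single flat schema with a string `type` (the function name is hypothetical):

```typescript
type Schema = Record<string, unknown>;

// Hypothetical converter from OpenAPI 3.0 `nullable` to a JSON Schema type array.
// It handles only the top level and does not adjust `enum` or nested subschemas.
function nullableToTypeArray(schema: Schema): Schema {
  const { nullable, ...rest } = schema;
  if (nullable === true && typeof rest.type === "string") {
    return { ...rest, type: [rest.type, "null"] };
  }
  return rest;
}
```

For example, `{ "type": "string", "nullable": true }` becomes `{ "type": ["string", "null"] }`.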

OpenAPI 3.1 chose to align fully with JSON Schema 2020-12, accepting breaking changes to eliminate the friction. The result was better tooling compatibility and less ecosystem confusion.

| OpenAPI's Problem | MCP's Parallel |
| - | - |
| `type` must be string, not array | `inputSchema` only allows specific fields |
| Couldn't use standard null handling | Can't use `oneOf`/`anyOf` in schemas |
| Custom `nullable` keyword | Object-only `structuredContent` |
| Caused tooling confusion | Causes SDK workarounds |

MCP can learn from OpenAPI's experience rather than repeating the same evolution over several years.

## Backward Compatibility

This change is **wire-format backward compatible**: every message that was valid before remains valid. Whether a mixed-version pair interoperates, however, depends on which side is newer.

### Compatibility Matrix

| | New client (post-SEP) | Old client (pre-SEP) |
| - | - | - |
| **New server (post-SEP)** | Fully compatible. | Compatible **only when the server returns object-typed `structuredContent`**. Arrays/primitives in `structuredContent` may break. |
| **Old server (pre-SEP)** | Fully compatible. Existing object-only schemas remain valid. | Unchanged. |

The matrix is asymmetric: a new server that uses array or primitive `structuredContent` (or composition keywords in `inputSchema`) cannot assume an old client will accept the response or the tool definition. Old clients written against the previous wire format may reject `structuredContent` that is not a JSON object, or fail to validate an `inputSchema` containing keywords beyond `type`/`properties`/`required`.

To remain interoperable with older clients, **servers using array or primitive `structuredContent` MUST also emit a `TextContent` block containing the serialized JSON** (as already recommended in the tools specification). Clients that do not understand non-object `structuredContent` can fall back to the text content.
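
Both halves of this fallback can be sketched in a few lines. The interfaces are trimmed to the fields shown in this SEP's examples, and the helper names are hypothetical rather than part of any SDK.

```typescript
// Trimmed-down types; real results can carry other content kinds and fields.
interface TextBlock {
  type: "text";
  text: string;
}
interface ToolResult {
  content: TextBlock[];
  structuredContent?: unknown;
}

// Server side (hypothetical): always pair the value with its serialized form.
// Assumes `value` is a JSON value, so JSON.stringify returns a string.
function toToolResult(value: unknown): ToolResult {
  return {
    content: [{ type: "text", text: JSON.stringify(value) }],
    structuredContent: value,
  };
}

// Client side (hypothetical): recover the value from the text content alone.
function readFromText(result: ToolResult): unknown {
  for (const block of result.content) {
    try {
      return JSON.parse(block.text);
    } catch {
      // Not JSON (for example, a prose summary): try the next block.
    }
  }
  return undefined; // no block contained serialized JSON
}
```

Deriving the text block from the same value as `structuredContent` keeps the two representations from drifting apart.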

### TypeScript / SDK Migration

Widening the `structuredContent` field type from `{ [key: string]: unknown }` to `unknown` is a **source-breaking change for typed consumers**, even though the wire format is unchanged. Code such as:

```typescript theme={null}
const result = await client.callTool({ name: "get_weather", arguments: { ... } });
const temp = result.structuredContent?.temperature;        // previously compiled (type: unknown)
const city = result.structuredContent?.["city"] as string; // previously compiled
```

will no longer type-check after the change, because TypeScript forbids property access on `unknown` without a narrowing guard:

```typescript theme={null}
const sc = result.structuredContent;
// Rule out null/undefined, primitives, and arrays before reading properties.
if (sc && typeof sc === "object" && !Array.isArray(sc)) {
  const temp = (sc as Record<string, unknown>).temperature; // type: unknown
}
```

This break is intentional, since the previous type is wrong whenever a tool returns a non-object, but SDK maintainers SHOULD:

* Document the migration in SDK release notes.
* Where ergonomic, provide typed helpers (e.g. generics over a tool's `outputSchema`) so consumers do not need to write narrowing guards by hand.
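
One possible shape for such a helper takes a type guard and returns the narrowed value. This is a sketch, not an existing SDK API: `readStructured`, `Weather`, and `isWeather` are hypothetical, and an SDK might instead derive the guard from the tool's `outputSchema`.

```typescript
// Hypothetical helper: narrows `unknown` to T once, at the boundary.
function readStructured<T>(
  result: { structuredContent?: unknown },
  guard: (value: unknown) => value is T,
): T {
  const value = result.structuredContent;
  if (!guard(value)) {
    throw new Error("structuredContent does not match the expected shape");
  }
  return value;
}

// Hypothetical output type for the `get_weather` tool.
interface Weather {
  temperature: number;
}

function isWeather(value: unknown): value is Weather {
  return (
    typeof value === "object" &&
    value !== null &&
    typeof (value as Record<string, unknown>).temperature === "number"
  );
}

// `weather.temperature` is typed as number, with no cast at the call site.
const weather = readStructured({ structuredContent: { temperature: 68 } }, isWeather);
```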

### Migration Path

* **Servers**: No migration is required to keep working as before. To use array or primitive `structuredContent`, also emit a serialized `TextContent` fallback.
* **Clients**: Old clients continue to work against object-only servers. To consume the new flexibility, accept any JSON value in `structuredContent` and validate against `outputSchema` if present.
* **SDKs**: Update generated types to mirror the new schema (`unknown` for `structuredContent`, open-ended `inputSchema`/`outputSchema`) and call out the source-breaking type change in release notes.
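
The client step above might look like the following sketch. The validator is passed in as a parameter because this SEP does not prescribe a library; `Validator` and `acceptStructuredContent` are hypothetical names.

```typescript
type Schema = Record<string, unknown>;

// Assumption: an adapter around whichever JSON Schema 2020-12 validator is used.
type Validator = (schema: Schema, value: unknown) => boolean;

// Hypothetical client helper: accepts any JSON value, validates when it can.
function acceptStructuredContent(
  result: { structuredContent?: unknown },
  outputSchema: Schema | undefined,
  validate: Validator,
): unknown {
  const value = result.structuredContent;
  // Field omitted: there is nothing to validate.
  if (value === undefined) return undefined;
  // No object-only check here: the declared schema decides what is valid.
  if (outputSchema !== undefined && !validate(outputSchema, value)) {
    throw new Error("structuredContent does not conform to outputSchema");
  }
  return value;
}
```

Object-only servers are unaffected by this logic, since their results still validate against their `type: "object"` schemas.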

## Security Implications

JSON Schema validation already covers type checks, value constraints, and required fields, and implementations MUST continue to validate all inputs and outputs against declared schemas. Allowing the full JSON Schema 2020-12 vocabulary raises two areas that warrant explicit guidance.

### `$ref` Dereferencing (SSRF and Fetch-DoS)

JSON Schema 2020-12 permits `$ref` to point at an absolute URI, not just a JSON Pointer into the same document. A naive implementation that resolves every such `$ref` by issuing an HTTP request gives an attacker a primitive for server-side request forgery (SSRF) and fetch amplification: a malicious tool definition can cause the host to fetch arbitrary URLs, including internal metadata endpoints or large payloads designed to exhaust resources.

To mitigate this:

* Implementations **MUST NOT** automatically dereference `$ref` values that resolve to a network URI (i.e. anything that is not a same-document JSON Pointer such as `#/$defs/Foo` or an internal `$anchor`).
* "Automatically" here means "as part of normal validation or schema processing, without explicit operator action." Implementations **MAY** offer an opt-in mode that fetches non-local `$ref`s, but it MUST be disabled by default and SHOULD enforce an allowlist of hosts (or at minimum reject loopback, link-local, and private network addresses), apply timeouts and size limits, and log dereferenced URIs.
* Schemas that fail to validate due to an unresolved external `$ref` SHOULD be rejected rather than silently treated as permissive.
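
One conservative way to apply these rules is to scan a schema before handing it to a validator and reject anything that is not a fragment-only reference. This is a sketch with hypothetical function names; including `$dynamicRef` in the scan is an assumption beyond the text above.

```typescript
// Hypothetical pre-check: collects references that do not start with "#".
function findNonLocalRefs(schema: unknown): string[] {
  const found: string[] = [];
  // An explicit stack avoids call-stack overflow on deeply nested input.
  const stack: unknown[] = [schema];
  while (stack.length > 0) {
    const node = stack.pop();
    if (typeof node !== "object" || node === null) continue;
    for (const [key, value] of Object.entries(node)) {
      // Assumption: `$dynamicRef` is treated the same way as `$ref`.
      const isRef = key === "$ref" || key === "$dynamicRef";
      if (isRef && typeof value === "string") {
        // "#/$defs/Foo" (JSON Pointer) and "#foo" (anchor) stay in-document.
        if (!value.startsWith("#")) found.push(value);
      } else {
        stack.push(value);
      }
    }
  }
  return found;
}

// Rejects the schema instead of treating it as permissive.
function assertOnlyLocalRefs(schema: unknown): void {
  const refs = findNonLocalRefs(schema);
  if (refs.length > 0) {
    throw new Error(`Refusing to dereference: ${refs.join(", ")}`);
  }
}
```

The scan errs on the side of rejection: it also flags `$ref` strings inside `const` or `examples` data, and references that resolve to an `$id` embedded in the same document.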

### Composition-Keyword Resource Use

Composition keywords (`anyOf`, `oneOf`, `allOf`, `if`/`then`/`else`) and `$defs` enable expressive schemas, but pathological combinations can be expensive to validate. Implementations SHOULD apply reasonable bounds (for example, a maximum schema depth, a cap on the total number of subschemas, or a per-validation time budget) to prevent a malicious tool definition from acting as a CPU denial-of-service vector against the validator.
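
The depth and count bounds can be sketched as a single pass over the schema document. For simplicity the sketch counts every JSON object and array, which over-approximates the number of subschemas. The names and the numeric limits are assumptions, not values from this SEP.

```typescript
interface SchemaLimits {
  maxDepth: number;
  maxNodes: number;
}

// Assumed limits for illustration only; tune them per deployment.
const DEFAULT_LIMITS: SchemaLimits = { maxDepth: 64, maxNodes: 10000 };

// Hypothetical pre-check: returns false as soon as either bound is exceeded.
function isWithinLimits(
  schema: unknown,
  limits: SchemaLimits = DEFAULT_LIMITS,
): boolean {
  const stack: Array<[unknown, number]> = [[schema, 1]];
  let nodes = 0;
  while (stack.length > 0) {
    const [node, depth] = stack.pop()!;
    // Primitives are leaves and are not counted.
    if (typeof node !== "object" || node === null) continue;
    nodes += 1;
    if (depth > limits.maxDepth || nodes > limits.maxNodes) return false;
    for (const child of Object.values(node)) {
      stack.push([child, depth + 1]);
    }
  }
  return true;
}
```

A static check like this does not follow `$ref`, so a small schema can still expand into a large amount of work through repeated references. A per-validation time budget covers that case.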

## Reference Implementation

### TypeScript SDK

A reference implementation demonstrates the loosened type restrictions:

* **Branch**: [olaservo/typescript-sdk@sep-834-v1x](https://github.com/olaservo/typescript-sdk/tree/sep-834-v1x)
* **npm**: `@olaservo/mcp-sdk@1.25.2-sep834.4`
* **Key changes**:
  * `inputSchema`: Retains `type: "object"` but allows any additional JSON Schema properties (compositions like `oneOf`/`anyOf`)
  * `outputSchema`: Any valid JSON Schema object (arrays, primitives, objects, compositions)
  * `structuredContent`: Any JSON value (objects, arrays, or primitives)
  * `McpServer`: High-level API updated to support array and primitive `outputSchema`

### Everything Server Demo Tools

Three demo tools were added to the `everything` server to demonstrate SEP-2106 capabilities:

* **Branch**: [olaservo/servers@sep-834-json-schema-2020-12](https://github.com/olaservo/servers/tree/sep-834-json-schema-2020-12/src/everything)
* **npm**: `@olaservo/mcp-server-everything-sep834@1.1.0-sep834.1`
* **Tools**:
  * `get-weather-forecast`: Returns a **raw array** of hourly forecasts directly in `structuredContent`
    * Matches the example in SEP-2106's Motivation section
    * `outputSchema`: `z.array(HourlyForecastSchema)` (array type at the root)
    * `structuredContent`: `[{hour, temp, conditions}, ...]` (direct array)
  * `find-by-id-or-name`: Demonstrates flexible input patterns (accepts `id` or `name`)
  * `get-count`: Returns a **raw number** directly in `structuredContent` (not wrapped in an object)
    * `outputSchema`: `z.number()` (primitive type at the root)
    * `structuredContent`: `42` (direct primitive)

### Related Links

* Original PR: [https://github.com/modelcontextprotocol/modelcontextprotocol/pull/881](https://github.com/modelcontextprotocol/modelcontextprotocol/pull/881)
* Related issue: [https://github.com/modelcontextprotocol/modelcontextprotocol/issues/834](https://github.com/modelcontextprotocol/modelcontextprotocol/issues/834)
* `outputSchema` type restriction inconsistency: [https://github.com/modelcontextprotocol/modelcontextprotocol/issues/1906](https://github.com/modelcontextprotocol/modelcontextprotocol/issues/1906)
* TypeScript SDK schema types: [https://github.com/modelcontextprotocol/typescript-sdk/issues/1149](https://github.com/modelcontextprotocol/typescript-sdk/issues/1149)
* SEP-2200 (Clarify Tool Result Content and Model Visibility): [https://github.com/modelcontextprotocol/modelcontextprotocol/pull/2200](https://github.com/modelcontextprotocol/modelcontextprotocol/pull/2200)

### Implementation Guidance

SDK implementations will need to:

1. Update `inputSchema` types to retain `type: "object"` but allow any additional JSON Schema properties
2. Update `outputSchema` types to allow any valid JSON Schema object (remove the `type: "object"` constraint)
3. Update `structuredContent` types to accept any valid JSON value
4. Update JSON Schema definitions accordingly

## Acknowledgments

This proposal builds on discussions in GitHub issue #834 and incorporates feedback from the MCP community.