# SEP-2127: MCP Server Cards - HTTP Server Discovery
Source: https://modelcontextprotocol.io/seps/2127-mcp-server-cards

> [!NOTE]
>
> This SEP has reached Final status and is preserved as a historical record of
> the design as accepted. Changes made to the protocol after finalization are
> not reflected here. Refer to the [current
> specification](/specification/latest) and its changelog for authoritative
> requirements.

| Field | Value |
| - | - |
| **SEP** | 2127 |
| **Title** | MCP Server Cards - HTTP Server Discovery |
| **Status** | Final |
| **Type** | Extensions Track |
| **Created** | 2026-01-21 |
| **Author(s)** | David Soria Parra ([@dsp-ant](https://github.com/dsp-ant)), Sam Morrow ([@SamMorrowDrums](https://github.com/SamMorrowDrums)), Tadas Antanavicius ([@tadasant](https://github.com/tadasant)); on behalf of the Server Card Working Group |
| **Sponsor** | David Soria Parra ([@dsp-ant](https://github.com/dsp-ant)) |
| **PR** | [#2127](https://github.com/modelcontextprotocol/modelcontextprotocol/pull/2127) |

***

## Abstract

This SEP proposes a standardized, self-contained format for describing MCP servers for pre-connection discovery. The format lets clients automatically discover available transports, protocol versions, and connection guidance before establishing a connection.

As an Extensions Track SEP (per [SEP-2133](./2133-extensions.md)), this document charters the **Server Card** extension and names its Working Group and maintainers. The detailed, normative wire format (the Server Card schema, field definitions, discovery mechanics, and full security analysis) is maintained in the [experimental-ext-server-card](https://github.com/modelcontextprotocol/experimental-ext-server-card) repository rather than inline here, following the precedent set by [SEP-1865 (MCP Apps)](./1865-mcp-apps-interactive-user-interfaces-for-mcp.md).

## Motivation

MCP clients need an out-of-band way to discover remote servers before choosing or opening a transport. Runtime mechanisms such as `server/discover` become available only after a client already knows where to connect, so they cannot help a client find, configure, or display a server it has not yet connected to.

### Current Pain Points

* **Manual Endpoint Configuration**: Users must manually configure transport URLs for each server, with no standardized discovery mechanism.
* **No Domain-Level Discovery**: Clients cannot automatically discover available MCP servers on a domain. This prevents automated integration scenarios, such as registry crawling or service auto-detection.
* **No Out-of-Band Metadata**: Runtime discovery still requires a configured transport and a live connection, so it cannot support domain crawling, indexing, or pre-connection configuration.

### Proposed Solution

This SEP introduces **MCP Server Cards**: structured metadata documents that servers expose through standardized mechanisms. For domain-level discovery, an AI Catalog can link to or embed the relevant Server Cards. Cards themselves can be hosted at any unreserved URI, with `<streamable-http-url>/server-card` reserved as the recommended location. These documents provide static server information without requiring the client to open an MCP connection.
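
As a minimal sketch, a client that already knows a Streamable HTTP URL could derive the recommended card location as follows. The function name and example host are hypothetical.

```typescript
// Hypothetical helper: builds <streamable-http-url>/server-card.
function recommendedCardUrl(streamableHttpUrl: string): string {
  return streamableHttpUrl + "/server-card";
}

// mcp.example.com is a placeholder host.
const cardUrl = recommendedCardUrl("https://mcp.example.com/mcp");
// "https://mcp.example.com/mcp/server-card"
```

Because this location is only recommended, a missing document at the derived URL does not prove that the server has no card elsewhere.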

### Enabled Use Cases

* **Autoconfiguration**: IDE extensions can automatically configure themselves when pointed at a domain, eliminating manual setup.
* **Automated Discovery**: Clients and registries can crawl domains to discover available MCP servers, enabling ecosystem-wide server indexes.
* **Reduced Latency**: Clients can display server information and metadata without opening a connection to each advertised endpoint.

### Relationship to `server/discover`

Server Cards provide out-of-band, HTTP-oriented discovery: public, cacheable, and indexable metadata that can tell a client where to connect. The [`server/discover`](https://modelcontextprotocol.io/specification/draft/server/discover) RPC provides live, in-protocol discovery consistently across transports once an endpoint is known and reachable. The mechanisms overlap in identity, endpoint, and protocol-version metadata and SHOULD remain aligned. If they disagree, clients SHOULD prefer the live `server/discover` values.
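
The precedence rule can be sketched as a field-by-field merge in which live values win and card values fill gaps. The `DiscoveryMetadata` shape, the `reconcile` function, and the sample values are hypothetical; they stand in for whatever normalized form a client builds from a card and from a `server/discover` result.

```typescript
// Hypothetical normalized view of metadata that both sources may report.
interface DiscoveryMetadata {
  name?: string;
  version?: string;
  supportedProtocolVersions?: string[];
}

// Prefers each live value; uses the card's value only when the live one is absent.
function reconcile(card: DiscoveryMetadata, live: DiscoveryMetadata): DiscoveryMetadata {
  return {
    name: live.name ?? card.name,
    version: live.version ?? card.version,
    supportedProtocolVersions:
      live.supportedProtocolVersions ?? card.supportedProtocolVersions,
  };
}

// Illustrative case: a cached card lags behind a freshly deployed server.
const merged = reconcile(
  { name: "example-server", version: "1.0.0" },
  { version: "1.1.0" },
);
// merged.version is "1.1.0" (live); merged.name is "example-server" (card)
```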

### Discovery

#### Relationship to AI Catalog

The [AI Catalog](https://github.com/Agent-Card/ai-catalog) provides a decentralized, protocol-agnostic mechanism for identifying AI artifacts. An AI Catalog entry can link to or embed an MCP Server Card, leaving the catalog responsible for domain-level discovery and the Server Card responsible for MCP-specific identity and connection details.
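
A minimal sketch of how a crawler might treat the two entry styles: embedded cards are usable immediately, while linked cards need one more HTTP request. The `CatalogEntry` shape, its `kind` discriminator, and the URLs are hypothetical and do not reflect the actual AI Catalog format.

```typescript
// Simplified card containing only the identity fields named in this SEP.
interface ServerCard {
  name: string;
  version: string;
  description: string;
}

// Hypothetical entry shape; not the real AI Catalog schema.
type CatalogEntry =
  | { kind: "link"; url: string }
  | { kind: "embedded"; card: ServerCard };

// Separates cards already in hand from card URLs that still need fetching.
function partitionEntries(entries: CatalogEntry[]): {
  cards: ServerCard[];
  toFetch: string[];
} {
  const cards: ServerCard[] = [];
  const toFetch: string[] = [];
  for (const entry of entries) {
    if (entry.kind === "embedded") {
      cards.push(entry.card);
    } else {
      toFetch.push(entry.url);
    }
  }
  return { cards, toFetch };
}

// Placeholder data with one entry of each style.
const partitioned = partitionEntries([
  { kind: "link", url: "https://mcp.example.com/mcp/server-card" },
  {
    kind: "embedded",
    card: { name: "example-server", version: "1.0.0", description: "Example" },
  },
]);
```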

#### MCP Connection Details

Compared with a protocol-agnostic catalog entry, an MCP Server Card provides a richer, MCP-specific definition that clients can use to connect and begin performing MCP operations. The canonical discovery path and the relationship to the broader [AI Catalog](https://github.com/Agent-Card/ai-catalog) are specified in the extension repository's [`docs/discovery.md`](https://github.com/modelcontextprotocol/experimental-ext-server-card/blob/main/docs/discovery.md).

Example:

* "Restaurant A" works with platform "Restaurant Reservations SaaS" to provide MCP-powered bookings for their restaurant
* Restaurant A also works with platform "Jobs SaaS" to provide MCP-powered job listings to prospective job seekers
* Restaurant A would advertise the two relevant Server Cards in an AI Catalog at `restaurant-a.com/.well-known/ai-catalog.json`
* Restaurant Reservations SaaS would expose a Server Card per restaurant it hosts (one for Restaurant A, one for Restaurant B, etc.)
* Jobs SaaS would expose a Server Card per entity it hosts (one for Restaurant A, one for Coffee Shop B, etc.)
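
The Restaurant A scenario can be sketched as data to show that the catalog and the cards live on different hosts. Only the catalog path comes from the example; the SaaS URLs are hypothetical placeholders.

```typescript
// Catalog location from the example.
const catalogUrl = "https://restaurant-a.com/.well-known/ai-catalog.json";

// Card URLs the catalog links to, on hypothetical SaaS hosts.
const cardUrls = [
  "https://reservations.example/restaurant-a/mcp/server-card",
  "https://jobs.example/restaurant-a/mcp/server-card",
];

// Hosts, other than the catalog's own, that serve the advertised cards.
const catalogHost = new URL(catalogUrl).host;
const externalHosts = cardUrls
  .map((cardUrl) => new URL(cardUrl).host)
  .filter((host) => host !== catalogHost);
// ["reservations.example", "jobs.example"]
```

Restaurant A maintains only the list of links, and each platform updates its own per-tenant card without changes to the catalog.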

MCP Server Cards can be developed and revised independently of AI Catalog, as long as catalog entries can identify Server Cards hosted and maintained elsewhere.

### Relationship to the MCP Registry's `server.json`

MCP Server Cards describe *remote* MCP connectivity only. The MCP Registry's [`server.json`](https://github.com/modelcontextprotocol/registry/blob/main/docs/reference/server-json/generic-server-json.md) separately describes registry entries, including locally installable packages and their runtime configuration. The Registry owns that schema; the Server Card extension does not define a `Server` superset or package-installation types.

Where the formats cover the same concepts, such as identity, documentation, and remote endpoints, they use compatible metadata where practical. A Registry entry can reference or embed a card's remote information, while vendors that need to attach installation hints directly to a card can use namespaced `_meta`.
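
A minimal sketch of a vendor-specific installation hint carried in `_meta`. The key `com.example/install-hint` and the `InstallHint` shape are placeholders for illustration, and the key's prefix uses the reverse-DNS notation that the MCP specification recommends for `_meta` keys; the extension does not define package-installation types.

```typescript
// Hypothetical vendor-defined payload.
interface InstallHint {
  docsUrl: string;
}

interface CardWithMeta {
  name: string;
  _meta?: Record<string, unknown>;
}

// Hypothetical namespaced key owned by the vendor.
const INSTALL_HINT_KEY = "com.example/install-hint";

// Returns the hint only when it is present and well-formed; other keys are ignored.
function readInstallHint(card: CardWithMeta): InstallHint | undefined {
  const value = card._meta?.[INSTALL_HINT_KEY];
  if (typeof value !== "object" || value === null) return undefined;
  const docsUrl = (value as Record<string, unknown>).docsUrl;
  return typeof docsUrl === "string" ? { docsUrl } : undefined;
}

const hint = readInstallHint({
  name: "example-server",
  _meta: { [INSTALL_HINT_KEY]: { docsUrl: "https://example.com/install" } },
});
```

Treating `_meta` values as `unknown` until checked lets clients that do not recognize a namespace skip it safely.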

## Specification

The full specification is maintained in the
[experimental-ext-server-card](https://github.com/modelcontextprotocol/experimental-ext-server-card)
repository. The TypeScript file [`schema.ts`](https://github.com/modelcontextprotocol/experimental-ext-server-card/blob/main/schema.ts)
is the single source of truth; the generated [`schema.json`](https://github.com/modelcontextprotocol/experimental-ext-server-card/blob/main/schema.json)
and the discovery mechanics in [`docs/discovery.md`](https://github.com/modelcontextprotocol/experimental-ext-server-card/blob/main/docs/discovery.md)
are derived from it.

For purposes of SEP review, [extension repository snapshot `526201bb`](https://github.com/modelcontextprotocol/experimental-ext-server-card/tree/526201bbc80231daa40ffcdecfc9da4e54e5dc93) captures the contract considered by this proposal. After acceptance, implementers should follow the current, versioned extension specification rather than this historical snapshot. As defined by [SEP-2133](./2133-extensions.md#iteration), extension maintainers may evolve the specification independently while preserving backward compatibility; breaking changes require a new extension identifier.

At a high level, the Server Card extension introduces:

* **Server Card document**: A static metadata document describing a *remote* MCP server. It contains the server's identity (`name`, `version`, `description`, optional `title` / `icons` / `repository` / `websiteUrl`), its remote transport endpoints (URLs, headers, variable templates, supported protocol versions), and optional namespaced `_meta` data. `_meta` is not used to advertise MCP capabilities or negotiated extension support. The precise field set is defined in the extension repository's [`schema.ts`](https://github.com/modelcontextprotocol/experimental-ext-server-card/blob/main/schema.ts).
* **Discovery**: An AI Catalog can link to or embed multiple cards. Cards can be hosted at any unreserved URI, with `<streamable-http-url>/server-card` reserved as the recommended location. The media types, catalog format, and browser-oriented CORS and caching guidance are specified in [`docs/discovery.md`](https://github.com/modelcontextprotocol/experimental-ext-server-card/blob/main/docs/discovery.md).
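
The following non-normative sketch shows roughly how these pieces fit together, including filling in a templated endpoint URL. The identity field names and `supportedProtocolVersions` come from this SEP; the `remotes` field, the field types, the `{variable}` template syntax, and all sample values are assumptions, and `schema.ts` remains authoritative.

```typescript
// Assumed endpoint shape; consult schema.ts for the real one.
interface RemoteEndpoint {
  url: string; // may contain {variable} placeholders (assumed syntax)
  supportedProtocolVersions?: string[];
}

// Simplified card: icons, repository, and headers are omitted for brevity.
interface ServerCard {
  name: string;
  version: string;
  description: string;
  title?: string;
  websiteUrl?: string;
  remotes?: RemoteEndpoint[]; // assumed field name
  _meta?: Record<string, unknown>;
}

// Replaces each {variable} with a URL-encoded value; throws if one is missing.
function expandUrl(template: string, values: Record<string, string>): string {
  return template.replace(/\{(\w+)\}/g, (_match: string, key: string) => {
    const value = values[key];
    if (value === undefined) throw new Error(`missing value for ${key}`);
    return encodeURIComponent(value);
  });
}

// Placeholder card for a multi-tenant service.
const card: ServerCard = {
  name: "example-reservations",
  version: "1.0.0",
  description: "Restaurant bookings",
  remotes: [
    {
      url: "https://mcp.example.com/{tenant}/mcp",
      supportedProtocolVersions: ["2025-06-18"],
    },
  ],
};

const endpoints = (card.remotes ?? []).map((remote) =>
  expandUrl(remote.url, { tenant: "restaurant-a" }),
);
// ["https://mcp.example.com/restaurant-a/mcp"]
```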

As an extension, MCP Server Cards are **optional** and additive: servers that do not publish a card continue to work normally through standard MCP connections and runtime discovery (see [Backward Compatibility](#backward-compatibility)).

## Rationale

### Why Use `.well-known` for AI Catalog?

For automated domain-level discovery, an AI Catalog can be published at `/.well-known/ai-catalog.json`. The `.well-known` URI pattern is an established IETF standard (RFC 8615) used by many protocols for service discovery, including OAuth 2.0 Authorization Server Metadata (RFC 8414). This approach:

* Provides a predictable, standardized location for discovery
* Requires no prior knowledge of server configuration
* Works with standard HTTP infrastructure (caches, CDNs, load balancers)
* Is already familiar to developers working with web services
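
A minimal sketch of why no prior configuration is needed: the catalog URL depends only on the origin. The helper name is hypothetical, and defaulting to HTTPS for a bare domain is an assumption.

```typescript
// Hypothetical helper: accepts a bare domain or any URL on that domain.
function catalogUrlFor(domainOrUrl: string): string {
  // Assumption: bare domains are contacted over HTTPS.
  const base = domainOrUrl.includes("://") ? domainOrUrl : `https://${domainOrUrl}`;
  // The leading slash discards the base path, placing the URL at the origin root.
  return new URL("/.well-known/ai-catalog.json", base).toString();
}

const discoveredCatalog = catalogUrlFor("restaurant-a.com");
// "https://restaurant-a.com/.well-known/ai-catalog.json"
```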

### Why Align with Registry Metadata?

MCP Server Cards aim to provide a static representation of server identity and connection details so that clients can discover and connect to servers they did not previously know about.

The MCP Registry and Server Cards serve different consumers but share concepts such as server identity and remote endpoints. Reusing compatible field names where those concepts overlap reduces needless translation while allowing each owner to evolve its schema independently.

### Why Exclude Primitives?

This specification intentionally omits primitive definitions (tools, resources, and prompts) from Server Cards. MCP servers are inherently dynamic: the primitives a server exposes can vary by authenticated user, session, configuration, feature flags, deployment state, and more. A static document cannot reliably represent this surface, and there is currently no viable substitute for listing primitives at runtime through the protocol's standard operations (`tools/list`, `resources/list`, `prompts/list`) under the logged-in user's identity. Including primitives prematurely risks disadvantaging dynamic servers and encouraging clients to rely on information that may be incorrect. A follow-on SEP should address the prerequisites, such as variant enumeration and clear consumer contracts, before primitive advertisement is added.
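
A small sketch illustrates the problem: when the logic behind `tools/list` depends on the caller, no single static list is correct for everyone. The roles, feature flag, and tool names are hypothetical.

```typescript
// Hypothetical per-request context known only after authentication.
interface RequestContext {
  role: "guest" | "staff";
  betaEnabled: boolean;
}

// Returns the tool names this caller would see at runtime.
function listToolNames(ctx: RequestContext): string[] {
  const tools = ["search_availability"];
  if (ctx.role === "staff") tools.push("cancel_any_booking");
  if (ctx.betaEnabled) tools.push("suggest_table");
  return tools;
}

const guestTools = listToolNames({ role: "guest", betaEnabled: false });
const staffTools = listToolNames({ role: "staff", betaEnabled: true });
```

A card listing the guest view would hide tools from staff, and a card listing the staff view would advertise tools that guests cannot call.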

For the same reason, the initial Server Card format does not advertise MCP capabilities or extension support. `supportedProtocolVersions` lets a client determine whether it can attempt a connection; capabilities and extensions describe negotiated runtime behavior and can depend on the client, identity, configuration, and deployment state. They remain available through live protocol negotiation. Namespaced `_meta` is for non-standard metadata and is not a substitute for standardized capability or extension fields. A future revision can add those fields once it defines how static claims relate to runtime variants.
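
A minimal sketch of the pre-connection check that `supportedProtocolVersions` enables. The function name is hypothetical, the version lists are illustrative, and ordering the client's list by preference is an assumption.

```typescript
// Returns the client's most preferred version that the card also advertises,
// or undefined when the two lists do not overlap.
function pickProtocolVersion(
  clientVersions: string[], // assumed to be ordered most preferred first
  cardVersions: string[],
): string | undefined {
  const advertised = new Set(cardVersions);
  return clientVersions.find((version) => advertised.has(version));
}

const candidate = pickProtocolVersion(
  ["2025-06-18", "2025-03-26"],
  ["2025-03-26", "2024-11-05"],
);
// "2025-03-26"
```

The result is only a hint about whether a connection attempt is worthwhile; the version actually used is settled with the live server.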

### Why Not Wait for Primitives?

The debate around primitives should not delay Server Card adoption. Discovery (knowing that a server exists, where to connect, and which transports and protocol versions it supports) is valuable on its own. It provides the information an end user or IDE needs to install and configure a server, and the information a registry needs to index one. None of this depends on knowing the server's tool list in advance.

Server Cards without primitives already enable the core use cases that motivate this SEP: autoconfiguration, domain-level discovery, reduced-latency metadata retrieval, and registry integration. Primitives can be added in a future revision once the ecosystem has mechanisms to advertise them safely. Shipping correct discovery now is more important than shipping a larger surface that risks being wrong.

### Other Considered Discovery Mechanisms

**DNS-based discovery**: We considered using DNS TXT records for discovery, similar to DKIM or SPF. However, this approach would be limited to domain-level discovery and wouldn't work for path-based or port-based MCP servers, making it too restrictive.

**Header-based discovery**: We considered using HTTP headers (similar to `Link` headers) to advertise Server Card locations. While this could work, the client must already know the main endpoint and send it a request first, which removes many of the benefits of pre-connection discovery.

## Backward Compatibility

This SEP is fully backward compatible with existing MCP implementations:

* Server Cards are **optional**. Servers that don't implement them continue to work normally through standard MCP connections and runtime discovery.
* Clients that don't support Server Cards can ignore them and connect using configured endpoints.
* No changes to core MCP protocol messages or connection flows are required.
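
A minimal sketch of this additive behavior on the client side: a missing or unreadable card never blocks a connection to a configured endpoint. The types and function name are hypothetical, and treating every non-200 or unparsable response as "no card" is an assumption.

```typescript
// Hypothetical summary of a card fetch; null means the request itself failed.
interface CardResponse {
  status: number;
  body: string;
}

interface ConnectionPlan {
  url: string;
  card?: unknown; // advisory metadata, not yet validated against the schema
}

// Always keeps the configured endpoint; attaches the card only if it parses as JSON.
function planConnection(
  configuredUrl: string,
  response: CardResponse | null,
): ConnectionPlan {
  if (response === null || response.status !== 200) {
    return { url: configuredUrl };
  }
  try {
    return { url: configuredUrl, card: JSON.parse(response.body) };
  } catch {
    return { url: configuredUrl };
  }
}

// A server without a card: the client proceeds exactly as before.
const plan = planConnection("https://mcp.example.com/mcp", { status: 404, body: "" });
```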

### Migration Path

1. **Phase 1** (Optional): Servers can begin exposing Server Cards without requiring client support.
2. **Phase 2** (Recommended): Clients can fetch Server Cards for discovery and pre-connection validation.
3. **Phase 3** (Future): The ecosystem can build tooling around Server Cards for registries, security scanning, and automated discovery.

## Security Implications

Server Cards are publicly accessible, read-only metadata documents served over HTTP, and the extension's security posture follows from that:

* **Information disclosure**: Cards are public by design; servers MUST NOT include credentials, internal network topology, proprietary logic, or user/session-specific data.
* **Primitive exclusion as a safety property**: Cards deliberately exclude primitive definitions (tools, resources, prompts) so clients cannot trust a static manifest for access-control or safety decisions; primitives are always validated at runtime via standard list operations.
* **CORS**: Wide-open CORS (`Access-Control-Allow-Origin: *`) is acceptable because cards carry only public, read-only metadata.
* **Transport security and man-in-the-middle (MITM) attacks**: Cards SHOULD be served over HTTPS with certificate validation. Because cards are advisory and clients verify their claims against live runtime metadata, a compromised card primarily affects discoverability rather than security.
* **Denial of service**: Servers SHOULD rate-limit discovery endpoints and clients SHOULD respect cache headers.
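
A minimal server-side sketch of the disclosure, CORS, and caching points: public fields are copied from internal configuration by allowlist, and the response carries open CORS and cache headers. The configuration shape is hypothetical; the media types and caching guidance are in `docs/discovery.md`. Rate limiting and TLS are left to the hosting layer.

```typescript
// Hypothetical internal configuration that mixes public and private values.
interface ServerConfig {
  name: string;
  version: string;
  description: string;
  databasePassword: string; // must never reach the card
}

interface CardHttpResponse {
  status: number;
  headers: Record<string, string>;
  body: string;
}

function buildCardResponse(config: ServerConfig): CardHttpResponse {
  // Copy named public fields only, so new private fields cannot leak by default.
  const { name, version, description } = config;
  return {
    status: 200,
    headers: {
      "Content-Type": "application/mcp-server-card+json", // Server Card media type
      "Access-Control-Allow-Origin": "*", // acceptable for public, read-only data
      "Cache-Control": "public, max-age=3600", // one-hour lifetime
    },
    body: JSON.stringify({ name, version, description }),
  };
}

const cardResponse = buildCardResponse({
  name: "example-server",
  version: "1.0.0",
  description: "Example",
  databasePassword: "placeholder-secret",
});
```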

The full threat model and the normative CORS/caching/transport requirements are maintained in the extension repository's [`docs/discovery.md`](https://github.com/modelcontextprotocol/experimental-ext-server-card/blob/main/docs/discovery.md).

## Reference Implementation

The Server Card extension is incubated in the
[experimental-ext-server-card](https://github.com/modelcontextprotocol/experimental-ext-server-card)
repository, which holds the TypeScript schema source of truth, the generated JSON Schema,
discovery documentation, and valid/invalid example documents exercised by a validation script.

[python-sdk#2951](https://github.com/modelcontextprotocol/python-sdk/pull/2951) is an experimental
Server Cards implementation for the Python SDK by @dsp-ant: server-side card construction and
serving, client-side fetch and validation, and Pydantic models for the `ServerCard` shape, with tests
that round-trip the conformance examples.

[go-sdk#1024](https://github.com/modelcontextprotocol/go-sdk/pull/1024) provides an experimental
Go SDK server-side reference implementation for constructing and serving Server Cards.

[tadasant/goose#1](https://github.com/tadasant/goose/pull/1) demonstrates Server Card discovery and
installation in the Goose CLI and Desktop client.

## Working Group and Maintainers

* **Working Group**: Server Card Working Group (see the [Server Card WG discussion #2563](https://github.com/modelcontextprotocol/modelcontextprotocol/discussions/2563)).
* **Extension Maintainers**: David Soria Parra (@dsp-ant), Sam Morrow (@SamMorrowDrums), Tadas Antanavicius (@tadasant).
* **Extension repository**: [modelcontextprotocol/experimental-ext-server-card](https://github.com/modelcontextprotocol/experimental-ext-server-card) (graduating to `ext-server-card` on acceptance).

## References

* [SEP-1865: MCP Apps (Extensions Track precedent)](./1865-mcp-apps-interactive-user-interfaces-for-mcp.md)
* [SEP-2133: Extensions](./2133-extensions.md)
* [RFC 8414: OAuth 2.0 Authorization Server Metadata](https://datatracker.ietf.org/doc/html/rfc8414)
* [RFC 8615: Well-Known URIs](https://datatracker.ietf.org/doc/html/rfc8615)
* [MCP Protocol Specification](https://modelcontextprotocol.io/specification)
* [Original GitHub Issue #1649](https://github.com/modelcontextprotocol/modelcontextprotocol/issues/1649)