# SEP-2133: Extensions
Source: https://modelcontextprotocol.io/seps/2133-extensions

> [!NOTE]
>
> This SEP has reached Final status and is preserved as a historical record of
> the design as accepted. Changes made to the protocol after finalization are
> not reflected here. Refer to the [current
> specification](/specification/latest) and its changelog for authoritative
> requirements.

| Field | Value |
| - | - |
| **SEP** | 2133 |
| **Title** | Extensions |
| **Status** | Final |
| **Type** | Standards Track |
| **Created** | 2025-01-21 |
| **Author(s)** | Peter Alexander ([@pja-ant](https://github.com/pja-ant)) |
| **Sponsor** | None (seeking sponsor) |
| **PR** | [#2133](https://github.com/modelcontextprotocol/modelcontextprotocol/pull/2133) |

***

## Abstract

This SEP establishes a lightweight framework for extending the Model Context Protocol through optional, composable extensions. It defines a governance model and presentation structure for extensions that allow the MCP ecosystem to evolve while keeping the core protocol stable. Extensions enable experimentation with new capabilities without forcing adoption across all implementations, and they give the community clear extension points for proposing, reviewing, and adopting enhanced functionality.

This SEP defines both official extensions (maintained by MCP maintainers) and experimental extensions (an incubation pathway for Working Groups and Interest Groups to prototype and collaborate on extension ideas before formal acceptance). Externally maintained extensions will likely come at a later stage.

## Motivation

MCP currently offers no guidance on how extensions should be proposed or adopted. Without a process, it is unclear how extensions are governed, what is expected of implementations, how extensions should be referenced in the specification, and so on.

## Specification

### Definition

An MCP extension is an optional addition to the specification that defines capabilities beyond the core protocol. Extensions enable functionality that may be modular (e.g., distinct features like authentication), specialized (e.g., industry-specific logic), or experimental (e.g., features being incubated for potential core inclusion).

Extensions are identified using a unique *extension identifier* with the format: `{vendor-prefix}/{extension-name}`, e.g. `io.modelcontextprotocol/oauth-client-credentials` or `com.example/websocket-transport`. The names follow the same rules as the [\_meta keys](https://modelcontextprotocol.io/specification/draft/basic/index#_meta), except that the prefix is mandatory.
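
To make the format concrete, here is a minimal parsing sketch. The `parseExtensionId` helper is hypothetical, and the character classes follow the `_meta` key rules (the linked specification is normative).

```typescript
// These patterns follow the `_meta` key rules.
// A prefix label starts with a letter and ends with a letter or digit.
const LABEL = "[A-Za-z](?:[A-Za-z0-9-]*[A-Za-z0-9])?";
// Unless empty, the name starts and ends with a letter or digit.
const EXT_NAME = "(?:[A-Za-z0-9](?:[A-Za-z0-9._-]*[A-Za-z0-9])?)?";
// The prefix is mandatory: one or more dot-separated labels, then a slash.
const EXTENSION_ID = new RegExp(`^(${LABEL}(?:\\.${LABEL})*)/(${EXT_NAME})$`);

interface ExtensionId {
  vendorPrefix: string;
  extensionName: string;
}

// Hypothetical helper: returns null when the identifier is malformed.
function parseExtensionId(id: string): ExtensionId | null {
  const match = EXTENSION_ID.exec(id);
  return match ? { vendorPrefix: match[1], extensionName: match[2] } : null;
}

console.log(parseExtensionId("com.example/websocket-transport"));
console.log(parseExtensionId("websocket-transport")); // null: the prefix is missing
```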

To prevent identifier collisions, the vendor prefix SHOULD be a reversed domain name that the extension author owns or controls (similar to Java package naming conventions). For example, a company owning `example.com` would use `com.example/` as its prefix.
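
Deriving the prefix amounts to reversing the domain's labels. The sketch below uses hypothetical helpers (`vendorPrefixFor`, `extensionIdFor`); lowercasing the domain is an assumption, not a requirement of this SEP.

```typescript
// Hypothetical helper: reverse the dot-separated labels of a domain name.
// Assumption: the domain is normalized to lowercase.
function vendorPrefixFor(domain: string): string {
  return domain.toLowerCase().split(".").reverse().join(".");
}

// Hypothetical helper: join the prefix and the extension name with a slash.
function extensionIdFor(domain: string, extensionName: string): string {
  return `${vendorPrefixFor(domain)}/${extensionName}`;
}

console.log(extensionIdFor("example.com", "websocket-transport"));
// com.example/websocket-transport
```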

Breaking changes MUST use a new identifier, e.g. `io.modelcontextprotocol/oauth-client-credentials-v2`. A breaking change is any modification that would cause existing compliant implementations to fail or behave incorrectly, including: removing or renaming fields, changing field types, altering the semantics of existing behavior, or adding new required fields.
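
The structural cases in this definition can be checked mechanically. The following is a sketch under an assumed flat field description (`FieldSpec`) with a hypothetical `findBreakingChanges` helper. Flagging an optional field that becomes required is an inference from the definition rather than one of its listed examples.

```typescript
// Assumption: an extension's fields are described as a flat name-to-spec map.
interface FieldSpec {
  type: string;
  required: boolean;
}
type FieldMap = Record<string, FieldSpec>;

// Hypothetical helper: lists structural changes that call for a new identifier.
function findBreakingChanges(before: FieldMap, after: FieldMap): string[] {
  const problems: string[] = [];
  for (const field of Object.keys(before)) {
    const next: FieldSpec | undefined = after[field];
    if (next === undefined) {
      // A rename shows up as a removal of the old name.
      problems.push(`removed or renamed: ${field}`);
    } else if (next.type !== before[field].type) {
      problems.push(`type changed: ${field}`);
    } else if (next.required && !before[field].required) {
      // Inferred case: existing senders may omit this field.
      problems.push(`now required: ${field}`);
    }
  }
  for (const field of Object.keys(after)) {
    const previous: FieldSpec | undefined = before[field];
    if (previous === undefined && after[field].required) {
      problems.push(`new required field: ${field}`);
    }
  }
  return problems;
}

const v1: FieldMap = { mimeTypes: { type: "string[]", required: false } };
// Hypothetical optional field: adding it is not a breaking change.
const v1WithTheme: FieldMap = { ...v1, theme: { type: "string", required: false } };
console.log(findBreakingChanges(v1, v1WithTheme).length); // 0
```

A check like this cannot detect altered semantics, so that case still needs human review.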

Extensions may have settings that are sent in client/server messages for fine-grained configuration.

This SEP defines *Official Extensions* and *Experimental Extensions*. Experimental extensions are maintained within the MCP organization as an incubation pathway but are not yet officially accepted. *Unofficial extensions* are not recognized by MCP governance and may be introduced and governed by developers outside the MCP organization.

### Official Extensions

Official extensions live inside the MCP GitHub organization at [https://github.com/modelcontextprotocol/](https://github.com/modelcontextprotocol/) and are officially developed and recommended by MCP maintainers. Official extensions use the `io.modelcontextprotocol` vendor prefix in their extension identifiers.

An *extension repository* is a repository within the official modelcontextprotocol GitHub organization with the `ext-` prefix, e.g. [https://github.com/modelcontextprotocol/ext-auth](https://github.com/modelcontextprotocol/ext-auth).

* Extension repositories are created at the core maintainers' discretion to group extensions in a specific area (e.g. auth, transport, financial services).
* A repository has a set of maintainers (identified by MAINTAINERS.md), appointed by the core maintainers, who are responsible for the repository and the extensions within it (e.g. [ext-auth MAINTAINERS.md](https://github.com/modelcontextprotocol/ext-auth/blob/main/MAINTAINERS.md), [ext-apps MAINTAINERS.md](https://github.com/modelcontextprotocol/ext-apps/blob/main/MAINTAINERS.md)).
* Extensions SHOULD have an associated working group or interest group to guide their development and gather community input.

An *extension* is a versioned specification document within an extension repository, e.g. [https://github.com/modelcontextprotocol/ext-auth/blob/main/specification/stable/oauth-client-credentials/2026-07-28/oauth-client-credentials.mdx](https://github.com/modelcontextprotocol/ext-auth/blob/main/specification/stable/oauth-client-credentials/2026-07-28/oauth-client-credentials.mdx)

* Extension specifications MUST use the same normative language as the core specification (i.e. \[[BCP 14](https://www.rfc-editor.org/info/bcp14)] \[[RFC2119](https://datatracker.ietf.org/doc/html/rfc2119)] \[[RFC8174](https://datatracker.ietf.org/doc/html/rfc8174)]) and SHOULD be worded as if they were part of the core specification.

While day-to-day governance is delegated to extension repository maintainers, the core maintainers retain ultimate authority over official extensions, including the ability to modify, deprecate, or remove any extension.

### Experimental Extensions

Experimental extensions provide an incubation pathway for Working Groups (WGs) and Interest Groups (IGs) to facilitate discovery, prototype ideas, and collaborate on extension concepts before formal SEP submission. They allow cross-company collaboration under neutral governance with clear antitrust protection and IP clarity.

An *experimental extension repository* is a repository within the official modelcontextprotocol GitHub organization with the `experimental-ext-` prefix, e.g. `https://github.com/modelcontextprotocol/experimental-ext-interceptors`.

* Any maintainer MAY create an experimental extension repository while the associated SEP is still in draft state (or before a SEP has been submitted).
* Experimental extensions MUST be associated with a Working Group or Interest Group, whose maintainers are responsible for day-to-day governance of the repository.
* Experimental extension repositories MUST clearly indicate their experimental/non-official status (e.g., in the README) to avoid confusion with official extensions.
* Any published packages from experimental extensions MUST use naming that clearly indicates their experimental status.
* Core maintainers retain oversight of experimental extension repositories, including the ability to archive or remove them.
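
Because both repository kinds are defined by organization and name prefix, tooling could tell them apart from those two values alone. This is a minimal sketch; `classifyRepository` and the `RepoKind` labels are hypothetical.

```typescript
// Hypothetical labels for the repository kinds described in this SEP.
type RepoKind = "official" | "experimental" | "not-an-extension-repo";

// Hypothetical helper: classify a GitHub repository by organization and prefix.
function classifyRepository(org: string, repo: string): RepoKind {
  // Both kinds exist only inside the official organization.
  if (org !== "modelcontextprotocol") return "not-an-extension-repo";
  if (repo.startsWith("experimental-ext-")) return "experimental";
  if (repo.startsWith("ext-")) return "official";
  return "not-an-extension-repo";
}

console.log(classifyRepository("modelcontextprotocol", "ext-auth")); // official
```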

To graduate an experimental extension to official status, the standard SEP process (Extensions Track) applies. The experimental repository and any reference implementations developed during incubation MAY be referenced in the SEP to demonstrate the extension's practicality.

### Lifecycle

#### Creation

Extensions MAY begin as experimental extensions (see the *Experimental Extensions* section) to facilitate prototyping and collaboration before formal submission. This incubation period is encouraged but not required.

An official extension is created via a SEP in the [main MCP repository](https://github.com/modelcontextprotocol/modelcontextprotocol/), following the [standard SEP guidelines](https://modelcontextprotocol.io/community/sep-guidelines) but with a new type: **Extensions Track**. This type follows the same review and acceptance process as Standards Track SEPs, but clearly indicates that the proposal is for an extension rather than a core protocol addition. The SEP must identify the Working Group and Extension Maintainers that will be responsible for the extension. See [SEP-2148](https://github.com/modelcontextprotocol/modelcontextprotocol/pull/2148) for how maintainers are appointed.

Extension SEPs:

* SHOULD be discussed and iterated on in a relevant working group prior to submission.
* MUST have at least one reference implementation in an official SDK prior to review to ensure the extension is practical and implementable.
* MAY reference an existing experimental extension repository and implementations developed during incubation.
* Will be reviewed by the Core Maintainers, who have final authority over whether the proposal is included as an Official Extension.

Once the SEP is approved, the author SHOULD produce a PR that introduces the extension to the extension repository and references it in the main spec (see the *Spec Recommendation* section). Approved extensions MAY be implemented in additional clients / servers / SDKs (see *SDK Implementation*).

#### Iteration

Once accepted, extensions may be iterated on without further review from the Core Maintainers. The extension repository maintainers are responsible for reviewing and accepting changes to an extension and SHOULD coordinate changes via the relevant working group(s). Because extensions are independent of the core protocol, they may be updated and deployed at any time, but changes MUST account for backwards compatibility in their design.

#### Promotion to Core Protocol (Optional)

Eventually, some extensions MAY become core protocol features. Such a promotion SHOULD be treated as a Standards Track SEP with separate core maintainer review. Not all extensions are suitable for inclusion in the core protocol (e.g. those specific to an industry), and these may remain extensions indefinitely.
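
The lifecycle can be summarized as a small transition table. This is one possible reading of the process, not a normative state machine: the stage names and `isValidPath` are hypothetical, and rejection, deprecation, and removal are left out.

```typescript
// Hypothetical stage names for the lifecycle described above.
type Stage =
  | "idea"
  | "experimental"
  | "extensions-track-sep"
  | "official"
  | "standards-track-sep"
  | "core";

const NEXT_STAGES: Record<Stage, Stage[]> = {
  idea: ["experimental", "extensions-track-sep"], // incubation is optional
  experimental: ["extensions-track-sep"], // graduation goes through a SEP
  "extensions-track-sep": ["official"],
  official: ["official", "standards-track-sep"], // iterate, or seek promotion
  "standards-track-sep": ["core"],
  core: [],
};

// Hypothetical helper: every step must be an allowed transition from the previous one.
function isValidPath(path: Stage[]): boolean {
  return path.every((stage, i) => i === 0 || NEXT_STAGES[path[i - 1]].includes(stage));
}

console.log(isValidPath(["idea", "extensions-track-sep", "official"])); // true
console.log(isValidPath(["experimental", "official"])); // false: a SEP is required
```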

### Spec Recommendation

Extensions will be referenced from a new page on the MCP website at [modelcontextprotocol.io/extensions](http://modelcontextprotocol.io/extensions) (to be created) with links to their specifications.

Links to relevant extensions MAY also be added to the core specification as appropriate (e.g. [https://modelcontextprotocol.io/specification/draft/basic/authorization](https://modelcontextprotocol.io/specification/draft/basic/authorization) may link to ext-auth extensions), but they MUST be clearly advertised as optional extensions and SHOULD be links only (not copies of specification text).

### SDK Implementation

SDKs MAY implement extensions. Where implemented, extensions MUST be disabled by default and require explicit opt-in. SDK documentation SHOULD list supported extensions.

SDK maintainers have full autonomy over extension support in their SDKs:

* Maintainers are solely responsible for the implementation and maintenance of any extensions they choose to support.
* Maintainers are under no obligation to implement any extension or accept contributed implementations. Extension support is not required for 100% protocol conformance or the upcoming SDK conformance tiers.
* This SEP does not prescribe how SDKs should structure or package extensions. Maintainers may provide extension points, plugin systems, or any other mechanism they see fit.
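
As one illustration of "disabled by default with explicit opt-in", an SDK could keep implemented and enabled extensions separate. `ExtensionOptIn` and its methods are hypothetical and do not correspond to any official SDK API.

```typescript
type ExtensionSettings = Record<string, unknown>;

// Hypothetical SDK component: nothing is advertised until the caller opts in.
class ExtensionOptIn {
  private readonly implemented: string[];
  private readonly enabled: Record<string, ExtensionSettings> = {};

  constructor(implemented: string[]) {
    this.implemented = implemented;
  }

  // Explicit opt-in; fails for extensions this SDK does not implement.
  enable(id: string, settings: ExtensionSettings = {}): void {
    if (!this.implemented.includes(id)) {
      throw new Error(`Extension not implemented: ${id}`);
    }
    this.enabled[id] = settings;
  }

  // Returns a shallow copy of the enabled extensions for the capabilities object.
  advertised(): Record<string, ExtensionSettings> {
    return { ...this.enabled };
  }
}

const optIn = new ExtensionOptIn(["io.modelcontextprotocol/ui"]);
console.log(Object.keys(optIn.advertised()).length); // 0: disabled by default
optIn.enable("io.modelcontextprotocol/ui");
console.log(Object.keys(optIn.advertised()).length); // 1
```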

### Evolution

All extensions evolve **independently** of the core protocol, i.e. a new version of an extension MAY be published without review by the core maintainers. Minor updates, bug fixes, and non-breaking enhancements to an extension do not require a new SEP; these changes are managed by the extension repository maintainers.

Extensions SHOULD be versioned, but the exact versioning approach is not specified here.

### Negotiation

Clients and servers advertise their support for extensions in the [ClientCapabilities](https://modelcontextprotocol.io/specification/2025-06-18/schema#clientcapabilities) and [ServerCapabilities](https://modelcontextprotocol.io/specification/2025-06-18/schema#servercapabilities) fields respectively, and in the [Server Card](https://github.com/modelcontextprotocol/modelcontextprotocol/issues/1649) (currently in progress).

Each of these will gain a new `extensions` field that maps *extension identifiers* to per-extension settings objects. Each extension specifies the schema of its settings object; an empty object indicates no settings.
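
An empty settings object and a missing key therefore mean different things: the first signals support with no settings, the second signals no support. A minimal sketch that treats the `extensions` field itself as optional; the type names and `getExtensionSettings` are hypothetical.

```typescript
type ExtensionSettings = Record<string, unknown>;

interface CapabilitiesWithExtensions {
  extensions?: Record<string, ExtensionSettings>;
}

// Hypothetical helper: undefined means the extension is not advertised.
function getExtensionSettings(
  capabilities: CapabilitiesWithExtensions,
  id: string,
): ExtensionSettings | undefined {
  const extensions = capabilities.extensions;
  // Own-property check so inherited keys are never mistaken for extensions.
  return extensions && Object.prototype.hasOwnProperty.call(extensions, id)
    ? extensions[id]
    : undefined;
}

const serverCaps = { extensions: { "io.modelcontextprotocol/ui": {} } };
console.log(getExtensionSettings(serverCaps, "io.modelcontextprotocol/ui")); // {}
console.log(getExtensionSettings({}, "io.modelcontextprotocol/ui")); // undefined
```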

#### Client Capabilities

Clients advertise extension support in the `initialize` request:

```json theme={null}
{
  "jsonrpc": "2.0",
  "id": 1,
  "method": "initialize",
  "params": {
    "protocolVersion": "2025-06-18",
    "capabilities": {
      "roots": {
        "listChanged": true
      },
      "extensions": {
        "io.modelcontextprotocol/ui": {
          "mimeTypes": ["text/html;profile=mcp-app"]
        }
      }
    },
    "clientInfo": {
      "name": "ExampleClient",
      "version": "1.0.0"
    }
  }
}
```

#### Server Capabilities

Servers advertise extension support in the `initialize` response:

```json theme={null}
{
  "jsonrpc": "2.0",
  "id": 1,
  "result": {
    "protocolVersion": "2025-06-18",
    "capabilities": {
      "tools": {},
      "extensions": {
        "io.modelcontextprotocol/ui": {}
      }
    },
    "serverInfo": {
      "name": "ExampleServer",
      "version": "1.0.0"
    }
  }
}
```
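
After this exchange, both sides know which extensions the other advertised. A sketch of computing the shared set, the identifiers that both peers list; `sharedExtensions` and `PeerCapabilities` are hypothetical names.

```typescript
// Hypothetical type covering only the part of the capabilities used here.
interface PeerCapabilities {
  extensions?: Record<string, Record<string, unknown>>;
}

// Returns the extension identifiers that both peers advertise.
function sharedExtensions(client: PeerCapabilities, server: PeerCapabilities): string[] {
  const serverExtensions = server.extensions ?? {};
  return Object.keys(client.extensions ?? {}).filter((id) =>
    Object.prototype.hasOwnProperty.call(serverExtensions, id),
  );
}

// Values taken from the `initialize` request and response above.
const client: PeerCapabilities = {
  extensions: {
    "io.modelcontextprotocol/ui": { mimeTypes: ["text/html;profile=mcp-app"] },
  },
};
const server: PeerCapabilities = { extensions: { "io.modelcontextprotocol/ui": {} } };

console.log(sharedExtensions(client, server).join(", ")); // io.modelcontextprotocol/ui
```

Matching on identifiers is only a first step; an extension's settings may narrow what is usable further.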

#### Server-Side Capability Checking

Servers SHOULD check client capabilities before offering extension-specific features:

```typescript theme={null}
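// Simplified shape of the capabilities received in the `initialize` request
interface ClientCapabilities {
  extensions?: Record<string, { mimeTypes?: string[] }>;
}

// Hypothetical wrapper; optional chaining yields undefined if any level is missing
function registerTools(clientCapabilities?: ClientCapabilities): void {
  const hasUISupport = clientCapabilities?.extensions?.[
    "io.modelcontextprotocol/ui"
  ]?.mimeTypes?.includes("text/html;profile=mcp-app");

  if (hasUISupport) {
    // Register tools with UI features
  } else {
    // Register text-only fallback
  }
}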
```

#### Graceful Degradation

If one party supports an extension but the other does not, the supporting party MUST either revert to core protocol behavior or reject the request with an appropriate error if the extension is mandatory. Extensions SHOULD document their expected fallback behavior. For example, a server offering UI-enhanced tools should still return meaningful text content for clients that do not support the UI extension, while a server requiring a specific authentication extension MAY reject connections from clients that do not support it.
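
The rule reduces to a three-way decision for the supporting party. In this sketch, `decide`, `Requirement`, and `Outcome` are hypothetical names, and the rejection carries only a message because this SEP does not prescribe a specific error code.

```typescript
// Hypothetical policy: whether this party can operate without the extension.
type Requirement = "optional" | "mandatory";

type Outcome =
  | { kind: "use-extension" }
  | { kind: "fall-back-to-core" }
  | { kind: "reject"; message: string };

// Hypothetical helper, evaluated by the party that supports the extension.
function decide(id: string, requirement: Requirement, peerSupports: boolean): Outcome {
  if (peerSupports) return { kind: "use-extension" };
  if (requirement === "mandatory") {
    return { kind: "reject", message: `Required extension not supported: ${id}` };
  }
  // Optional and unsupported by the peer: revert to core protocol behavior.
  return { kind: "fall-back-to-core" };
}

console.log(decide("io.modelcontextprotocol/ui", "optional", false).kind);
// fall-back-to-core
console.log(decide("io.modelcontextprotocol/oauth-client-credentials", "mandatory", false).kind);
// reject
```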

### Legal Requirements

#### Trademark Policy

* Use of MCP trademarks in extension identifiers does not grant trademark rights. Third parties may not use 'MCP', 'Model Context Protocol', or confusingly similar marks in ways that imply endorsement or affiliation.
* MCP makes no judgment about trademark validity of terms used in extensions.

#### Antitrust

* Extension developers acknowledge that they may compete with other participants, have no obligation to implement any extension, are free to develop competing extensions and protocols, and may license their technology to third parties including for competing solutions.
* Status as an official extension does not create an exclusive relationship.
* Extension repository maintainers act in individual capacity using best technical judgment.

#### Licensing

Official extensions MUST be available under the Apache 2.0 license.

#### Contributor License Grant

By submitting a contribution to an official MCP extension repository, you represent that:

1. You have the legal authority to grant the rights in this agreement
2. Your contribution is your original work, or you have sufficient rights to submit it
3. You grant to the Linux Foundation and recipients of the specification a perpetual, worldwide, non-exclusive, no-charge, royalty-free, irrevocable license to:
   * Reproduce, prepare derivative works of, publicly display, publicly perform, sublicense, and distribute the contribution
   * Make, have made, use, offer to sell, sell, import, and otherwise transfer implementations

#### No Other Rights

Except as explicitly set forth in this section, no other patent, trademark, copyright, or other intellectual property rights are granted under this agreement, including by implication, waiver, or estoppel.

### Not Specified

This SEP does not specify all aspects of an extension system. The following is an incomplete list of what this SEP does not address:

* **Schema**: we do not specify a mechanism for extensions to advertise how they modify the schema.
* **Dependencies**: we do not specify if/how extensions may have dependencies on specific core protocol versions, or interdependencies with other extensions (or versions of extensions).
* **Profiles**: we do not specify a way of grouping extensions.

These are omitted not because they are unimportant, but because they may be added later. The goal of this SEP is simply to establish an initial extension structure, so it defers detailed technical discussion of the more complex or debatable aspects of extensions.

## Rationale

This design for extensions uses the following principles:

* **Start simple**: The intention is to have a relatively simple mechanism that allows people to start building and proposing extensions in a structured way.
* **Clear governance**: For now, the focus is on clear governance and less on implementation details.
* **Refine later**: Over time, once we have more experience with extensions, we can adjust the approach appropriately.

Some specific design choices:

* **Why extension repositories instead of individual/independent extensions?** Repositories provide a natural grouping and governance structure that lets repository maintainers enforce structure and consistency across extensions. This avoids the failure case in which different extensions in the same area work in incompatible ways, and it provides a way to delegate much of the governance work.
* **Why not require core maintainer review for changes to official extensions?** Delegated review allows extensions to evolve autonomously without being bottlenecked on core maintainer review, which is already a long process (often taking months).
* **Why separate versioning?** Extensions are optional additions to the spec, so there is no need to tie their versions to it. Separate versions allow for more rapid iteration.

## Backward Compatibility

The extension framework itself is purely additive to the core protocol, so there are no backwards compatibility concerns with the core specification.

The design described in this SEP is consistent with existing official extensions ([ext-apps](https://github.com/modelcontextprotocol/ext-apps) and [ext-auth](https://github.com/modelcontextprotocol/ext-auth)), which already use the patterns specified here for capability negotiation and extension identifiers.

However, individual extensions may have their own backwards compatibility concerns. Extensions MUST consider and account for backwards compatibility in their design, across both core protocol versions and extension versions. Breaking changes within an extension MUST use a new extension identifier (see the *Definition* section). Extensions SHOULD also document their approach to backwards compatibility and stability (e.g. an extension MAY advertise itself as "experimental", indicating that it may break without notice).
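
Because a breaking change gets a new identifier, one way to stay compatible during a migration is to support both identifiers and prefer the newer one. This SEP does not prescribe that strategy; the sketch below assumes it, and `pickIdentifier` is a hypothetical helper.

```typescript
// Hypothetical helper: return the first locally preferred identifier the peer advertises.
function pickIdentifier(
  preferred: string[],
  peerExtensions: Record<string, unknown>,
): string | undefined {
  return preferred.find((id) => Object.prototype.hasOwnProperty.call(peerExtensions, id));
}

// Assumption: this implementation supports both versions, listed newest first.
const preferredIds = [
  "io.modelcontextprotocol/oauth-client-credentials-v2",
  "io.modelcontextprotocol/oauth-client-credentials",
];

// An older peer that only knows the original identifier still negotiates successfully.
const olderPeer = { "io.modelcontextprotocol/oauth-client-credentials": {} };
console.log(pickIdentifier(preferredIds, olderPeer));
// io.modelcontextprotocol/oauth-client-credentials
```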

## Security Implications

Extensions MUST implement all relevant security best practices for the area that they extend.

Clients and servers SHOULD treat any new fields or data introduced as part of an extension as untrusted and SHOULD comprehensively validate them.
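
For example, a server could validate the `mimeTypes` setting from the negotiation examples before using it. This is a sketch, assuming `mimeTypes` is an optional array of strings; `parseUiSettings` and the size limits are hypothetical and do not come from the extension's schema.

```typescript
interface UiSettings {
  mimeTypes: string[];
}

// Hypothetical limits that bound how much untrusted data is accepted.
const MAX_MIME_TYPES = 32;
const MAX_MIME_TYPE_LENGTH = 255;

// Hypothetical validator: accepts `unknown` input and returns null when it is invalid.
function parseUiSettings(raw: unknown): UiSettings | null {
  if (typeof raw !== "object" || raw === null || Array.isArray(raw)) return null;
  const mimeTypes = (raw as { mimeTypes?: unknown }).mimeTypes;
  // Assumption: a missing `mimeTypes` is treated as an empty list.
  if (mimeTypes === undefined) return { mimeTypes: [] };
  if (!Array.isArray(mimeTypes) || mimeTypes.length > MAX_MIME_TYPES) return null;
  const allValid = mimeTypes.every(
    (entry) => typeof entry === "string" && entry.length <= MAX_MIME_TYPE_LENGTH,
  );
  // Build a new object so unrecognized fields are dropped.
  return allValid ? { mimeTypes: mimeTypes.slice() } : null;
}

console.log(parseUiSettings({ mimeTypes: "text/html" })); // null: not an array
```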

## Reference Implementation

To be provided.