# SEP-2148: MCP Contributor Ladder
Source: https://modelcontextprotocol.io/seps/2148-contributor-ladder

> [!NOTE]
>
> This SEP has reached Final status and is preserved as a historical record of
> the design as accepted. Changes made to the protocol after finalization are
> not reflected here. Refer to the [current
> specification](/specification/latest) and its changelog for authoritative
> requirements.

| Field | Value |
| - | - |
| **SEP** | 2148 |
| **Title** | MCP Contributor Ladder |
| **Status** | Final |
| **Type** | Process |
| **Created** | 2026-01-15 |
| **Author(s)** | David Soria Parra ([@dsp-ant](https://github.com/dsp-ant)), Sarah Novotny ([@sarahnovotny](https://github.com/sarahnovotny)) |
| **Sponsor** | David Soria Parra ([@dsp-ant](https://github.com/dsp-ant)) |
| **PR** | [#2148](https://github.com/modelcontextprotocol/modelcontextprotocol/pull/2148) |

***

## Abstract

This SEP establishes a formal contributor ladder for the Model Context Protocol project, defining clear roles, responsibilities, and advancement criteria from first-time contributor through Core Maintainer. The ladder gives community members transparent pathways for growing their involvement and influence within the project.

This SEP is a companion to [SEP-2149: MCP Group Governance and Charter Template](./2149-working-group-charter-template.md), which defines how Working Groups and Interest Groups operate. The two SEPs intersect: WG/IG leadership requires Member status on this ladder, and group participation is a recognized pathway to ladder advancement.

## Motivation

As MCP adoption grows, the project needs a clear framework for:

1. **Contributor Development**: Community members lack visibility into how to grow their involvement and influence within the MCP project. A defined ladder shows the path from first contribution to project leadership.

2. **Trust Building**: Merge rights and other high-privilege responsibilities are earned through demonstrated commitment and good judgment over time. A graduated system ensures contributors are set up for success and are trusted by existing maintainers and the broader community before taking on greater ownership of the project.

3. **Organizational Diversity**: With multiple organizations contributing to MCP, the project needs mechanisms to prevent organizational capture while welcoming participation from outside Anthropic.

4. **Scalability**: Core Maintainer bandwidth is limited. Delegating authority to Maintainers and Working/Interest Group Leads through clear scope definitions enables the project to scale.

5. **Recognition**: Contributors invest significant effort in MCP. Formal recognition through defined roles acknowledges their contributions and encourages sustained engagement.

Without a contributor ladder, advancement decisions become ad hoc, potentially inconsistent, and opaque to the community.

## Specification

### Guiding Principles

The contributor ladder operates under these principles:

* **Earned Trust**: Advancement is based on meaningful contributions that align with project goals, good judgment, and sustained engagement, not on tenure alone
* **Multiple Growth Pathways**: Code, specification work, documentation, and community building all lead to advancement
* **Transparency**: Criteria for advancement are explicit and consistently applied
* **Alignment With MCP Goals**: Individual contributors must demonstrate commitment to advancing and evolving MCP project components beyond their employers' interests

### Role Definitions

| Role | Summary | Key Privileges | Minimum Timeline |
| - | - | - | - |
| [**Contributor**](#contributor) | Anyone who contributes to MCP | Submit issues, PRs, participate in discussions | Immediate |
| [**Member**](#member) | Established, active contributor | GitHub org membership, triage rights, eligible for WG/IG leadership | 2-3 months of meaningful contributions |
| [**Maintainer**](#maintainer) | Area steward with operational responsibility | Merge rights, release participation | 6+ months as Member |
| [**Core Maintainer**](#core-maintainer) | Technical leadership and protocol stewardship | Final decision authority, governance participation | By invitation after sustained Maintainer contribution |
| [**Lead Maintainer**](#lead-maintainer) | Ultimate project authority (founders) | All Core Maintainer privileges, veto authority, appoints Core Maintainers | Reserved for project founders; succession only |
| [**Community Moderator**](#community-moderators) | CoC enforcement and community health | Moderation rights on community platforms, incident handling | Parallel track: Member status + appointment |

*Timelines listed are minimum contribution periods, not guarantees of advancement. They exist to protect the project from rapid privilege escalation and to ensure a high bar of demonstrated commitment. Actual advancement is discretionary and may take longer in practice; the only guarantee is that advancement will not happen on a shorter timescale than documented. Exceptions require explicit Core Maintainer approval with documented rationale.*
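The "floor, not guarantee" reading of these timelines can be sketched as a check that only gates consideration. This is a minimal illustration, not project tooling: the role keys and function name are hypothetical, and it assumes the lower bound of each range (2 months for Member) counted in whole months. The 6-month Core Maintainer figure comes from that role's requirements in this SEP.

```python
# Assumption: lower bound of each documented minimum, counted in whole months.
# Role keys and function name are hypothetical.
MINIMUM_MONTHS = {
    "member": 2,           # 2-3 months of meaningful contributions
    "maintainer": 6,       # 6+ months as Member
    "core_maintainer": 6,  # at least 6 months as Maintainer or in a similar role
}


def eligible_for_consideration(
    target_role: str,
    months_at_prior_level: int,
    exception_approved: bool = False,
    exception_rationale: str = "",
) -> bool:
    """Return True if a nomination may be considered, not that it is granted."""
    if months_at_prior_level >= MINIMUM_MONTHS[target_role]:
        return True
    # An early nomination needs both Core Maintainer approval and a written rationale.
    return exception_approved and bool(exception_rationale.strip())
```

Under these assumptions, someone who climbs every rung in order spends at least 2 + 6 + 6 = 14 months before being eligible for consideration as a Core Maintainer, absent an approved exception.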

### Contributor

Anyone who has contributed to MCP in any form is a contributor. This includes:

* Opening issues or discussions
* Submitting pull requests
* Participating in working group discussions
* Improving documentation
* Helping other community members

**No formal requirements:** we welcome all contributions.

**How to get started:**

* Review the [Contributing Guide](https://modelcontextprotocol.io/community/contributing)
* Join community channels (Discord, GitHub Discussions)
* Look for issues tagged `good-first-issue` or `help-wanted`
* Attend working group meetings

### Member

Members are established contributors who have demonstrated ongoing commitment to the success and growth of MCP.

**Requirements:**

* Multiple contributions to MCP (code, documentation, and/or community)
* At least one merged PR or accepted contribution
* Ongoing engagement with the MCP community, not just one-off contributions
* Two-factor authentication enabled on GitHub
* No objections from existing Members within 7 days

**Sponsorship:**

* Sponsored by two existing Members or Maintainers from different organizations
* Or sponsored by one Core Maintainer or Lead Maintainer
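The two sponsorship routes above can be sketched as a single predicate. The `Sponsor` type, role strings, and function name are hypothetical, and the sketch assumes each sponsor is listed once with exactly one organization.

```python
from dataclasses import dataclass


@dataclass(frozen=True)
class Sponsor:
    """Hypothetical record. Assumption: one organization per sponsor."""
    handle: str
    role: str  # e.g. "member", "maintainer", "core_maintainer", "lead_maintainer"
    org: str


def member_sponsorship_ok(sponsors: list[Sponsor]) -> bool:
    # Route 2: a single Core or Lead Maintainer is sufficient.
    if any(s.role in {"core_maintainer", "lead_maintainer"} for s in sponsors):
        return True
    # Route 1: Members or Maintainers spanning at least two organizations.
    # Two distinct organizations imply two distinct sponsors under the assumption above.
    orgs = {s.org for s in sponsors if s.role in {"member", "maintainer"}}
    return len(orgs) >= 2
```

Counting organizations rather than people means that any number of sponsors from a single employer still fails the first route.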

**Minimum timeline:** 2-3 months of active participation

**Responsibilities:**

* Continue contributing in good faith
* Be responsive to assigned issues and PRs
* Follow the community guidelines and the Code of Conduct
* Help onboard new contributors when possible

**Privileges:**

* GitHub organization membership with triage rights
* Can be assigned to issues and PRs
* Can use shortcut approval or review commands on PRs, such as `/lgtm`
* Listed in the community membership roster
* Can create PRs in restricted repositories
* Eligible for Working Group Lead or Interest Group Facilitator roles

**Inactivity:** Members with no contributions for 3 months may be moved to emeritus status. Re-engagement follows a simplified re-familiarization process.

### Maintainer

Maintainers are trusted stewards who take operational responsibility for specific areas.

**Requirements:**

* Member for at least 6 months with sustained, high-quality contributions
* Demonstrated leadership in working groups or significant initiatives
* Demonstrated ability to represent MCP's interests above those of an individual employer or organization
* Deep understanding of the MCP vision, roadmap, and design principles
* Understanding of how their area affects real-world AI integration and model interaction patterns
* Completed security and governance onboarding

**Sponsorship & Approval:**

* Sponsored by an existing Maintainer or Core Maintainer
* Approved by Core Maintainers

**Responsibilities:**

* Own the operational health of their area (test stability, up-to-date documentation)
* Own the release processes and milestone planning for their scope
* Provide timely review of escalated decisions
* Participate actively in governance discussions
* Mentor Members and develop future Maintainers
* Represent MCP in external contexts when appropriate
* Engage with the area's ecosystem and stakeholders, understand real-world usage, and represent community needs
* Ensure proposals reaching Core Maintainers are refined and well-considered, and account for ecosystem-wide impact
* Participate actively in discussions on communication channels (GitHub issues, Discord)

**Privileges:**

* Merge privileges for owned areas
* Can sponsor new Maintainers
* Participation in roadmap and prioritization discussions
* Listed in `MAINTAINERS.md`
* Release participation

All contribution pathways can lead to Maintainer, though the specific scope will align with the contribution type.

**Inactivity:** Maintainers with no contributions for 6 months may be moved to emeritus status following review by Core Maintainers. Merge rights are revoked upon emeritus transition. Re-engagement requires re-completing security and governance onboarding.

### Core Maintainer

Core Maintainers hold final decision-making authority over MCP's technical direction. This is the highest level of trust in the community.

*Note: The Core Maintainer role is intentionally limited in size to keep the technical vision coherent while the project scales. Core Maintainer bandwidth concerns are addressed through clearer delegation to Maintainers, Working Group Leads, and Interest Group Facilitators, not by increasing the number of Core Maintainers.*

**Requirements:**

* Sustained contribution as a Maintainer or in a similar role for at least 6 months
* Demonstrated judgment on complex, project-wide decisions
* Trust and respect across organizational boundaries
* Deep commitment to MCP's long-term success

**Appointment:**

* Nominated by a majority of Core Maintainers and approved by Lead Maintainers
* Or directly appointed by Lead Maintainers

When evaluating candidates, Core Maintainers should consider whether the current composition adequately represents the breadth of the MCP ecosystem, including enterprise adopters deploying MCP in production domains.

**Responsibilities:**

* Final technical decision authority for contested or cross-cutting issues
* Stewardship of project vision and design principles
* Governance and policy decisions
* External representation of MCP
* Succession planning and community health
* Ensuring restraint and sustainability in protocol evolution
* Participation in Core Maintainer meetings and Core Maintainer meetups

**Privileges:**

* Final approval on breaking changes and major spec revisions
* Voting rights on [SEPs](https://modelcontextprotocol.io/community/sep-guidelines) (Specification Enhancement Proposals)
* Approval of Maintainers
* Governance voting rights, with an expectation of governance participation
* Administrative rights to all MCP GitHub repositories
* Listed in `MAINTAINERS.md` as Core Maintainer

**Inactivity:** Core Maintainers with no participation in governance or technical decisions for 6 months may be moved to emeritus status following review by Lead Maintainers. Given the trust and visibility of this role, Core Maintainers are expected to proactively communicate reduced availability.
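The inactivity rules for Members, Maintainers, and Core Maintainers differ in threshold and reviewer, which a small lookup makes easy to compare. This is a sketch under stated assumptions: the names are hypothetical, months are counted as whole calendar months, and what counts as "activity" is decided outside the code (contributions for Members and Maintainers, governance or technical decisions for Core Maintainers).

```python
from datetime import date
from typing import NamedTuple, Optional


class InactivityPolicy(NamedTuple):
    months: int
    reviewer: Optional[str]  # None where the SEP names no reviewer


# Hypothetical role keys; thresholds and reviewers follow the role definitions.
INACTIVITY = {
    "member": InactivityPolicy(3, None),
    "maintainer": InactivityPolicy(6, "Core Maintainers"),
    "core_maintainer": InactivityPolicy(6, "Lead Maintainers"),
}


def whole_months_between(start: date, end: date) -> int:
    # Assumption: a month counts only once its day-of-month has been reached.
    months = (end.year - start.year) * 12 + (end.month - start.month)
    return months - 1 if end.day < start.day else months


def may_move_to_emeritus(role: str, last_active: date, today: date) -> bool:
    """Flag a role holder as a candidate; the move itself stays discretionary."""
    return whole_months_between(last_active, today) >= INACTIVITY[role].months
```

The function only flags candidates because each rule says the role holder "may" be moved, so a positive result prompts a human decision rather than triggering one.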

### Lead Maintainer

Lead Maintainers hold ultimate authority over MCP's direction and governance. This is a lifetime appointment reserved for project founders. There is no defined advancement path to this role; it is only assumed through succession when necessary (see [Succession](#succession)).

**Responsibilities:**

* All Core Maintainer responsibilities
* Appointment and removal of Core Maintainers
* Final authority on contested governance decisions
* Project-wide strategic direction

**Privileges:**

* Can act alone where Core Maintainers require multiple approvals
* Veto authority over any decision
* Appointment of successor

### Succession

If a Lead Maintainer leaves their role for any reason, the succession process begins upon their written notice or, if they are unable to provide notice, upon a determination by the remaining Lead Maintainer(s) or Core Maintainers that the Lead Maintainer is unable to continue serving.

If one or more Lead Maintainers remain, they shall appoint a successor (by majority vote if more than one remains) and will continue to govern until the successor is appointed.

If no Lead Maintainers remain, the Core Maintainers shall appoint a successor by majority vote within 30 days, and the project operates by two-thirds vote of Core Maintainers until a new Lead Maintainer is appointed.
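The two succession branches and their vote thresholds can be sketched as follows. The type and function names are hypothetical. The SEP does not define the voting base, so this sketch assumes thresholds are computed over all sitting members of the body, that "majority" means strictly more than half, and that "two-thirds" means at least two-thirds.

```python
from dataclasses import dataclass
from typing import Optional


def majority(n: int) -> int:
    # Assumption: strictly more than half of all sitting members.
    return n // 2 + 1


def two_thirds(n: int) -> int:
    # Assumption: at least two-thirds, i.e. ceil(2n / 3) in integer arithmetic.
    return (2 * n + 2) // 3


@dataclass(frozen=True)
class SuccessionPlan:
    """Hypothetical summary of who appoints a successor and how."""
    appointing_body: str
    votes_to_appoint: int
    deadline_days: Optional[int]  # None where no deadline is stated
    interim_votes: Optional[int]  # None when remaining Leads keep governing


def succession_plan(remaining_leads: int, core_maintainers: int) -> SuccessionPlan:
    if remaining_leads > 0:
        return SuccessionPlan("Lead Maintainers", majority(remaining_leads), None, None)
    return SuccessionPlan(
        "Core Maintainers", majority(core_maintainers), 30, two_thirds(core_maintainers)
    )
```

For example, with no Lead Maintainers and a hypothetical nine Core Maintainers, appointing a successor would take 5 votes while interim decisions would take 6.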

### Advancement Process

#### Self-Nomination vs. Recognition

Contributors may either:

1. **Self-nominate** when they believe they meet the requirements
2. **Be nominated** by a sponsor who has observed their contributions

Both paths are equally valid. Self-nomination is encouraged and preferred, as it demonstrates initiative and awareness of the scope of one's own contributions.

#### Process Steps

1. **Nomination**: Nominee or sponsor opens an issue using the nomination template, including sponsor confirmations and links to contributions that demonstrate the requirements
2. **Community Review**: 7-day period for community input
3. **Decision**: Approving authority reviews and decides
4. **Onboarding**: New role-holder receives appropriate access and onboarding

| Advancement To | Approved By |
| - | - |
| Member | 2 existing Members (or higher) from different organizations, **or** 1 Core/Lead Maintainer |
| Maintainer | 1 Maintainer or Core Maintainer sponsor + Core Maintainer approval |
| Core Maintainer | Lead Maintainers |
| Community Moderator | 1 Core Maintainer or Lead Maintainer |

Self-nomination is encouraged, but nominees must still secure the required sponsorship. Sponsors confirm support in the nomination issue.
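The four process steps can be sketched as a function that reports where a nomination currently stands. The names are hypothetical, as is the `"closed"` outcome for a declined nomination. The sketch also assumes the 7-day review runs in calendar days and starts once the issue is complete with sponsor confirmations, which the SEP does not spell out.

```python
from datetime import date, timedelta
from typing import Optional

REVIEW_PERIOD = timedelta(days=7)  # assumption: calendar days


def nomination_step(
    complete_on: Optional[date],  # date the issue had links and sponsor confirmations
    today: date,
    approved: Optional[bool] = None,  # None until the approving authority decides
) -> str:
    if complete_on is None:
        return "nomination"  # still gathering evidence or sponsors
    # Assumption: the review clock starts when the issue is complete.
    if today < complete_on + REVIEW_PERIOD:
        return "community review"
    if approved is None:
        return "decision"
    # "closed" is a hypothetical label for a declined nomination.
    return "onboarding" if approved else "closed"
```

Checking the review window before the decision means that, in this sketch, an early approval does not shorten the community input period.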

### Decision-Making & Escalation

#### Delegation as Default

MCP operates on a principle of delegation: decisions should be made at the lowest appropriate level. This enables the project to move quickly while preserving Core Maintainer bandwidth for cross-cutting concerns.

* **Maintainers, WG Leads, and IG Facilitators** handle day-to-day decisions within scope
* **Core Maintainers** intervene on escalation, cross-cutting issues, or when required (spec changes, Maintainer approval)
* **Lead Maintainers** intervene only on contested governance decisions or when Core Maintainers cannot reach consensus

When in doubt, make the decision at your level and document it. Escalate only when blocked, when the decision has project-wide implications, or when explicitly required by process.
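One way to read the delegation principle is as a default with a few explicit overrides. The flags and function name below are hypothetical, and the sketch assumes each condition reduces to a yes/no judgment that a person has already made.

```python
def decision_level(
    *,
    blocked: bool = False,
    project_wide: bool = False,
    process_requires_core: bool = False,  # e.g. spec changes, Maintainer approval
    contested_governance: bool = False,
    core_deadlocked: bool = False,
) -> str:
    """Return the lowest level that fits the decision (hypothetical labels)."""
    # Assumption: each flag is a human judgment supplied by the caller.
    if contested_governance or core_deadlocked:
        return "Lead Maintainer"
    if blocked or project_wide or process_requires_core:
        return "Core Maintainer"
    # Default: decide locally and document it.
    return "Maintainer / WG Lead / IG Facilitator"
```

Every flag defaults to `False`, so escalation happens only when a reason is stated.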

The detailed escalation procedure for Working Group and Interest Group disputes, including the designation of a Core Maintainer without shared organizational affiliation to resolve the issue, is defined in [SEP-2149 §1.5](./2149-working-group-charter-template.md).

#### Escalation Matrix

| Issue Type | First Escalation | Second Escalation | Timeline |
| - | - | - | - |
| Technical disagreement in PR | Maintainer in scope | Core Maintainer | 5 business days |
| Technical disagreement in WG | WG Lead | Core Maintainer | 5 business days |
| Technical disagreement in IG | IG Facilitator | Core Maintainer | 5 business days |
| Disagreement with WG Lead / IG Facilitator | Core Maintainer | Lead Maintainer | 7 business days |
| Disagreement with Maintainer decision | Core Maintainer | Lead Maintainer | 7 business days |
| Core Maintainer disagreement | Lead Maintainer | N/A | 10 business days |
| Code of Conduct violation | Community Moderator | Core Maintainer | Immediate |
| Security issue | Core Maintainer | Lead Maintainer | Immediate |

**Escalation process:**

1. Document the decision, options considered, and points of disagreement
2. Present to the escalation authority with a clear ask
3. The escalation authority does one of the following: (a) provides binding guidance, (b) requests more information, or (c) escalates further if needed
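The escalation matrix can be encoded as data, with the timeline turned into a concrete date. The keys and function names are hypothetical. The sketch assumes the timeline is a target date counted from the day of escalation, that business days are Monday through Friday with no holidays, and that "Immediate" means the same day.

```python
from datetime import date, timedelta
from typing import NamedTuple, Optional


class Route(NamedTuple):
    first: str
    second: Optional[str]  # None where the matrix says N/A
    business_days: int     # assumption: 0 stands for "Immediate"


# Hypothetical keys; values mirror the escalation matrix.
ESCALATION = {
    "pr_technical": Route("Maintainer in scope", "Core Maintainer", 5),
    "wg_technical": Route("WG Lead", "Core Maintainer", 5),
    "ig_technical": Route("IG Facilitator", "Core Maintainer", 5),
    "group_lead_dispute": Route("Core Maintainer", "Lead Maintainer", 7),
    "maintainer_dispute": Route("Core Maintainer", "Lead Maintainer", 7),
    "core_dispute": Route("Lead Maintainer", None, 10),
    "code_of_conduct": Route("Community Moderator", "Core Maintainer", 0),
    "security": Route("Core Maintainer", "Lead Maintainer", 0),
}


def add_business_days(start: date, days: int) -> date:
    # Assumption: Monday-Friday, no holiday calendar.
    current = start
    while days > 0:
        current += timedelta(days=1)
        if current.weekday() < 5:  # 0 = Monday ... 4 = Friday
            days -= 1
    return current


def escalate(issue_type: str, raised_on: date) -> tuple[str, date]:
    """Return the first escalation authority and the target date."""
    route = ESCALATION[issue_type]
    return route.first, add_business_days(raised_on, route.business_days)
```

Under these assumptions, a disagreement with a Maintainer decision raised on Thursday 2026-01-15 would go to a Core Maintainer with a target date of Monday 2026-01-26.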

### Contribution Pathways

MCP values diverse contributions. Here are recognized pathways to advancement:

#### Code Contributions

* SDK development (TypeScript, Python, etc.)
* Testing infrastructure
* Tooling and developer experience

#### Specification Work

* Drafting or refining spec text
* [SEP](https://modelcontextprotocol.io/community/sep-guidelines) authorship or co-authorship
* Protocol design participation
* Compatibility analysis

#### Documentation

* User guides and tutorials
* API documentation
* Architecture documentation
* Keeping content up to date

#### Community Building

* Onboarding new contributors
* Working group facilitation
* Community support (Discord, GitHub Discussions)
* Event organization or representation

#### Quality & Security

* Bug triage and reproduction
* Security review and analysis
* Test coverage improvement
* Release validation

### Working Group and Interest Group Leadership

Working Group (WG) Leads and Interest Group (IG) Facilitators hold a distinct form of community leadership that doesn't require Maintainer status. WG/IG leadership focuses on facilitation and coordination rather than merge authority. The full governance rules for WGs and IGs (including participation tiers, decision-making process, meeting requirements, and lifecycle) are defined in [SEP-2149: MCP Group Governance and Charter Template](./2149-working-group-charter-template.md).

**Requirements:**

* Member status minimum
* Demonstrated sustained engagement with the WG/IG's scope
* Good facilitation and communication skills
* Ability to represent multiple perspectives fairly
* Sponsorship of the group and its leadership by at least two Core Maintainers or one Lead Maintainer

**Relationship to Contributor Ladder:**

* WG Lead and IG Facilitator experience is valuable for advancement to Maintainer
* WG Leads and IG Facilitators without Maintainer status work with Maintainers for merge decisions
* WG Leads and IG Facilitators have authority over group operations but not spec approval
* WG Leads and Maintainers may sponsor SEPs
* WG Leads may triage SEPs in their scope area, including closing SEPs that do not fit the WG's roadmap (with documented rationale; authors may appeal to Core Maintainers)

### Community Moderators

Community Moderators are trusted individuals who help keep the MCP community healthy, safe, and welcoming. This is a dedicated community role focused on moderation and Code of Conduct enforcement rather than technical contribution.

**Requirements:**

* Member status minimum
* Demonstrated good judgment and composure in community interactions
* Understanding of the MCP Code of Conduct and community guidelines
* Ability to handle sensitive situations with discretion and fairness

**Sponsorship:**

* Sponsored by a Core Maintainer or Lead Maintainer

**Responsibilities:**

* Monitor community channels (Discord, GitHub Discussions, etc.) for adherence to the Code of Conduct
* Handle Code of Conduct incident reports, including initial triage and response
* Escalate serious or complex incidents to Core Maintainers
* Help maintain a welcoming and inclusive environment for all community members
* Coordinate with other moderators to ensure consistent enforcement
* Document moderation actions and maintain confidentiality of incident details
* Recuse from any incident in which they are personally involved; such incidents are handled directly by Core Maintainers
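The triage, escalation, and recusal duties above imply an order of handlers for each incident report, sketched here. The function name and parameters are hypothetical, and the sketch assumes that involvement and severity are judged by people before routing.

```python
def incident_handlers(
    moderators: set[str], involved: set[str], serious_or_complex: bool
) -> list[str]:
    """Return the groups that handle a report, in order (hypothetical helper)."""
    # Recusal: an incident involving a moderator goes straight to Core Maintainers.
    if moderators & involved:
        return ["Core Maintainers"]
    # Assumption: severity is a human judgment made during initial triage.
    if serious_or_complex:
        return ["Community Moderators", "Core Maintainers"]
    return ["Community Moderators"]
```

The recusal check comes first so that severity never routes a report through the moderator group when one of its members is personally involved.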

**Privileges:**

* Moderation rights on community platforms (Discord, GitHub Discussions)
* Access to moderation tools and private moderation channels
* Authority to issue warnings, mute, or temporarily ban users for Code of Conduct violations
* Listed in the community moderator roster

**Relationship to Contributor Ladder:**

* Community Moderator is a parallel track, not a prerequisite for technical advancement
* Moderator experience is valued for advancement to any role, particularly where community judgment is important
* Moderators may simultaneously hold other roles (Member, Maintainer, etc.)

**Removal:** Community Moderators may be removed by Core Maintainers for failure to uphold moderation standards or for Code of Conduct violations. Moderators may step down voluntarily at any time.

### Recognition and Visibility

The community recognizes contributors through:

* **Contributor lists** such as `MAINTAINERS.md`
* **GitHub teams** for appropriate access
* **Public acknowledgment** in release notes
* **Speaking opportunities** at community events
* **Badges** (if implemented) on community platforms

### Stepping Down and Emeritus Status

Contributors may step down from roles for any reason. This is normal and healthy.

**Process:**

1. Notify relevant leadership (WG Lead, IG Facilitator, Maintainer, or Core Maintainer as appropriate)
2. Help transition any ongoing work
3. Move to emeritus status

**Emeritus:**

* Recognized for past contributions
* May return to active status with abbreviated re-onboarding
* No ongoing responsibilities or privileges

**Involuntary Removal:** In cases of Code of Conduct violations or sustained non-participation, roles may be revoked following appropriate review processes.

## Rationale

### Why a Formal Ladder?

Informal advancement creates inconsistency and opacity. A formal ladder:

* Sets clear expectations for all parties
* Provides a common vocabulary for discussing advancement
* Creates accountability in advancement decisions
* Enables self-nomination, reducing gatekeeping

### Why Minimum Timelines?

Timelines are floors, not targets. They exist for security and trust-building:

* Trust is built through demonstrated behavior over time
* Security risks increase with rapid privilege escalation
* Deep project understanding requires sustained engagement
* Behavior patterns only become visible over longer periods

Meeting a minimum timeline does not create an entitlement to advancement; it establishes eligibility for consideration. Exceptions to minimums require explicit Core Maintainer approval with documented rationale.

### Why Two-Organization Sponsorship?

Requiring sponsors from different organizations:

* Prevents organizational capture of the contributor base
* Ensures contributors are recognized beyond their employer
* Maintains diverse perspectives in advancement decisions

### Model Inspiration

This ladder is modeled on Kubernetes community membership structures and adapted for MCP's needs and stage of development.

## Backward Compatibility

This SEP establishes new processes without modifying existing structures. Current contributors retain their existing access and standing.

## Security Implications

This SEP directly addresses security through:

* Graduated privilege escalation with timeline requirements
* Two-factor authentication requirement for Members
* Multi-organization sponsorship to prevent capture
* Security onboarding requirement for Maintainers

## Reference Implementation

Upon acceptance, this SEP will be implemented by:

1. Adding the contributor ladder to `docs/community/contributor-ladder.mdx`
2. Creating nomination issue templates in `.github/ISSUE_TEMPLATE/` (see Appendix for checklist templates)
3. Updating `MAINTAINERS.md` format to reflect role distinctions

## Appendix: Checklist Templates

### Member Nomination Checklist

```
**Nominee:** [GitHub handle]
**Sponsors:** [GitHub handles]
  - **Organizations represented:** [Must be 2+ different orgs among sponsors]

**Contributions:**
- [ ] Link to merged PR(s)
- [ ] Link to issues filed/triaged
- [ ] Link to discussions participated in
- [ ] Duration of participation: [X months]

**Sponsor Attestations:**
- [ ] Sponsors confirm nominee demonstrates community values
- [ ] Sponsors confirm nominee demonstrates sustained engagement
```

### Maintainer Nomination Checklist

```
**Nominee:** [GitHub handle]
**Scope:** [Specific area]
**Sponsor:** [GitHub handle, must be Maintainer or Core Maintainer]

**Requirements:**
- [ ] Member for 6+ months with sustained, high-quality contributions
- [ ] Links to demonstrated leadership in WG, IG, or significant initiatives
- [ ] Evidence of representing MCP's interests above employer/organization interests
- [ ] Deep understanding of MCP vision, roadmap, and design principles
- [ ] Security and governance onboarding completed (or scheduled)

**Core Maintainer Approval:**
- [ ] Approved by Core Maintainers
```

### Community Moderator Nomination Checklist

```
**Nominee:** [GitHub handle]
**Sponsor:** [GitHub handle, must be Core Maintainer or Lead Maintainer]

**Requirements:**
- [ ] Member status
- [ ] Links to demonstrated good judgment and composure in community interactions
- [ ] Confirmed understanding of the MCP Code of Conduct and community guidelines

**Sponsor Attestation:**
- [ ] Sponsor confirms nominee can handle sensitive situations with discretion and fairness
```