# SEP-2149: MCP Group Governance and Charter Template
Source: https://modelcontextprotocol.io/seps/2149-working-group-charter-template

> [!NOTE]
>
> This SEP has reached Final status and is preserved as a historical record of
> the design as accepted. Changes made to the protocol after finalization are
> not reflected here. Refer to the [current
> specification](/specification/latest) and its changelog for authoritative
> requirements.

| Field | Value |
| - | - |
| **SEP** | 2149 |
| **Title** | MCP Group Governance and Charter Template |
| **Status** | Final |
| **Type** | Process |
| **Created** | 2025-01-15 |
| **Author(s)** | David Soria Parra ([@dsp-ant](https://github.com/dsp-ant)), Sarah Novotny ([@sarahnovotny](https://github.com/sarahnovotny)) |
| **Sponsor** | David Soria Parra ([@dsp-ant](https://github.com/dsp-ant)) |
| **PR** | [#2149](https://github.com/modelcontextprotocol/modelcontextprotocol/pull/2149) |

***

## Abstract

This SEP establishes governance rules and a standardized charter template for MCP's two collaborative group types: **Working Groups (WGs)** and **Interest Groups (IGs)**. Working Groups produce concrete deliverables — SEPs, implementations, and code. Interest Groups facilitate discussion and knowledge-sharing to identify problems and gather requirements. The governance rules define the requirements that all groups must follow, with lighter expectations for IGs where appropriate. The charter template defines the structure each group uses to document its specific mission, scope, leadership, and work. Together they address community feedback about unclear authority delegation and inconsistent processes across groups.

This SEP is a companion to [SEP-2148: MCP Contributor Ladder](./2148-contributor-ladder.md), which defines the org-wide contributor roles (Member, Maintainer, Core Maintainer, Lead Maintainer) referenced throughout this document. Group leadership roles intersect with the contributor ladder: WG Leads and IG Facilitators must hold at least Member status on the ladder, and group participation is a recognized pathway to ladder advancement.

## Motivation

Community interviews and feedback identified several challenges with the current group structure:

1. **Unclear Authority**: It's not always clear which decisions a Working Group can make autonomously and which require Core Maintainer approval. This leads to hesitation and bottlenecks.

2. **Inconsistent Decision-Making**: Different groups operate with different norms. Decisions made in one meeting may be contradicted in another, with no clear process for resolution.

3. **Participation Confusion**: Community members are uncertain about who should participate in groups, what levels of involvement exist, and how to become more involved.

4. **Scope Creep**: Without explicit boundaries, groups may gradually expand into areas owned by other groups or outside their mandate.

5. **Missing Escalation Paths**: When groups get stuck, there's no clear path to resolution, leading to prolonged disagreements or abandoned initiatives.

6. **WG/IG Distinction**: The difference between Working Groups and Interest Groups is not always clear to participants, leading to mismatched expectations about outputs and commitment.

A standardized charter template and shared governance rules address these issues by establishing consistent processes across all groups while requiring each group to explicitly define its specific scope and boundaries.

## Specification

MCP maintains two types of collaborative groups:

* **Working Groups (WGs)** produce concrete deliverables — SEPs, reference implementations, and code. Active contribution is expected.
* **Interest Groups (IGs)** facilitate discussion and knowledge-sharing around a topic area. They produce problem statements, use cases, and recommendations. Active contribution is expected.

This specification has two parts:

1. **Group Governance** — rules that apply to all MCP groups (WGs and IGs), with differences noted where applicable
2. **Charter Template** — the structure each group fills in to define its specific mission, scope, and operations

***

### Part 1: Group Governance

The following rules apply to all MCP Working Groups and Interest Groups. Individual charters cannot override these requirements. Where rules differ between WGs and IGs, this is noted explicitly.

#### 1.1 Leadership

Each group has one or more **Leads** (referred to as **Facilitators** for Interest Groups).

**Requirements for all Leads and Facilitators:**

* Hold at least Member status on the [MCP Contributor Ladder](./2148-contributor-ladder.md)
* Have demonstrated sustained engagement with the group's scope area
* Be able to facilitate across organizational boundaries
* Commit to running the group's operations
* Be sponsored, along with the group itself, by at least two Core Maintainers or one Lead Maintainer

**Additional requirements for WG Leads:**

* Commit 2-3 hours per week to WG activities
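
Two of these requirements, ladder status and sponsorship, are mechanical enough to check in code. The following is a minimal sketch, not official tooling: the function names, the example people, the `NONE` role, and the numeric ordering of ladder roles are assumptions made for illustration. The qualitative requirements (engagement, facilitation, commitment) are left to human judgment.

```python
from enum import IntEnum


class LadderRole(IntEnum):
    """Org-wide ladder roles. NONE and the numeric ordering are assumptions."""

    NONE = 0
    MEMBER = 1
    MAINTAINER = 2
    CORE_MAINTAINER = 3
    LEAD_MAINTAINER = 4


def is_sponsored(sponsors: dict[str, LadderRole]) -> bool:
    """Hypothetical helper: two Core Maintainers or one Lead Maintainer."""
    roles = list(sponsors.values())
    return (
        roles.count(LadderRole.CORE_MAINTAINER) >= 2
        or roles.count(LadderRole.LEAD_MAINTAINER) >= 1
    )


def meets_formal_requirements(
    leads: dict[str, LadderRole], sponsors: dict[str, LadderRole]
) -> bool:
    """Hypothetical helper: at least one Lead, all Member or above, group sponsored."""
    all_members = all(role >= LadderRole.MEMBER for role in leads.values())
    return bool(leads) and all_members and is_sponsored(sponsors)


# Hypothetical group: a single Core Maintainer sponsor is not enough.
leads = {"alice": LadderRole.MEMBER}
print(meets_formal_requirements(leads, {"bob": LadderRole.CORE_MAINTAINER}))  # False
print(meets_formal_requirements(leads, {"carol": LadderRole.LEAD_MAINTAINER}))  # True
```

Keying sponsors by name keeps the same person from being counted twice.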

#### 1.2 Leadership Responsibilities

**All Leads and Facilitators are responsible for:**

* Scheduling and facilitating regular meetings
* Setting agendas in collaboration with participants and publishing them in advance
* Ensuring meeting notes are published within 48 hours
* Maintaining the group's documentation
* Maintaining a member list and the corresponding access list in [https://github.com/modelcontextprotocol/access](https://github.com/modelcontextprotocol/access)
* Proactively recruiting and retaining broad, representative membership across organizations and perspectives

**WG Leads are additionally responsible for:**

* Driving proposals through the [SEP](https://modelcontextprotocol.io/community/sep-guidelines) (Specification Enhancement Proposal) process to resolution
* Triaging SEPs in the WG's scope area, including closing SEPs that do not fit the roadmap (with documented rationale; authors may appeal to Core Maintainers)
* Escalating blocked decisions to Core Maintainers with clear context
* Maintaining the WG's roadmap
* Soliciting ongoing feedback from one or more Core Maintainers on the group's general direction
* Providing quarterly status updates to the community and the Core Maintainer group

#### 1.3 Participation Levels

All groups use the following participation tiers. Note that **WG Member** is a group-specific participation level distinct from the org-wide **Member** role defined in the [Contributor Ladder](./2148-contributor-ladder.md) — an individual may be a WG Member in a specific group without holding org-wide Member status, and vice versa.

| Level | Description | Privileges |
| - | - | - |
| **Observer** | Anyone interested in following the group's work | Read access, may attend meetings, limited discussion participation |
| **Participant** | Active contributor to group discussions | Can propose agenda items, participate in async votes |
| **WG Member** | Sustained contributor with demonstrated expertise | Counted for quorum (WGs only) |
| **Lead/Facilitator** | Operational leadership of the group | Sets agenda, facilitates, escalates |

Interest Groups primarily operate with Observers, Participants, and Facilitators. IGs may adopt the WG Member tier if their work warrants formal decision-making, but are not required to.

**Becoming a WG Member (WGs, and IGs that adopt the WG Member tier):**

* Sustained participation over 3 months
* Meaningful contributions (code, spec text, reviews, or documentation)
* Nomination by an existing WG Member or Lead
* No objections from Leads, Core Maintainers, or Lead Maintainers within 7 days

**WG Member Responsibilities:**

* Continue contributing in good faith
* Keep their name, organization, and Discord name current in the group's member list

**Active vs. Emeritus:** WG Members who do not participate for 3 consecutive months are moved to emeritus status and may return by demonstrating renewed participation.
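
The membership and emeritus rules depend on a few dates, which the sketch below makes concrete. It counts calendar months and takes the start of the 7-day objection window as an input. All function and parameter names are hypothetical.

```python
from calendar import monthrange
from datetime import date, timedelta


def add_months(start: date, months: int) -> date:
    """Add calendar months, clamping to the last day of shorter months."""
    index = start.month - 1 + months
    year, month = start.year + index // 12, index % 12 + 1
    return date(year, month, min(start.day, monthrange(year, month)[1]))


def can_confirm_member(
    first_participation: date,
    window_start: date,
    today: date,
    has_contributions: bool,
    nominator_level: str,
    objections: int,
) -> bool:
    """Hypothetical helper covering the four criteria for becoming a WG Member."""
    sustained = today >= add_months(first_participation, 3)
    valid_nominator = nominator_level in {"WG Member", "Lead"}
    window_closed = today >= window_start + timedelta(days=7)
    return (
        sustained
        and has_contributions
        and valid_nominator
        and window_closed
        and objections == 0
    )


def is_emeritus(last_participation: date, today: date) -> bool:
    """Hypothetical helper: True after three months without participation."""
    return today >= add_months(last_participation, 3)


print(is_emeritus(date(2025, 11, 30), date(2026, 2, 27)))  # False
print(is_emeritus(date(2025, 11, 30), date(2026, 2, 28)))  # True
```

Here `objections` would count only objections from Leads, Core Maintainers, or Lead Maintainers.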

#### 1.4 Decision-Making Process

This section applies primarily to Working Groups, which make binding decisions (consensus on technical designs, spec changes, etc.). Interest Groups typically operate by rough consensus in discussions and do not make binding decisions — their output is recommendations, problem statements, and use cases. IGs that adopt the WG Member tier may use this process for internal decisions.

**WG Consensus** is achieved through the following progression. Each step is attempted before moving to the next:

**Step 1: Lazy Consensus (default)**

* Proposals are announced with a clear deadline (at least 5 days for minor items, 10 days for significant items)
* Silence is consent
* Any WG Member may block with a documented objection
* Blocks must propose alternatives or state clear criteria for resolution
* If no blocks are raised by the deadline, the proposal is accepted
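
These lazy consensus rules can be sketched as a small status function. The sketch assumes calendar days, treats the deadline day itself as still open for blocks, and ignores blocks that lack an objection or a path to resolution; a real group might instead ask the author to complete such a block. The class, function, and status names are hypothetical.

```python
from dataclasses import dataclass
from datetime import date, timedelta

# Minimum review windows; calendar days are an assumption.
MINIMUM_DAYS = {"minor": 5, "significant": 10}


@dataclass(frozen=True)
class Block:
    """Hypothetical record of a block raised against a proposal."""

    by_wg_member: bool
    objection: str
    resolution_path: str  # Proposed alternative or criteria for resolution.

    def is_valid(self) -> bool:
        return (
            self.by_wg_member
            and bool(self.objection.strip())
            and bool(self.resolution_path.strip())
        )


def lazy_consensus(
    announced: date, deadline: date, size: str, blocks: list[Block], today: date
) -> str:
    """Return 'open', 'accepted', or 'vote' for a proposal."""
    if deadline < announced + timedelta(days=MINIMUM_DAYS[size]):
        raise ValueError(f"deadline is too short for a {size} item")
    if any(block.is_valid() for block in blocks):
        return "vote"  # A valid block moves the proposal to a formal vote.
    # Assumption: the deadline day is inclusive, so silence counts only after it.
    return "accepted" if today > deadline else "open"


start, end = date(2025, 3, 3), date(2025, 3, 8)
print(lazy_consensus(start, end, "minor", [], date(2025, 3, 9)))  # accepted
```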

**Step 2: Formal Vote (when lazy consensus is blocked)**

A formal vote is triggered when either of the following occurs:

* A WG Member blocks during the lazy consensus period
* A Lead or three or more WG Members request a formal vote

Voting rules:

* Quorum: 50% of active WG Members
* Passage: Simple majority for routine matters; 2/3 majority for scope changes
* Core Maintainer feedback is advisory unless explicitly stated as binding
* All votes are documented with rationale
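
The quorum and passage thresholds can be expressed with integer arithmetic. This is a sketch in which every vote is a yes or a no, quorum is met at 50%, and a 2/3 majority is met at two thirds. The function and outcome names are hypothetical.

```python
def tally(
    active_members: int,
    members_voting: int,
    yes: int,
    no: int,
    scope_change: bool = False,
) -> str:
    """Hypothetical helper returning 'no quorum', 'passed', or 'failed'."""
    # Quorum: at least half of active WG Members took part.
    if active_members == 0 or 2 * members_voting < active_members:
        return "no quorum"

    cast = yes + no
    if cast == 0:
        return "failed"
    if scope_change:
        passed = 3 * yes >= 2 * cast  # yes / cast >= 2/3
    else:
        passed = 2 * yes > cast  # yes / cast > 1/2
    return "passed" if passed else "failed"


# Nine active WG Members: five must take part to reach quorum.
print(tally(9, 4, yes=4, no=0))  # no quorum
print(tally(9, 5, yes=3, no=2))  # passed
print(tally(9, 5, yes=3, no=2, scope_change=True))  # failed
```

Cross-multiplying avoids floating-point rounding at the thresholds, and the same 3-2 result passes a routine matter but not a scope change.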

**Step 3: Escalation (when voting does not resolve)**

If a vote fails to resolve the matter (no quorum, does not pass, or the result is contested), the Lead escalates to Core Maintainers following the escalation path defined below.

#### 1.5 Escalation Path

Groups should resolve technical and design disagreements within their scope locally before involving Core Maintainers. For WGs, this means using the decision-making progression (lazy consensus → vote → escalation). For IGs, the Facilitator should attempt to find rough consensus before escalating.

Some disagreements are not appropriate for group-level resolution and should be escalated directly to Core Maintainers:

* Scope disputes (whether a topic falls within the group's charter)
* Authority disputes (whether the group has the right to decide a matter)
* Cross-group conflicts (disagreements spanning multiple WGs or IGs)
* Code of conduct or behavioral concerns
* Membership or participation disputes

When escalation is necessary:

1. The Lead documents the decision, the options considered, and the points of disagreement
2. The Lead presents the escalation to the Core Maintainer group with a clear ask
3. The Core Maintainer group designates a Core Maintainer (CM), who should not share an organizational affiliation with the parties involved, to resolve the issue and report back to the group
4. The designated CM (a) provides binding guidance, (b) requests more information, or (c) recommends that the full Core Maintainer group deliberate

Escalations should receive an initial response within 5 business days.
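
The routing, conflict-of-interest, and timing rules of the escalation path can be sketched as three small helpers. The topic labels, people, and organizations are hypothetical, and "business days" is assumed to mean Monday through Friday with no holiday calendar.

```python
from datetime import date, timedelta

# Hypothetical labels for the topics that bypass group-level resolution.
DIRECT_ESCALATION = {"scope", "authority", "cross-group", "conduct", "membership"}


def first_step(group_type: str, topic: str) -> str:
    """Return where a disagreement starts."""
    if topic in DIRECT_ESCALATION:
        return "Core Maintainers"
    return "lazy consensus" if group_type == "WG" else "rough consensus"


def unaffiliated(core_maintainers: dict[str, str], party_orgs: set[str]) -> list[str]:
    """List Core Maintainers whose organization is not a party to the dispute."""
    return sorted(
        name for name, org in core_maintainers.items() if org not in party_orgs
    )


def response_due(escalated_on: date, business_days: int = 5) -> date:
    """Count forward over weekdays (assumption: holidays are ignored)."""
    current = escalated_on
    while business_days > 0:
        current += timedelta(days=1)
        if current.weekday() < 5:  # Monday is 0, Friday is 4.
            business_days -= 1
    return current


print(first_step("IG", "design"))  # rough consensus
print(unaffiliated({"dana": "OrgA", "eli": "OrgB"}, {"OrgA"}))  # ['eli']
print(response_due(date(2025, 3, 7)))  # 2025-03-14
```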

#### 1.6 Meeting Requirements

Leads determine meeting frequency, format, and duration based on the group's current needs and lifecycle stage. There is no fixed cadence requirement — a WG near a specification release may meet weekly, while an IG in early exploration may meet monthly or work primarily asynchronously.

Regardless of format or frequency, all group meetings must:

* Be open to all community participants (no closed or organization-internal meetings)
* Be published on [meet.modelcontextprotocol.io](https://meet.modelcontextprotocol.io) at least 7 days in advance
* Have a publicly available agenda; the agenda or a link to it should be posted as a [GitHub Discussion in the Meeting Notes category](https://github.com/modelcontextprotocol/modelcontextprotocol/discussions/)
* Have notes published to the same discussion within 48 hours

Leads should actively involve WG Members and Participants in operational duties such as preparing agendas, taking meeting notes, and facilitating discussions.
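
The four meeting requirements could be checked with something like the sketch below. The `Meeting` fields and messages are hypothetical, and the 48-hour window for notes is assumed to start when the meeting ends.

```python
from dataclasses import dataclass
from datetime import datetime, timedelta
from typing import Optional


@dataclass(frozen=True)
class Meeting:
    """Hypothetical record of a single group meeting."""

    listed_at: datetime  # When the meeting was published on the calendar.
    starts_at: datetime
    ends_at: datetime
    open_to_all: bool
    agenda_public: bool
    notes_at: Optional[datetime] = None  # None until notes are published.


def violations(meeting: Meeting, now: datetime) -> list[str]:
    """Return the requirements this meeting does not satisfy as of `now`."""
    problems = []
    if not meeting.open_to_all:
        problems.append("not open to all participants")
    if meeting.starts_at - meeting.listed_at < timedelta(days=7):
        problems.append("listed less than 7 days in advance")
    if not meeting.agenda_public:
        problems.append("agenda not public")
    # Assumption: the 48-hour window starts at the end of the meeting.
    notes_due = meeting.ends_at + timedelta(hours=48)
    if (meeting.notes_at or now) > notes_due:
        problems.append("notes late")
    return problems


meeting = Meeting(
    listed_at=datetime(2025, 3, 1, 9),
    starts_at=datetime(2025, 3, 10, 9),
    ends_at=datetime(2025, 3, 10, 10),
    open_to_all=True,
    agenda_public=True,
)
print(violations(meeting, now=datetime(2025, 3, 13, 9)))  # ['notes late']
```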

#### 1.7 Communication Channels

All groups use the following channels:

| Channel | Purpose | Response Expectation |
| - | - | - |
| Discord `#{name}-wg` or `#{name}-ig` | Quick questions, coordination | Best effort |
| GitHub Discussions | Long-form technical discussion | Weekly triage |

In addition to Discord, groups can establish a discussion category in [GitHub Discussions](https://github.com/modelcontextprotocol/modelcontextprotocol/discussions/). Leads will be granted the appropriate roles to manage and moderate discussions.

#### 1.8 Reporting

**Working Groups** provide quarterly updates (end of January, April, July, October) including:

* Progress against deliverables
* Blocked items and escalations
* Membership changes
* Upcoming priorities
* Resource needs

Quarterly updates are posted as a document in the Working Group's [GitHub Discussions](https://github.com/modelcontextprotocol/modelcontextprotocol/discussions/) category. They may also be discussed at a Core Maintainer meeting.

**Interest Groups** do not have formal reporting requirements but should keep their charter and member list current.
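
As a minimal sketch of the reporting calendar, the helper below finds a group's next due date. It assumes "end of" a month means its last calendar day, and the function name is hypothetical.

```python
from calendar import monthrange
from datetime import date
from typing import Optional

REPORTING_MONTHS = (1, 4, 7, 10)  # January, April, July, October.


def next_report_due(group_type: str, today: date) -> Optional[date]:
    """Hypothetical helper: next quarterly due date, or None for IGs."""
    if group_type != "WG":
        return None  # IGs have no formal reporting requirement.
    # Assumption: "end of" a month is its last calendar day.
    candidates = (
        date(year, month, monthrange(year, month)[1])
        for year in (today.year, today.year + 1)
        for month in REPORTING_MONTHS
    )
    return min(due for due in candidates if due >= today)


print(next_report_due("WG", date(2025, 5, 2)))  # 2025-07-31
print(next_report_due("WG", date(2025, 11, 15)))  # 2026-01-31
```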

#### 1.9 Lifecycle

**Working Group Formation:**

* There must be a widely acknowledged concern requiring coordination
* A PR creating the WG adds `docs/community/<name>/overview.mdx`, gated by CODEOWNERS requiring approval from Maintainers
* A PR for the charter adds `docs/community/<name>/charter.mdx`, gated by CODEOWNERS requiring approval from a single Core Maintainer (who should notify all Core Maintainers)
* The WG Lead approves the initial member list

**Interest Group Formation:**

* Fill out the creation template in the `#wg-ig-group-creation` channel on [Discord](https://discord.gg/modelcontextprotocol)
* A Core Maintainer reviews the proposal; the IG and its Facilitator(s) must be sponsored by at least two Core Maintainers or one Lead Maintainer
* Once sponsored, the Facilitator(s) organize the IG and create a charter

**Retirement:**

* **WGs**: WG Lead or Core Maintainer proposes retirement with rationale; Core Maintainer or Lead Maintainer approval required. WGs are also retired when they have no active work for a sustained period or have completed all planned deliverables.
* **IGs**: Core Maintainers or Lead Maintainers may retire an IG that is no longer active or needed.
* In both cases, documentation is archived and channels are marked inactive.

#### 1.10 Charter Amendments

Changes to a group's charter (WG or IG) require:

* Proposal by a Lead/Facilitator or Core Maintainer
* Approval by Core Maintainers

***

### Part 2: Charter Template

Every MCP Working Group and Interest Group must maintain a charter document following this template structure. Charters are stored as MDX files at `docs/community/<group-name>/charter.mdx` in the modelcontextprotocol repository and added to the `docs/docs.json` file. A copyable version of this template is published at [`docs/community/charter-template.mdx`](/community/charter-template).

The charter captures information specific to each group. Governance rules from Part 1 apply automatically and do not need to be repeated in the charter. Sections marked **(WG only)** are required for Working Groups but optional for Interest Groups.

#### 1. Group Type

State whether this is a **Working Group** or an **Interest Group**.

#### 2. Mission Statement

A 2-3 sentence summary of the group's purpose, articulating:

* The problem space being addressed
* Why cross-cutting collaboration is needed
* For WGs: what concrete deliverables the group will produce
* For IGs: what discussions and knowledge-sharing the group will facilitate

*WG Example:*

> The Transport Working Group exists to evolve MCP's transport mechanisms to support diverse deployment scenarios—from local subprocess communication to horizontally-scaled cloud deployments—while maintaining protocol coherence and backward compatibility.

*IG Example:*

> The Enterprise IG explores the challenges of deploying MCP in enterprise environments, gathering use cases and requirements to inform future specification work.

#### 3. Scope

**In Scope**: Enumerated responsibilities.

For WGs, this includes:

* Specification Work: Specific spec sections or SEPs owned
* Reference Implementations: SDK components or reference implementations
* Cross-Cutting Concerns: Areas requiring coordination with other groups
* Documentation: Documentation responsibilities

For IGs, this includes:

* Topic areas for discussion
* Types of output (problem statements, use cases, recommendations)

**Out of Scope**: Explicit statements of what is NOT within the group's purview to prevent mission creep.

**Related Groups**: List of other WGs or IGs with intersecting work and the nature of the overlap.

#### 4. Leadership

**Leads/Facilitators** table with:

* Role, Name, Organization, GitHub handle, Term

Leadership requirements and responsibilities are defined in the governance rules (Sections 1.1 and 1.2).

#### 5. Authority & Decision Rights (WG only)

Each WG must explicitly define its decision authority. The decision-making process and escalation path are defined in the governance rules (Sections 1.4 and 1.5). This section documents which decisions the WG can make at which authority level.

*Example:*

| Decision Type | Authority Level |
| - | - |
| Meeting logistics & scheduling | WG Leads (autonomous) |
| Proposal prioritization within WG | WG Leads (autonomous) |
| SEP triage & closure (in scope) | WG Leads (autonomous, with documented rationale) |
| Technical design within scope | WG consensus |
| Spec changes (additive) | WG consensus → Core Maintainer approval |
| Spec changes (breaking/fundamental) | WG consensus → Core Maintainer approval + wider review |
| Scope expansion | Core Maintainer approval required |
| WG Member approval | WG Member sponsors |

IGs do not make binding decisions and do not need this section.
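
The example authority table can be read as a lookup from decision type to an ordered list of approvals. The sketch below encodes that example only, since each WG defines its own table. The keys and function names are hypothetical.

```python
# Hypothetical encoding of the example table: approvals are needed in order.
AUTHORITY = {
    "meeting logistics": ("WG Leads",),
    "proposal prioritization": ("WG Leads",),
    "SEP triage": ("WG Leads",),  # With documented rationale.
    "technical design": ("WG consensus",),
    "additive spec change": ("WG consensus", "Core Maintainer approval"),
    "breaking spec change": (
        "WG consensus",
        "Core Maintainer approval + wider review",
    ),
    "scope expansion": ("Core Maintainer approval",),
    "WG Member approval": ("WG Member sponsors",),
}


def required_approvals(decision: str) -> tuple[str, ...]:
    """Return the approvals the example table lists for a decision type."""
    return AUTHORITY[decision]


def stays_within_wg(decision: str) -> bool:
    """True when no step involves Core Maintainers."""
    return not any("Core Maintainer" in step for step in required_approvals(decision))


print(stays_within_wg("technical design"))  # True
print(stays_within_wg("additive spec change"))  # False
```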

#### 6. Membership

List current group members and their participation levels. Omit this section if the group has no members yet. Participation tiers and membership criteria are defined in the governance rules (Section 1.3).

#### 7. Operations

Document the group's current meeting approach. Meeting requirements and communication channels are defined in the governance rules (Sections 1.6 and 1.7).

*Example:*

| Meeting | Frequency | Duration | Purpose |
| - | - | - | - |
| Working Session | Weekly/Biweekly | 60 min | Technical discussion, proposal review |
| Office Hours | Monthly | 30 min | Open Q&A for newcomers and observers |

#### 8. Deliverables & Success Metrics (WG only)

**Active Work Items:**

| Item | Status | Target Date | Champion |
| - | - | - | - |
| SEP-XXX: Name | Draft/Review/Approved | Date | Name |

**Success Criteria:** Measurable outcomes for WG success.

Quarterly reporting requirements are defined in the governance rules (Section 1.8).

IGs do not track formal deliverables but may list current discussion topics or planned outputs (problem statements, recommendations, etc.) in their charter.

#### 9. Changelog

Track charter versions with date and changes.
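
Because the template has a fixed set of sections, a draft charter can be checked for missing ones. This is a minimal sketch, assuming each section appears as a Markdown heading with the same title used here (optionally numbered). Membership is skipped because it may be omitted when a group has no members yet. The function name and the sample draft are hypothetical.

```python
import re

COMMON_SECTIONS = [
    "Group Type",
    "Mission Statement",
    "Scope",
    "Leadership",
    "Operations",
    "Changelog",
]
WG_ONLY_SECTIONS = ["Authority & Decision Rights", "Deliverables & Success Metrics"]

# Assumption: sections are ATX headings such as "## Scope" or "## 3. Scope".
HEADING = re.compile(r"^#{1,6}[ \t]+(?:\d+\.[ \t]+)?(.+)$", re.MULTILINE)


def missing_sections(charter: str, is_working_group: bool) -> list[str]:
    """Hypothetical helper listing required sections absent from the charter."""
    found = {
        title.strip().removesuffix(" (WG only)") for title in HEADING.findall(charter)
    }
    required = COMMON_SECTIONS + (WG_ONLY_SECTIONS if is_working_group else [])
    return [section for section in required if section not in found]


# Hypothetical draft containing only the sections common to all groups.
draft = "\n\n".join(f"## {title}\n\nTODO" for title in COMMON_SECTIONS)
print(missing_sections(draft, is_working_group=False))  # []
print(len(missing_sections(draft, is_working_group=True)))  # 2
```

A check like this covers structure only; reviewers still judge whether each section's content is adequate.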

## Rationale

### Why Separate Governance from Charter Template?

Separating fixed governance rules from the per-group charter template makes it clear what is consistent across all groups (decision-making, membership tiers, escalation) versus what each group defines for itself (scope, leadership roster, deliverables). This prevents groups from accidentally diverging on process while preserving flexibility where it matters.

### Why Cover Both WGs and IGs?

Working Groups and Interest Groups serve different purposes but share common operational needs — leadership, meeting requirements, communication channels, and escalation paths. A unified governance framework ensures consistency while clearly articulating where IGs have lighter requirements (no formal decision authority, no deliverables tracking, no quarterly reporting).

### Why a Standardized Template?

Standardization:

* Ensures all groups address critical governance questions
* Makes it easier for community members to understand any group's operations
* Reduces overhead for forming new groups
* Creates accountability through explicit documentation

### Why Explicit Authority Tables?

The authority table directly addresses the "unclear authority" feedback. By enumerating decision types and required approvals, WGs and community members know exactly what can be decided autonomously versus what needs escalation. IGs are exempt from this because they produce recommendations, not binding decisions.

### Why Tiered Participation?

Different engagement levels serve different community needs:

* **Observers** can learn without commitment
* **Participants** can contribute without full WG Member responsibilities
* **WG Members** take on accountability and get decision rights (primarily WGs)
* **Leads/Facilitators** provide operational continuity

### Why Lazy Consensus as Default?

Lazy consensus:

* Enables efficient decision-making for routine matters
* Reduces meeting burden
* Documents decisions through announcement/deadline structure
* Preserves blocking rights for substantive concerns

Voting is reserved for contested or high-impact decisions.

### Model Inspiration

This template is adapted from Kubernetes governance structures and tailored for MCP's specific needs identified through community interviews.

## Backward Compatibility

### Transition for Existing Groups

Working Groups and Interest Groups that exist at the time this SEP is accepted are grandfathered in — they are recognized as valid groups and do not need to re-apply through the formation process defined in Section 1.9.

However, existing groups must create a charter conforming to the template in Part 2 within **8 weeks** of this SEP's acceptance. During this transition period:

* Existing groups continue to operate under their current processes
* Leads/Facilitators are responsible for drafting the charter
* Core Maintainers will review and approve both WG and IG charters
* Groups that do not produce a charter within 8 weeks will be considered inactive and subject to retirement
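
The transition rule reduces to a single deadline, sketched below. The acceptance date, function name, and status labels are hypothetical, and the final day of the 8-week window is assumed to count as on time.

```python
from datetime import date, timedelta
from typing import Optional

TRANSITION = timedelta(weeks=8)


def transition_status(
    accepted_on: date, charter_on: Optional[date], today: date
) -> str:
    """Hypothetical helper classifying an existing group during the transition."""
    deadline = accepted_on + TRANSITION
    if charter_on is not None and charter_on <= deadline:
        return "chartered"
    # Assumption: the deadline day itself is still within the window.
    return "in transition" if today <= deadline else "inactive"


accepted = date(2025, 3, 3)  # Hypothetical date, not this SEP's acceptance date.
print(accepted + TRANSITION)  # 2025-04-28
print(transition_status(accepted, None, date(2025, 4, 29)))  # inactive
```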

## Security Implications

This SEP has no direct security implications. However, clear authority delegation and decision processes indirectly support security by ensuring decisions are made at appropriate levels with proper accountability.

## Reference Implementation

This SEP is implemented by:

1. `docs/community/working-interest-groups.mdx`: governance rules (Part 1), published as the Working and Interest Groups page on modelcontextprotocol.io
2. `docs/community/charter-template.mdx`: copyable charter template (Part 2), linked from the page above
3. Entries for both pages in `docs/docs.json` under the Community → Governance navigation group
4. Conforming charters at `docs/community/<name>/charter.mdx`, which existing WGs and IGs must create within 8 weeks of acceptance