# SEP-2164: Standardize Resource Not Found Error Code
Source: https://modelcontextprotocol.io/seps/2164-resource-not-found-error

Final

Standards Track

> [!NOTE]
>
> This SEP has reached Final status and is preserved as a historical record of
> the design as accepted. Changes made to the protocol after finalization are
> not reflected here. Refer to the [current
> specification](/specification/latest) and its changelog for authoritative
> requirements.

| Field | Value |
| - | - |
| **SEP** | 2164 |
| **Title** | Standardize Resource Not Found Error Code |
| **Status** | Final |
| **Type** | Standards Track |
| **Created** | 2026-01-28 |
| **Author(s)** | Peter Alexander ([@pja-ant](https://github.com/pja-ant)) |
| **Sponsor** | None (seeking sponsor) |
| **PR** | [#2164](https://github.com/modelcontextprotocol/modelcontextprotocol/pull/2164) |

***

## Abstract

The current MCP specification [recommends `-32002`](https://modelcontextprotocol.io/specification/draft/server/resources#error-handling) as the error code for resource not found. However, `-32002` falls within the JSON-RPC "server error" range (`-32000` to `-32099`) which is reserved for implementation-defined errors, not protocol-level semantics. Additionally, SDK implementations are inconsistent — only 4 of 6 official SDKs use `-32002`, while the TypeScript SDK uses `-32602` and the Python SDK uses `0`.

This SEP standardizes on `-32602` (Invalid Params), the correct JSON-RPC error code for this case, and aligns the specification with the JSON-RPC standard.

## Motivation

Current SDK implementations vary in their error handling for resource not found:

| SDK | Current Error Code | Source |
| - | - | - |
| TypeScript | `-32602` (InvalidParams) | [mcp.ts#L561](https://github.com/modelcontextprotocol/typescript-sdk/blob/main/packages/server/src/server/mcp.ts#L561) |
| Python | `0` (generic) | [server.py#L790](https://github.com/modelcontextprotocol/python-sdk/blob/main/src/mcp/server/lowlevel/server.py#L790) |
| C# | `-32002` (custom RESOURCE_NOT_FOUND) | [McpServerImpl.cs#L289](https://github.com/modelcontextprotocol/csharp-sdk/blob/main/src/ModelContextProtocol.Core/Server/McpServerImpl.cs#L289) |
| Rust | `-32002` (custom RESOURCE_NOT_FOUND) | [model.rs#L450](https://github.com/modelcontextprotocol/rust-sdk/blob/main/crates/rmcp/src/model.rs#L450) |
| Java | `-32002` (custom RESOURCE_NOT_FOUND) | [McpAsyncServer.java#L732](https://github.com/modelcontextprotocol/java-sdk/blob/main/mcp-core/src/main/java/io/modelcontextprotocol/server/McpAsyncServer.java#L732) |
| Go | `-32002` (custom RESOURCE_NOT_FOUND) | [server.go#L786](https://github.com/modelcontextprotocol/go-sdk/blob/main/mcp/server.go#L786) |
| Kotlin | `-32603` (INTERNAL_ERROR) | [Server.kt#L618-L621](https://github.com/modelcontextprotocol/kotlin-sdk/blob/main/kotlin-sdk-server/src/commonMain/kotlin/io/modelcontextprotocol/kotlin/sdk/server/Server.kt#L618-L621) |
| PHP | `-32002` (custom RESOURCE_NOT_FOUND) | [Error.php#L37](https://github.com/modelcontextprotocol/php-sdk/blob/main/src/Schema/JsonRpc/Error.php#L37) |
| Ruby | N/A (left to implementor) | [server.rb#L375-L379](https://github.com/modelcontextprotocol/ruby-sdk/blob/main/lib/mcp/server.rb#L375-L379) |
| Swift | N/A (no built-in handler) | N/A |

This inconsistency means clients cannot reliably detect resource-not-found conditions across implementations. The 8 SDKs with built-in resource handling use four different error codes: `-32002` (C#, Rust, Java, Go, PHP), `-32602` (TypeScript), `-32603` (Kotlin), and `0` (Python). Ruby and Swift leave error handling to the server implementor. Clients that need to distinguish "resource not found" from other errors must handle all of these variants.

## Specification

If the requested resource does not exist, servers MUST return a JSON-RPC error with code `-32602` (Invalid Params):

```json
{
  "jsonrpc": "2.0",
  "id": 2,
  "error": {
    "code": -32602,
    "message": "Resource not found",
    "data": {
      "uri": "file:///nonexistent.txt"
    }
  }
}
```

The `data` field SHOULD include the `uri` that was not found.
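
The error code is a MUST while `data.uri` is a SHOULD, so a conformance check would treat them with different severity. A minimal, non-normative sketch of such a check, assuming the response has already been decoded into a dictionary; the function name `check_not_found_response` and its message strings are hypothetical and not part of any SDK:

```python
from typing import Any, Dict, List, Tuple

INVALID_PARAMS = -32602  # JSON-RPC "Invalid params"


# Hypothetical helper: the name and messages are illustrative only.
def check_not_found_response(
    response: Dict[str, Any], requested_uri: str
) -> Tuple[List[str], List[str]]:
    """Return (MUST violations, SHOULD warnings) for a missing-resource reply."""
    violations: List[str] = []
    warnings: List[str] = []

    error = response.get("error")
    if not isinstance(error, dict):
        # A success response for a missing resource breaks the MUST rule.
        violations.append("expected a JSON-RPC error object")
        return violations, warnings

    if error.get("code") != INVALID_PARAMS:
        violations.append(f"expected code {INVALID_PARAMS}, got {error.get('code')}")

    # data.uri is only recommended, so a missing or mismatched value is a warning.
    data = error.get("data")
    if not isinstance(data, dict) or data.get("uri") != requested_uri:
        warnings.append("data.uri should name the URI that was not found")

    return violations, warnings


legacy = {
    "jsonrpc": "2.0",
    "id": 2,
    "error": {"code": -32002, "message": "Resource not found"},
}
print(check_not_found_response(legacy, "file:///nonexistent.txt"))
```

Here the legacy response produces one violation (wrong code) and one warning (no `data.uri`).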

Servers MUST NOT return an empty `contents` array for a non-existent resource. An empty array is ambiguous: it could mean that the resource exists but has no content, or that the resource does not exist at all.
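
One way a server might keep "missing" and "empty" distinct is to test for existence before reading content. A minimal, non-normative sketch, assuming a hypothetical in-memory `RESOURCES` store, a hypothetical `handle_read` function, a well-formed request carrying `params.uri`, and text content items of the form `{"uri": ..., "text": ...}`:

```python
from typing import Any, Dict

INVALID_PARAMS = -32602  # JSON-RPC "Invalid params"

# Hypothetical store mapping URIs to their text content.
RESOURCES: Dict[str, str] = {
    "file:///notes.txt": "hello",
    "file:///empty.txt": "",  # exists, but has no content
}


# Hypothetical handler; assumes the request is well-formed.
def handle_read(request: Dict[str, Any]) -> Dict[str, Any]:
    uri = request["params"]["uri"]
    response: Dict[str, Any] = {"jsonrpc": "2.0", "id": request["id"]}

    # Check membership, not truthiness: "" is a valid value for an existing resource.
    if uri not in RESOURCES:
        response["error"] = {
            "code": INVALID_PARAMS,
            "message": "Resource not found",
            "data": {"uri": uri},
        }
    else:
        # Assumed content item shape: one text entry per resource.
        response["result"] = {"contents": [{"uri": uri, "text": RESOURCES[uri]}]}
    return response


print(handle_read({"id": 1, "params": {"uri": "file:///empty.txt"}}))
print(handle_read({"id": 2, "params": {"uri": "file:///nonexistent.txt"}}))
```

In this sketch the empty file yields a successful result with a single empty-text entry, while the unknown URI yields a `-32602` error, so a client never has to guess which case it is in.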

## Rationale

### Why `-32602` (Invalid Params)?

`-32602` is the standard JSON-RPC error code for invalid parameters. A non-existent URI is semantically an invalid parameter — the client provided a URI that doesn't correspond to any resource. This aligns with the TypeScript SDK's existing behavior and avoids introducing custom error codes outside the JSON-RPC reserved range.

### Why Not a Custom Error Code?

Several SDKs use `-32002` (RESOURCE_NOT_FOUND), but:

* Codes in the `-32000` to `-32099` range are "reserved for implementation-defined server errors" per the JSON-RPC spec and are not meant to carry protocol-level semantics
* Adding a protocol-defined custom code requires all clients to be updated to recognize it
* `-32602` already has the correct meaning and is universally understood by JSON-RPC libraries
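
To illustrate these points, the sketch below shows what a generic JSON-RPC 2.0 client could infer from each code the SDKs currently use. The predefined codes and ranges follow the JSON-RPC 2.0 specification; the `classify` function and the labels for the non-predefined categories are hypothetical:

```python
# Error codes predefined by JSON-RPC 2.0.
PREDEFINED = {
    -32700: "Parse error",
    -32600: "Invalid Request",
    -32601: "Method not found",
    -32602: "Invalid params",
    -32603: "Internal error",
}


# Hypothetical helper; category labels below are illustrative.
def classify(code: int) -> str:
    if code in PREDEFINED:
        return PREDEFINED[code]
    if -32099 <= code <= -32000:
        # Meaning is defined by each server implementation.
        return "implementation-defined server error"
    if -32768 <= code <= -32000:
        # Rest of the reserved block, with no assigned meaning.
        return "reserved"
    return "application-defined error"


for code in (-32002, -32602, -32603, 0):
    print(code, classify(code))
# -32002 implementation-defined server error
# -32602 Invalid params
# -32603 Internal error
# 0 application-defined error
```

Of the four codes, only `-32602` tells a client with no MCP-specific knowledge that the problem lies in the parameters it sent.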

## Backward Compatibility

This SEP changes the specified error code from the currently recommended `-32002` to `-32602`. However, SDKs do not follow the current recommendation consistently (only 5 of 10 use `-32002`), so clients cannot rely on any single error code today. The practical impact on clients is therefore minimal: any client robust enough to work across existing SDKs already handles multiple error codes or treats all errors generically.

### Migration Path

1. SDKs should update their resource-not-found error code to `-32602`
2. During the transition, clients SHOULD handle both `-32602` and `-32002` as resource-not-found
3. The specification should document `-32602` as the canonical error code
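
The client-side transition step could look like the following non-normative sketch. It assumes the client remembers which method each request used and that reads are issued via `resources/read`; the function name `is_resource_not_found` is hypothetical:

```python
from typing import Any, Dict

INVALID_PARAMS = -32602  # canonical code under this SEP
LEGACY_NOT_FOUND = -32002  # previously recommended code
NOT_FOUND_CODES = {INVALID_PARAMS, LEGACY_NOT_FOUND}


# Hypothetical helper; assumes the caller tracks the method of each request.
def is_resource_not_found(method: str, response: Dict[str, Any]) -> bool:
    # -32602 is a general-purpose code, so only interpret it for resource reads.
    if method != "resources/read":
        return False
    error = response.get("error") or {}
    return error.get("code") in NOT_FOUND_CODES


new_style = {"jsonrpc": "2.0", "id": 1, "error": {"code": -32602, "message": "Resource not found"}}
old_style = {"jsonrpc": "2.0", "id": 2, "error": {"code": -32002, "message": "Resource not found"}}
print(is_resource_not_found("resources/read", new_style))  # True
print(is_resource_not_found("resources/read", old_style))  # True
```

Scoping the check to the request method keeps `-32602` errors from unrelated calls from being misread as missing resources. A malformed read request may also produce `-32602`, so this sketch further assumes the client sent well-formed parameters.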

## Security Implications

None. This change only affects error code values, not access control or data exposure.