# SEP-2207: OIDC-Flavored Refresh Token Guidance
Source: https://modelcontextprotocol.io/seps/2207-oidc-refresh-token-guidance

> [!NOTE]
>
> This SEP has reached Final status and is preserved as a historical record of
> the design as accepted. Changes made to the protocol after finalization are
> not reflected here. Refer to the [current
> specification](/specification/latest) and its changelog for authoritative
> requirements.

| Field | Value |
| - | - |
| **SEP** | 2207 |
| **Title** | OIDC-Flavored Refresh Token Guidance |
| **Status** | Final |
| **Type** | Standards Track |
| **Created** | 2026-02-04 |
| **Author(s)** | Wils Dawson ([@wdawson](https://github.com/wdawson)) |
| **Sponsor** | Paul Carleton ([@pcarleton](https://github.com/pcarleton)) |
| **PR** | [#2207](https://github.com/modelcontextprotocol/modelcontextprotocol/pull/2207) |

***

## Abstract

This proposal provides guidance for MCP implementations regarding refresh token
issuance and requests, particularly when Authorization Servers support the
`offline_access` scope. The `offline_access` scope originated in OIDC but can be
adopted by any OAuth 2.1 Authorization Server as a mechanism to let clients
explicitly request refresh tokens. This SEP clarifies the expected behavior for
both Authorization Servers and MCP Clients when working with this pattern.

## Motivation

MCP's authorization mechanism is based on OAuth 2.1, but many real-world
deployments use Authorization Servers that also implement OpenID Connect (OIDC).
A key difference between pure OAuth and OIDC is how refresh tokens are handled:

* In **pure OAuth 2.1**, there is no standard mechanism for a client to
  explicitly request a refresh token. The Authorization Server determines
  whether to issue one based on the client's capabilities (e.g., the
  `refresh_token` grant type in client metadata) and its own policies.
* In **OIDC** (and Authorization Servers that adopt this convention), the
  `offline_access` scope lets clients explicitly request refresh tokens. The
  request is an additional signal on top of the client-capability and policy
  checks used in pure OAuth 2.1.

This difference creates several problems in the MCP ecosystem:

1. **Clients aren't requesting refresh tokens**: Major MCP clients (Cursor,
   Claude, VS Code, etc.) aren't explicitly asking for refresh tokens via the
   `offline_access` scope because they don't know whether the Authorization
   Server supports, expects, or requires it.

2. **Resource servers shouldn't specify `offline_access`**: The `offline_access`
   scope is not resource-specific; it is a concern between the client and the
   Authorization Server. Including it in the `WWW-Authenticate` header's `scope`
   parameter or in the Protected Resource Metadata's `scopes_supported` would be
   semantically incorrect, since it implies that the resource *requires* refresh
   tokens, which a resource never does.

3. **Authorization Servers can be inconsistent**: When processing an
   authorization code grant, Authorization Servers differ in whether they issue
   a refresh token to a given client, especially when the client neither lists
   `refresh_token` as a grant type nor requests the `offline_access` scope.

4. **Interoperability gap**: Without this guidance, implementations may behave
   inconsistently, leading to poor user experience (frequent re-authentication)
   or security issues (issuing refresh tokens to clients that can't securely
   store them).

## Specification

### MCP Client Requirements

MCP Clients that intend to use refresh tokens and are capable of storing them
securely **SHOULD** follow these guidelines:

1. **Advertise capability**: Clients **SHOULD** include `refresh_token` in their
   `grant_types` client metadata to indicate they support refresh tokens.

2. **Scope augmentation**: When the client desires a refresh token and the
   Authorization Server metadata contains `offline_access` in its
   `scopes_supported` field, the client **MAY** add the `offline_access` scope
   to the list of scopes from the resource server before making authorization
   requests to the Authorization Server.

3. **No guarantee**: Clients **MUST NOT** assume that advertising support or
   requesting `offline_access` guarantees they will receive a refresh token. The
   Authorization Server retains discretion based on its policies.
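
The three client guidelines can be sketched as follows. This is a minimal,
non-normative illustration and not an MCP SDK API: the function names, the
client name, and the redirect URI are hypothetical, and metadata and token
responses are assumed to be already-parsed JSON objects.

```python
OFFLINE_ACCESS = "offline_access"

# Guideline 1: advertise refresh token support in the client metadata.
# The client name and redirect URI are hypothetical values.
CLIENT_METADATA = {
    "client_name": "Example MCP Client",
    "redirect_uris": ["http://127.0.0.1:8080/callback"],
    "grant_types": ["authorization_code", "refresh_token"],
}


def scopes_to_request(
    resource_scopes: list[str], as_metadata: dict, wants_refresh_token: bool
) -> list[str]:
    """Guideline 2 (hypothetical helper): optionally add offline_access."""
    scopes = list(resource_scopes)  # copy, so the caller's list is unchanged
    advertised = OFFLINE_ACCESS in as_metadata.get("scopes_supported", [])
    if wants_refresh_token and advertised and OFFLINE_ACCESS not in scopes:
        scopes.append(OFFLINE_ACCESS)
    return scopes


def action_on_expiry(token_response: dict) -> str:
    """Guideline 3 (hypothetical helper): never assume a refresh token exists."""
    return "refresh" if token_response.get("refresh_token") else "reauthorize"
```

The decision on expiry looks only at what the token response contained, not at
what the client asked for, so the client keeps working when the Authorization
Server declines to issue a refresh token.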

### MCP Server (Resource Server) Requirements

MCP Servers (acting as OAuth 2.0 Protected Resources):

1. **SHOULD NOT** include `offline_access` in the `scope` parameter of
   `WWW-Authenticate` headers, as refresh tokens are not a resource requirement.

2. **SHOULD NOT** include `offline_access` in `scopes_supported` in Protected
   Resource Metadata, as it is not a resource-specific scope.
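
One way a server might follow both requirements is to filter the scope in a
single place before advertising anything. The sketch below is non-normative;
the helper names, URL, and `files:read` scope are hypothetical, while the
`resource_metadata` challenge parameter and the metadata field names come from
RFC 9728 (OAuth 2.0 Protected Resource Metadata).

```python
def resource_scopes(scopes: list[str]) -> list[str]:
    """Hypothetical helper: drop offline_access, which is not a resource scope."""
    return [scope for scope in scopes if scope != "offline_access"]


def www_authenticate(required_scopes: list[str], metadata_url: str) -> str:
    """Requirement 1: build the challenge without offline_access."""
    params = [f'resource_metadata="{metadata_url}"']
    scopes = resource_scopes(required_scopes)
    if scopes:  # omit the scope parameter rather than send an empty one
        params.append('scope="{}"'.format(" ".join(scopes)))
    return "Bearer " + ", ".join(params)


def protected_resource_metadata(
    resource: str, authorization_servers: list[str], scopes: list[str]
) -> dict:
    """Requirement 2: build the metadata document without offline_access."""
    return {
        "resource": resource,
        "authorization_servers": authorization_servers,
        "scopes_supported": resource_scopes(scopes),
    }


# Hypothetical configuration that lists offline_access by mistake.
header = www_authenticate(
    ["files:read", "offline_access"],
    "https://mcp.example.com/.well-known/oauth-protected-resource",
)
```

Sharing the filter keeps the header and the metadata document consistent, even
if the server's scope list is copied from Authorization Server configuration.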

## Rationale

### Why not require `offline_access` in the 401 response?

The `offline_access` scope is fundamentally different from resource-specific
scopes. It represents a client's desire for long-lived access, not a
requirement of the resource. Per
[OAuth 2.1 Section 5.3.1](https://datatracker.ietf.org/doc/html/draft-ietf-oauth-v2-1-13#section-5.3.1),
the `scope` attribute in `WWW-Authenticate` indicates "the required scope of the
access token for accessing the requested resource." Since the resource doesn't
require `offline_access`, including it would be semantically incorrect.
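
A small sketch shows the consequence of reading the attribute literally. It
assumes a resource that checks the token's space-delimited scope string against
exactly the scopes it advertises as required; the helper name and the
`files:read` scope are hypothetical.

```python
def missing_scopes(required: list[str], token_scope: str) -> list[str]:
    """Hypothetical helper: required scopes absent from the token's scope string."""
    return sorted(set(required) - set(token_scope.split()))


# Hypothetical access token that carries everything needed to read files.
token_scope = "files:read"

# Only the resource scope is required: nothing is missing.
correct = missing_scopes(["files:read"], token_scope)  # []

# offline_access is listed as required: the same token now looks insufficient.
incorrect = missing_scopes(["files:read", "offline_access"], token_scope)  # ['offline_access']
```

Under that assumption, the second check rejects a token that is fully adequate
for the request, only because of how long the client wanted to stay authorized.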

### Why check client metadata for grant types? Why not always issue refresh tokens?

OAuth 2.1 requires clients to register their supported grant types. A client
that doesn't support the `refresh_token` grant either:

* Cannot securely store refresh tokens
* Has no mechanism to use them

Issuing refresh tokens to such clients wastes Authorization Server resources
(tracking tokens that will never be used) and may pose security risks if the
tokens are leaked.
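
This SEP leaves Authorization Server behavior to the OAuth and OIDC
specifications, so the following is only a sketch of what a grant type check
could look like. The function names, the one-hour lifetime, and the use of
random opaque tokens are assumptions; the default of `authorization_code` when
`grant_types` is omitted comes from RFC 7591.

```python
import secrets


def supports_refresh_grant(client_metadata: dict) -> bool:
    """Hypothetical helper: did the client declare the refresh_token grant?"""
    # RFC 7591: an omitted grant_types means authorization_code only.
    grant_types = client_metadata.get("grant_types", ["authorization_code"])
    return "refresh_token" in grant_types


def build_token_response(client_metadata: dict) -> dict:
    """Hypothetical helper: token response for an authorization code grant."""
    response = {
        "access_token": secrets.token_urlsafe(32),  # assumed opaque token
        "token_type": "Bearer",
        "expires_in": 3600,  # assumed lifetime, in seconds
    }
    # No refresh token is created, or tracked, for a client that can't use it.
    if supports_refresh_grant(client_metadata):
        response["refresh_token"] = secrets.token_urlsafe(32)
    return response
```

A real Authorization Server would likely treat this check as necessary but not
sufficient, and apply its own policies before issuing the token.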

### Why allow `offline_access` as an alternative signal?

Some Authorization Servers, whether fully OIDC-compliant or simply adopting this
convention, issue refresh tokens only when `offline_access` is explicitly
requested. Supporting this pattern keeps MCP Clients compatible with such
deployments. Clients can detect the convention by checking for `offline_access`
in the `scopes_supported` field of the Authorization Server Metadata and adapt
their behavior accordingly.
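
The detection step might look like the minimal sketch below. It assumes RFC 8414
metadata discovery only (OIDC Discovery uses the `openid-configuration`
well-known path instead) and leaves out the HTTP request; the helper names and
the issuer URL are hypothetical.

```python
import json
from urllib.parse import urlsplit, urlunsplit


def metadata_url(issuer: str) -> str:
    """Hypothetical helper: RFC 8414 metadata URL for an issuer."""
    parts = urlsplit(issuer)
    # The well-known segment goes between the host and the issuer's path.
    path = "/.well-known/oauth-authorization-server" + parts.path.rstrip("/")
    return urlunsplit((parts.scheme, parts.netloc, path, "", ""))


def advertises_offline_access(metadata_document: str) -> bool:
    """Hypothetical helper: True if scopes_supported lists offline_access."""
    metadata = json.loads(metadata_document)
    # scopes_supported may be absent, which counts as "not advertised".
    return "offline_access" in metadata.get("scopes_supported", [])


url = metadata_url("https://as.example.com/tenant1")  # hypothetical issuer
```

RFC 8414 allows servers to leave some supported scopes unadvertised, so a
`False` result means "not advertised" rather than "not supported".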

### Alternative approaches considered

1. **Mandate `offline_access` in resource responses**: Rejected because it
   misrepresents the resource's requirements and creates an anti-pattern.

2. **Always issue refresh tokens**: Rejected because it ignores client
   capabilities and Authorization Server security policies.

3. **Separate OIDC-specific specification**: Rejected in favor of a unified
   approach that works for both pure OAuth and OIDC deployments.

4. **Provide guidance for Authorization Servers**: Rejected in favor of
   deferring to the OAuth and OIDC specifications, since the appropriate
   behavior can vary between Authorization Servers.

## Backward Compatibility

This proposal is fully backward-compatible:

* Clients that already request `offline_access` continue to work
* Authorization Servers that already check client capabilities continue to work
* MCP Servers are not required to make any changes
* The guidance is additive and does not change existing required behavior

Implementations that don't follow this guidance may experience suboptimal
behavior (missing refresh tokens or unnecessary token issuance) but will remain
functional.

## Security Implications

### Positive security implications

1. **Reduced token leakage risk**: Withholding refresh tokens from clients that
   don't advertise support reduces the risk of long-lived tokens being stored
   insecurely.

2. **Defense in depth**: The risk-based assessment step gives Authorization Servers
   flexibility to implement additional security controls.

### Considerations

1. **Client metadata may not be sufficient**: Since client metadata is
   self-reported, a malicious actor could register a client claiming
   `refresh_token` grant support to obtain long-lived tokens. Authorization
   Servers MAY use the risk-based assessment step (see Specification) to apply
   additional restrictions—such as domain allowlists, reputation checks, or
   verification requirements—rather than solely relying on client metadata
   claims when deciding whether to issue refresh tokens.

2. **Scope injection**: Clients adding `offline_access` should ensure this
   doesn't interfere with other scope-related logic or create unexpected
   authorization prompts.
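
Both considerations can be illustrated with a short, non-normative sketch. The
helper names and the allowlisted domain are hypothetical. Applying the allowlist
to HTTPS redirect URI hosts is one possible policy assumed here, not something
this SEP prescribes.

```python
from urllib.parse import urlsplit

ALLOWED_DOMAINS = {"client.example.com"}  # hypothetical allowlist


def may_issue_refresh_token(client_metadata: dict) -> bool:
    """Consideration 1 (hypothetical, Authorization Server side)."""
    # The self-reported grant type is necessary but not sufficient.
    if "refresh_token" not in client_metadata.get("grant_types", []):
        return False
    uris = [urlsplit(uri) for uri in client_metadata.get("redirect_uris", [])]
    # Assumed policy: every redirect URI is HTTPS on an allowlisted host.
    return bool(uris) and all(
        uri.scheme == "https" and uri.hostname in ALLOWED_DOMAINS for uri in uris
    )


def needs_new_authorization(requested_scope: str, granted_scope: str) -> bool:
    """Consideration 2 (hypothetical, client side)."""
    # Ignore offline_access: a denied refresh token alone should not send the
    # user through another authorization prompt.
    needed = set(requested_scope.split()) - {"offline_access"}
    return not needed <= set(granted_scope.split())
```

This particular allowlist would exclude native clients that use loopback
redirect URIs, so a deployment serving them would need a different check.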

## Reference Implementation

Reference implementations demonstrating this guidance will be provided in the
official MCP SDKs:

* **TypeScript SDK**: Client-side `offline_access` scope handling
* **Python SDK**: Client-side `offline_access` scope handling
* **Authorization Server example**: Demonstration of client capability checking
* **Client conformance test**: Validation of SDK implementations

Links to implementations will be added once the SEP is accepted.

## Acknowledgments

This proposal was developed through discussion in the MCP Discord's
authorization channel, with input from:

* Aaron Parecki (OAuth/OIDC expertise)
* Paul Carleton (MCP authorization guidance)
* Simon Russell (OIDC deployment experience)