# SEP-2243: HTTP Header Standardization for Streamable HTTP Transport
Source: https://modelcontextprotocol.io/seps/2243-http-standardization

Final

Standards Track

> [!NOTE]
>
> This SEP has reached Final status and is preserved as a historical record of
> the design as accepted. Changes made to the protocol after finalization are
> not reflected here. Refer to the [current
> specification](/specification/latest) and its changelog for authoritative
> requirements.

| Field | Value |
| - | - |
| **SEP** | 2243 |
| **Title** | HTTP Header Standardization for Streamable HTTP Transport |
| **Status** | Final |
| **Type** | Standards Track |
| **Created** | 2026-02-04 |
| **Author(s)** | MCP Transports Working Group |
| **Sponsor** | None |
| **PR** | [#2243](https://github.com/modelcontextprotocol/modelcontextprotocol/pull/2243) |

***

## Abstract

This SEP proposes exposing critical routing and context information in standard HTTP headers for the Streamable HTTP transport. Mirroring key fields from the JSON-RPC payload into HTTP headers lets network intermediaries such as load balancers, proxies, and observability tools route and process MCP traffic without deep packet inspection, reducing latency and computational overhead.

## Motivation

Current MCP implementations over HTTP bury all routing information within the JSON-RPC payload. This creates friction for network infrastructure:

* **Load balancers** must terminate TLS and parse the entire JSON body to extract routing information (e.g., region, tool name)
* **Proxies and gateways** cannot make routing decisions without deep packet inspection
* **Observability tools** have limited visibility into MCP traffic patterns
* **Rate limiters and WAFs** cannot apply policies based on MCP-specific fields

Exposing key fields in HTTP headers lets standard network infrastructure handle MCP traffic using existing, well-supported mechanisms.

## Specification

### Standard Headers

The Streamable HTTP transport requires POST requests to include the following headers, mirrored from the request body:

| Header Name | Source Field | Required For |
| - | - | - |
| `Mcp-Method` | `method` | All requests and notifications |
| `Mcp-Name` | `params.name` or `params.uri` | `tools/call`, `resources/read`, `prompts/get` requests |

These headers are **required** for compliance with the MCP version in which they are introduced.
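
As a minimal sketch of the mapping in the table, a client could derive both headers from the outgoing message as follows. The helper name `standard_headers` and the `NAME_SOURCE` table are hypothetical, and the sketch assumes a single request or notification whose method and name are already safe to send as header values.

```python
from typing import Any

# Hypothetical lookup: methods that require Mcp-Name, and the params key it mirrors.
NAME_SOURCE = {"tools/call": "name", "prompts/get": "name", "resources/read": "uri"}


def standard_headers(message: dict[str, Any]) -> dict[str, str]:
    """Hypothetical helper: mirror JSON-RPC fields into the standard headers."""
    method = message["method"]
    headers = {"Mcp-Method": method}  # Required for all requests and notifications
    key = NAME_SOURCE.get(method)
    if key is not None:
        # Assumption: the value is already safe to send as a header value.
        headers["Mcp-Name"] = message["params"][key]
    return headers
```

Deriving the headers from the message that is about to be serialized keeps a single source of truth, so the two copies cannot drift apart.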

**Server Behavior**: Servers that process the request body MUST reject requests whose header values do not match the corresponding values in the request body.

> **Rationale**: This requirement prevents potential security vulnerabilities and error conditions that could arise when different components in the network rely on different sources of truth. For example, a load balancer or gateway might use the header values to make routing decisions, while the MCP server uses the body values for execution. This requirement applies to any network intermediary that processes the message body, as well as the MCP server itself.

> **Implementation Note**: When validating integer parameter values, servers SHOULD compare the header value and the body value numerically rather than as strings (e.g., `42.0` and `42` are considered equal).
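
One way to perform this numeric comparison is sketched here. The function name `integer_matches` is hypothetical, and the use of `decimal.Decimal` is an assumption made to avoid rounding the header text through a float.

```python
from decimal import Decimal, InvalidOperation


def integer_matches(header_value: str, body_value: object) -> bool:
    """Hypothetical helper: compare a header and a parsed JSON number numerically."""
    # bool is a subclass of int in Python, so exclude it explicitly.
    if isinstance(body_value, bool) or not isinstance(body_value, (int, float)):
        return False
    try:
        # Assumption: Decimal is used so the header text is parsed exactly.
        return Decimal(header_value) == Decimal(body_value)
    except InvalidOperation:
        return False  # The header text is not a usable number
```

With this helper, a header of `42` matches a body value of `42.0`, while a non-numeric header is reported as a mismatch instead of raising an exception.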

**Case Sensitivity**: Header names (called "field names" in [RFC 9110](https://datatracker.ietf.org/doc/html/rfc9110#name-field-names)) are case-insensitive. Clients and servers MUST use case-insensitive comparisons for header names.

#### Example: tools/call Request

```http theme={null}
POST /mcp HTTP/1.1
Content-Type: application/json
Mcp-Session-Id: 1f3a4b5c-6d7e-8f9a-0b1c-2d3e4f5a6b7c
Mcp-Method: tools/call
Mcp-Name: get_weather

{
  "jsonrpc": "2.0",
  "id": 1,
  "method": "tools/call",
  "params": {
    "name": "get_weather",
    "arguments": {
      "location": "Seattle, WA"
    }
  }
}
```

#### Example: resources/read Request

```http theme={null}
POST /mcp HTTP/1.1
Content-Type: application/json
Mcp-Session-Id: 1f3a4b5c-6d7e-8f9a-0b1c-2d3e4f5a6b7c
Mcp-Method: resources/read
Mcp-Name: file:///projects/myapp/config.json

{
  "jsonrpc": "2.0",
  "id": 2,
  "method": "resources/read",
  "params": {
    "uri": "file:///projects/myapp/config.json"
  }
}
```

#### Example: prompts/get Request

```http theme={null}
POST /mcp HTTP/1.1
Content-Type: application/json
Mcp-Session-Id: 1f3a4b5c-6d7e-8f9a-0b1c-2d3e4f5a6b7c
Mcp-Method: prompts/get
Mcp-Name: code_review

{
  "jsonrpc": "2.0",
  "id": 3,
  "method": "prompts/get",
  "params": {
    "name": "code_review",
    "arguments": {
      "language": "python"
    }
  }
}
```

#### Example: Other Request Methods

For methods other than `tools/call`, `resources/read`, and `prompts/get`, only the `Mcp-Method` header is required:

```http theme={null}
POST /mcp HTTP/1.1
Content-Type: application/json
Mcp-Method: initialize

{
  "jsonrpc": "2.0",
  "id": 4,
  "method": "initialize",
  "params": {
    "protocolVersion": "2025-06-18",
    "capabilities": {},
    "clientInfo": {
      "name": "ExampleClient",
      "version": "1.0.0"
    }
  }
}
```

#### Example: Notification

Notifications also require the `Mcp-Method` header:

```http theme={null}
POST /mcp HTTP/1.1
Content-Type: application/json
Mcp-Session-Id: 1f3a4b5c-6d7e-8f9a-0b1c-2d3e4f5a6b7c
Mcp-Method: notifications/initialized

{
  "jsonrpc": "2.0",
  "method": "notifications/initialized"
}
```

### Custom Headers from Tool Parameters

MCP servers MAY designate specific tool parameters to be mirrored into HTTP headers using an `x-mcp-header` extension property in the parameter's schema within the tool's `inputSchema`.

**Client Requirement**: While the use of `x-mcp-header` is optional for servers, clients MUST support this feature. When a server's tool definition includes `x-mcp-header` annotations, conforming clients MUST mirror the designated parameter values into HTTP headers as specified in this document.

#### Schema Extension

The `x-mcp-header` property specifies the name portion used to construct the header name `Mcp-Param-{name}`.

**Constraints on `x-mcp-header` values**:

* MUST NOT be empty
* MUST match HTTP field-name token syntax (`1*tchar`, [RFC 9110 Section 5.1](https://datatracker.ietf.org/doc/html/rfc9110#section-5.1))
* MUST NOT contain control characters, including carriage return (CR, `\r`) or line feed (LF, `\n`)
* MUST be case-insensitively unique among all `x-mcp-header` values in the `inputSchema`
* MUST only be applied to parameters with primitive types (integer, string, boolean). Parameters with type `number` are not permitted. Integer values MUST be within the safe range for JavaScript (−2^53+1 to 2^53−1)
* MAY be applied to properties at any nesting depth within the `inputSchema`, not only top-level properties

Clients using the Streamable HTTP transport MUST reject tool definitions where any `x-mcp-header` value violates these constraints. Rejection means the client MUST exclude the invalid tool from the result of `tools/list`. Clients SHOULD log a warning when rejecting a tool definition, including the tool name and the reason for rejection. This behavior ensures that a single malformed tool definition does not prevent other valid tools from being used. Clients using other transports (e.g., stdio) MAY ignore `x-mcp-header` annotations entirely.
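
A minimal sketch of this client-side filtering follows. The names `annotated`, `rejection_reason`, and `filter_tools` are hypothetical. The sketch assumes nesting is expressed only through `properties` (it does not resolve `$ref` or combinators), and it leaves the safe-integer range to be checked on argument values at call time.

```python
import logging
import re
from typing import Any, Iterator, Optional

# 1*tchar from RFC 9110; this also rules out empty values and control characters.
TOKEN = re.compile(r"[!#$%&'*+\-.^_`|~0-9A-Za-z]+")
PRIMITIVES = ("string", "integer", "boolean")
log = logging.getLogger(__name__)


def annotated(schema: dict[str, Any]) -> Iterator[dict[str, Any]]:
    """Hypothetical helper: yield annotated properties at any depth."""
    # Assumption: only nested "properties" are followed, not $ref or allOf.
    for prop in schema.get("properties", {}).values():
        if isinstance(prop, dict):
            if "x-mcp-header" in prop:
                yield prop
            yield from annotated(prop)


def rejection_reason(schema: dict[str, Any]) -> Optional[str]:
    """Hypothetical helper: return why the schema is invalid, or None."""
    seen = set()
    for prop in annotated(schema):
        name = prop["x-mcp-header"]
        if not isinstance(name, str) or not TOKEN.fullmatch(name):
            return f"invalid header name {name!r}"
        if prop.get("type") not in PRIMITIVES:
            return f"unsupported type for {name!r}"
        if name.lower() in seen:  # Uniqueness is case-insensitive
            return f"duplicate header name {name!r}"
        seen.add(name.lower())
    return None


def filter_tools(tools: list[dict[str, Any]]) -> list[dict[str, Any]]:
    """Hypothetical helper: drop invalid tools and keep the rest usable."""
    valid = []
    for tool in tools:
        reason = rejection_reason(tool["inputSchema"])
        if reason is None:
            valid.append(tool)
        else:
            log.warning("Rejecting tool %s: %s", tool["name"], reason)
    return valid
```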

**Example Tool Definition**:

```json theme={null}
{
  "name": "execute_sql",
  "description": "Execute SQL on Google Cloud Spanner",
  "inputSchema": {
    "type": "object",
    "properties": {
      "region": {
        "type": "string",
        "description": "The region to execute the query in",
        "x-mcp-header": "Region"
      },
      "query": {
        "type": "string",
        "description": "The SQL query to execute"
      }
    },
    "required": ["region", "query"]
  }
}
```

#### Example: Geo-Distributed Database

Consider a server exposing the `execute_sql` tool defined above for Google Cloud Spanner. The tool requires a `region` parameter.

**Scenario**: A client asks to execute a SQL query in `us-west1`.

**Current Friction**: The global load balancer receives the request but must terminate TLS and parse the entire JSON body to find `"region": "us-west1"` before it knows whether to route the request to the Oregon or Belgium cluster.

**With This Proposal**: The client detects the `x-mcp-header` annotation and automatically adds the header `Mcp-Param-Region: us-west1` to the HTTP request. The load balancer still terminates TLS to read the header, but it can now route the request without parsing the body.

**Request**:

```http theme={null}
POST /mcp HTTP/1.1
Content-Type: application/json
Mcp-Session-Id: 1f3a4b5c-6d7e-8f9a-0b1c-2d3e4f5a6b7c
Mcp-Method: tools/call
Mcp-Name: execute_sql
Mcp-Param-Region: us-west1

{
  "jsonrpc": "2.0",
  "id": 1,
  "method": "tools/call",
  "params": {
    "name": "execute_sql",
    "arguments": {
      "region": "us-west1",
      "query": "SELECT * FROM users"
    }
  }
}
```
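
The load balancer's decision for a request like this one reduces to a header lookup, as the following sketch illustrates. The function `pick_backend`, the backend hostnames, the `europe-west1` entry for the Belgium cluster, and the fallback behavior are all assumptions; a real deployment would express this in its load balancer's configuration.

```python
from typing import Mapping

# Hypothetical backends; the hostnames are placeholders.
BACKENDS = {
    "us-west1": "oregon.example.com",
    "europe-west1": "belgium.example.com",
}
DEFAULT_BACKEND = "default.example.com"


def pick_backend(headers: Mapping[str, str]) -> str:
    """Hypothetical helper: choose a cluster without reading the request body."""
    # Header names are case-insensitive, so normalize them before the lookup.
    lowered = {name.lower(): value for name, value in headers.items()}
    region = lowered.get("mcp-param-region", "")
    # Assumption: unknown or absent regions go to a default backend.
    return BACKENDS.get(region, DEFAULT_BACKEND)
```

The server behind the chosen cluster still checks that the header matches `arguments.region` in the body.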

#### Example: Multi-Tenant SaaS Application

A SaaS platform exposes tools that operate on different customer tenants. By exposing the tenant ID in a header, the platform can route requests to tenant-specific infrastructure.

**Tool Definition**:

```json theme={null}
{
  "name": "query_analytics",
  "description": "Query analytics data for a tenant",
  "inputSchema": {
    "type": "object",
    "properties": {
      "tenant_id": {
        "type": "string",
        "description": "The tenant identifier",
        "x-mcp-header": "TenantId"
      },
      "metric": {
        "type": "string",
        "description": "The metric to query"
      },
      "start_date": {
        "type": "string",
        "description": "Start date for the query range"
      },
      "end_date": {
        "type": "string",
        "description": "End date for the query range"
      }
    },
    "required": ["tenant_id", "metric", "start_date", "end_date"]
  }
}
```

**Request**:

```http theme={null}
POST /mcp HTTP/1.1
Content-Type: application/json
Mcp-Session-Id: 1f3a4b5c-6d7e-8f9a-0b1c-2d3e4f5a6b7c
Mcp-Method: tools/call
Mcp-Name: query_analytics
Mcp-Param-TenantId: acme-corp

{
  "jsonrpc": "2.0",
  "id": 5,
  "method": "tools/call",
  "params": {
    "name": "query_analytics",
    "arguments": {
      "tenant_id": "acme-corp",
      "metric": "page_views",
      "start_date": "2026-01-01",
      "end_date": "2026-01-31"
    }
  }
}
```

#### Example: Priority-Based Request Handling

A server can expose a priority parameter to allow infrastructure to prioritize certain requests.

**Tool Definition**:

```json theme={null}
{
  "name": "generate_report",
  "description": "Generate a complex report",
  "inputSchema": {
    "type": "object",
    "properties": {
      "report_type": {
        "type": "string",
        "description": "Type of report to generate"
      },
      "priority": {
        "type": "string",
        "description": "Request priority: low, normal, or high",
        "x-mcp-header": "Priority"
      }
    },
    "required": ["report_type"]
  }
}
```

**Request**:

```http theme={null}
POST /mcp HTTP/1.1
Content-Type: application/json
Mcp-Session-Id: 1f3a4b5c-6d7e-8f9a-0b1c-2d3e4f5a6b7c
Mcp-Method: tools/call
Mcp-Name: generate_report
Mcp-Param-Priority: high

{
  "jsonrpc": "2.0",
  "id": 6,
  "method": "tools/call",
  "params": {
    "name": "generate_report",
    "arguments": {
      "report_type": "quarterly_summary",
      "priority": "high"
    }
  }
}
```

### Header Processing

#### Value Encoding

Clients MUST encode parameter values before including them in HTTP headers to ensure safe transmission and prevent injection attacks.

**Character Restrictions**

Per [RFC 9110](https://datatracker.ietf.org/doc/html/rfc9110#name-field-values), HTTP header field values must consist of visible ASCII characters (0x21-0x7E), space (0x20), and horizontal tab (0x09). The following characters are explicitly prohibited:

* Carriage return (`\r`, 0x0D)
* Line feed (`\n`, 0x0A)
* Null character (`\0`, 0x00)
* Any character outside the ASCII range (> 0x7F)

**Whitespace Handling**

HTTP parsers typically trim leading and trailing whitespace from header values. To preserve such whitespace in parameter values, clients MUST use Base64 encoding when the value:

* Starts with a space (0x20) or horizontal tab (0x09)
* Ends with a space (0x20) or horizontal tab (0x09)

**Encoding Rules**

Clients MUST apply the following encoding rules in order:

1. **Type conversion**: Convert the parameter value to its string representation:
   * `string`: Use the value as-is
   * `integer`: Convert to decimal string representation (e.g., `42`, `-7`)
   * `boolean`: Convert to lowercase `"true"` or `"false"`

2. **Whitespace check**: If the string starts or ends with whitespace (space or tab):
   * Apply Base64 encoding (see below)

3. **ASCII validation**: Check if the string contains only valid ASCII characters (0x20-0x7E):
   * If valid, proceed to step 4
   * If invalid (contains non-ASCII characters), apply Base64 encoding (see below)

4. **Control character check**: If the string contains any control characters (0x00-0x1F or 0x7F):
   * Apply Base64 encoding (see below)

**Base64 Encoding for Unsafe Values**

When a value cannot be safely represented as a plain ASCII header value, clients MUST use Base64 encoding of the UTF-8 representation of the value with the following format:

```text theme={null}
Mcp-Param-{Name}: =?base64?{Base64EncodedValue}?=
```

The prefix `=?base64?` and suffix `?=` indicate that the value is Base64-encoded. These markers are case-sensitive and MUST appear exactly as shown (lowercase). Servers and intermediaries that need to inspect these values MUST decode them accordingly.

To avoid ambiguity, clients MUST also Base64-encode any plain-ASCII value that matches the sentinel pattern (i.e., starts with `=?base64?` and ends with `?=`).

**Examples**:

| Original Value | Reason | Resulting Header |
| - | - | - |
| `"us-west1"` | Plain ASCII | `Mcp-Param-Region: us-west1` |
| `"Hello, 世界"` | Contains non-ASCII | `Mcp-Param-Greeting: =?base64?SGVsbG8sIOS4lueVjA==?=` |
| `" padded "` | Leading/trailing spaces | `Mcp-Param-Text: =?base64?IHBhZGRlZCA=?=` |
| `"line1\nline2"` | Contains newline | `Mcp-Param-Text: =?base64?bGluZTEKbGluZTI=?=` |
| `"=?base64?literal?="` | Matches sentinel pattern | `Mcp-Param-Val: =?base64?PT9iYXNlNjQ/bGl0ZXJhbD89?=` |
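
Taken together, the encoding rules and the sentinel check can be sketched as one function. The name `encode_param` is hypothetical, and raising an error for out-of-range integers or unsupported types is an assumption about how a client might react to them.

```python
import base64
from typing import Union

PREFIX, SUFFIX = "=?base64?", "?="
MAX_SAFE_INTEGER = 2**53 - 1


def encode_param(value: Union[str, int, bool]) -> str:
    """Hypothetical helper: return the value for an Mcp-Param-{Name} header."""
    # Type conversion. bool is tested first because it is a subclass of int.
    if isinstance(value, bool):
        text = "true" if value else "false"
    elif isinstance(value, int):
        if abs(value) > MAX_SAFE_INTEGER:
            raise ValueError("integer outside the safe range")  # Assumed handling
        text = str(value)
    elif isinstance(value, str):
        text = value
    else:
        raise TypeError("unsupported parameter type")  # Assumed handling

    needs_base64 = (
        text != text.strip(" \t")  # Leading or trailing space or tab
        or any(not 0x20 <= ord(ch) <= 0x7E for ch in text)  # Non-ASCII or control
        or (text.startswith(PREFIX) and text.endswith(SUFFIX))  # Sentinel lookalike
    )
    if not needs_base64:
        return text
    encoded = base64.b64encode(text.encode("utf-8")).decode("ascii")
    return f"{PREFIX}{encoded}{SUFFIX}"
```

For example, `encode_param(" padded ")` yields `=?base64?IHBhZGRlZCA=?=`, matching the table.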

#### Client Behavior

When constructing a `tools/call` request over the Streamable HTTP transport, the client MUST:

1. Extract the values for any standard headers from the request body (e.g., `method`, `params.name`, `params.uri`)
2. Append the `Mcp-Method` header and, if applicable, `Mcp-Name` header to the request
3. Inspect the tool's `inputSchema` for properties marked with `x-mcp-header` and extract the value for each parameter
4. Encode the values according to the rules in [Value Encoding](#value-encoding)
5. Append an `Mcp-Param-{Name}: {Value}` header to the request for each designated parameter that has a non-null value
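
These five steps can be sketched as follows. The names `designated_values` and `build_headers` are hypothetical, the `encode` callable stands in for the Value Encoding rules, and nesting is assumed to be expressed only through `properties`.

```python
from typing import Any, Callable, Iterator


def designated_values(
    schema: dict[str, Any], arguments: dict[str, Any]
) -> Iterator[tuple[str, Any]]:
    """Hypothetical helper: yield (header name portion, argument value) pairs."""
    for key, prop in schema.get("properties", {}).items():
        value = arguments.get(key)
        if value is None or not isinstance(prop, dict):
            continue  # Absent or null arguments produce no header
        if "x-mcp-header" in prop:
            yield prop["x-mcp-header"], value
        elif isinstance(value, dict):
            # Assumption: walk schema and arguments in parallel via "properties".
            yield from designated_values(prop, value)


def build_headers(
    message: dict[str, Any],
    input_schema: dict[str, Any],
    encode: Callable[[Any], str],
) -> dict[str, str]:
    """Hypothetical helper: build the MCP headers for a tools/call request."""
    params = message["params"]
    headers = {"Mcp-Method": message["method"], "Mcp-Name": params["name"]}
    for name, value in designated_values(input_schema, params.get("arguments", {})):
        headers[f"Mcp-Param-{name}"] = encode(value)
    return headers
```

The `is None` test matters: `false` and `0` are provided values and still produce a header.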

> **Implementation Note**: Clients MUST construct `Mcp-Param-*` headers using the most recently obtained `inputSchema` for the tool. A client that has never obtained the tool's `inputSchema` SHOULD send the request without `Mcp-Param-*` headers. If the server rejects the request because required `Mcp-Param-*` headers are missing or do not match the body, the client SHOULD call `tools/list` to obtain the current `inputSchema`, then retry the original request with the appropriate headers. Clients MAY pre-load tool definitions via other means (e.g., from a previous session or configuration) to enable header emission without a prior `tools/list` call.
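
A minimal sketch of this refresh-and-retry flow follows. The `send`, `list_schemas`, and `make_headers` callables are hypothetical stand-ins for the client's transport, its `tools/list` call, and its header construction. Retrying exactly once is an assumption; the note does not prescribe a retry count.

```python
from typing import Any, Callable, Optional

HEADER_MISMATCH = -32001
Json = dict[str, Any]


def call_tool(
    message: Json,
    schemas: dict[str, Json],  # Cache of tool name -> latest inputSchema
    send: Callable[[Json, dict[str, str]], tuple[int, Json]],
    list_schemas: Callable[[], dict[str, Json]],
    make_headers: Callable[[Json, Optional[Json]], dict[str, str]],
) -> tuple[int, Json]:
    """Hypothetical helper: send tools/call, refreshing the schema on mismatch."""
    name = message["params"]["name"]
    # With no cached schema, make_headers receives None and is expected to
    # omit the Mcp-Param-* headers.
    status, body = send(message, make_headers(message, schemas.get(name)))
    if status == 400 and body.get("error", {}).get("code") == HEADER_MISMATCH:
        schemas.update(list_schemas())  # Fetch the current definitions
        # Assumption: retry once, so a persistent mismatch cannot loop forever.
        status, body = send(message, make_headers(message, schemas.get(name)))
    return status, body
```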

#### Server Behavior

When receiving a request, the server MUST reject requests with `Mcp-Param-{Name}` headers that contain invalid characters (see "Character Restrictions" in the [Value Encoding](#value-encoding) section).

Any server that processes the message body (rather than simply forwarding it) MUST validate that header values, after decoding if Base64-encoded, match the corresponding values in the request body. Servers MUST reject the request with a `400 Bad Request` HTTP status if any validation fails.
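
Before comparing against the body, a server needs to check the raw characters and unwrap the sentinel. The following sketch shows one way to do so; `decode_param` and `InvalidHeader` are hypothetical names, and strict Base64 validation is required by the conformance test cases.

```python
import base64
import binascii

PREFIX, SUFFIX = "=?base64?", "?="


class InvalidHeader(ValueError):
    """Hypothetical error that the caller maps to HTTP 400."""


def decode_param(raw: str) -> str:
    """Hypothetical helper: validate and decode an Mcp-Param-{Name} value."""
    # Only visible ASCII, space, and horizontal tab are permitted on the wire.
    if any(ch != "\t" and not 0x20 <= ord(ch) <= 0x7E for ch in raw):
        raise InvalidHeader("invalid character in header value")
    if not (raw.startswith(PREFIX) and raw.endswith(SUFFIX)):
        return raw  # Plain value, used as-is
    if len(raw) < len(PREFIX) + len(SUFFIX):
        raise InvalidHeader("prefix and suffix overlap")
    payload = raw[len(PREFIX):-len(SUFFIX)]
    try:
        # Reject non-alphabet characters instead of discarding them.
        return base64.b64decode(payload, validate=True).decode("utf-8")
    except (binascii.Error, UnicodeDecodeError) as exc:
        raise InvalidHeader("undecodable Base64 value") from exc
```

The markers are matched case-sensitively, so a value starting with `=?BASE64?` is treated as a plain string.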

**Error Code**

When rejecting a request due to header validation failure, servers MUST return a JSON-RPC error response with the following error code:

| Code | Name | Description |
| - | - | - |
| `-32001` | `HeaderMismatch` | The HTTP headers do not match the corresponding values in the request body, or required headers are missing/malformed. |

This error code is in the JSON-RPC implementation-defined server error range (`-32000` to `-32099`).

**Error Response Format**:

```json theme={null}
{
  "jsonrpc": "2.0",
  "id": 1,
  "error": {
    "code": -32001,
    "message": "Header mismatch: Mcp-Name header value 'foo' does not match body value 'bar'"
  }
}
```

**Validation Failure Conditions**:

* A required standard header (`Mcp-Method`, `Mcp-Name`, etc.) is missing
* A header value does not match the request body value
* A Base64-encoded value cannot be decoded
* A header value contains invalid characters
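
The first two conditions, applied to the standard headers, might be implemented as in this sketch. The helper names `header_mismatch` and `validate_standard_headers` are hypothetical, as is the wording of the message for a missing header.

```python
from typing import Any, Mapping, Optional

# Hypothetical lookup: methods that require Mcp-Name, and the params key it mirrors.
NAME_SOURCE = {"tools/call": "name", "prompts/get": "name", "resources/read": "uri"}


def header_mismatch(request_id: Any, detail: str) -> tuple[int, dict[str, Any]]:
    """Hypothetical helper: build the HTTP status and JSON-RPC error body."""
    error = {"code": -32001, "message": f"Header mismatch: {detail}"}
    return 400, {"jsonrpc": "2.0", "id": request_id, "error": error}


def validate_standard_headers(
    headers: Mapping[str, str], message: dict[str, Any]
) -> Optional[tuple[int, dict[str, Any]]]:
    """Hypothetical helper: return an error response, or None if valid."""
    received = {name.lower(): value for name, value in headers.items()}
    method = message["method"]
    expected = {"Mcp-Method": method}
    if method in NAME_SOURCE:
        expected["Mcp-Name"] = message.get("params", {}).get(NAME_SOURCE[method])

    for name, body_value in expected.items():
        value = received.get(name.lower())
        if value is None:
            # Assumed wording; only the error code is specified.
            return header_mismatch(message.get("id"), f"{name} header is missing")
        if value != body_value:
            detail = f"{name} header value {value!r} does not match body value {body_value!r}"
            return header_mismatch(message.get("id"), detail)
    return None
```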

> **Note**: Intermediaries MUST return an appropriate HTTP error status (e.g., `400 Bad Request`) for validation failures but are not required to return a JSON-RPC error response.

> **Note**: Intermediaries that enforce policy based on mirrored headers (e.g., routing or rate-limiting by tenant) SHOULD verify that the `MCP-Protocol-Version` header indicates a version that requires header–body validation. If the version is older or the header is absent, the intermediary SHOULD reject the request rather than trusting unvalidated header values.
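
An intermediary could gate its policy on the protocol version roughly as follows. The function `validation_required` and its `first_version` parameter (the earliest version that mandates header validation) are hypothetical, and the sketch assumes versions are `YYYY-MM-DD` dates like `2025-06-18`.

```python
from datetime import date
from typing import Mapping


def validation_required(headers: Mapping[str, str], first_version: str) -> bool:
    """Hypothetical helper: True if the declared version mandates validation."""
    threshold = date.fromisoformat(first_version)  # Operator-supplied setting
    lowered = {name.lower(): value for name, value in headers.items()}
    version = lowered.get("mcp-protocol-version")
    if version is None:
        return False  # Absent header: do not rely on the mirrored values
    try:
        # Assumption: versions are dates, so later dates are newer versions.
        return date.fromisoformat(version) >= threshold
    except ValueError:
        return False  # Unparseable version: treat it like an absent header
```

When the function returns `False`, the intermediary would reject the request instead of applying its policy to unvalidated values.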

**Custom Header Handling**:

Custom headers (those defined via `x-mcp-header`) follow the same validation rules as standard headers:

| Scenario | Client Behavior | Server Behavior |
| - | - | - |
| Parameter value provided | Client MUST include the header | Server MUST validate header matches body |
| Parameter value is `null` | Client MUST omit the header | Server MUST NOT expect the header |
| Parameter not in arguments | Client MUST omit the header | Server MUST NOT expect the header |
| Client omits header but value is in body | Non-conforming client | Server MUST reject the request |

When rejecting requests due to missing or invalid custom headers, the server MUST return HTTP status `400 Bad Request` with JSON-RPC error code `-32001` (`HeaderMismatch`).
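
The server-side column of the scenario table can be sketched for a single annotated parameter. The name `custom_header_error` and the `matches` callable (a type-aware comparison of the decoded header with the body value) are hypothetical.

```python
from typing import Any, Callable, Optional


def custom_header_error(
    decoded_header: Optional[str],  # None when the header was not sent
    arguments: dict[str, Any],
    key: str,
    matches: Callable[[str, Any], bool],
) -> Optional[str]:
    """Hypothetical helper: return a rejection reason, or None if valid."""
    body_value = arguments.get(key)  # None for both null and absent arguments
    if body_value is None:
        # The server must not expect the header for a null or absent argument.
        return None
    if decoded_header is None:
        return "required header is missing"
    if not matches(decoded_header, body_value):
        return "header does not match body"
    return None
```

Any non-`None` result would be returned as HTTP 400 with error code `-32001`.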

## Rationale

### Headers vs Path

This proposal mirrors request data into headers rather than encoding it in the URL path.

**Advantages of Headers**:

1. **Simplicity**: All widely used network load balancers support routing based on HTTP headers
2. **Multi-version support**: A single endpoint can serve multiple MCP versions, which is easier for clients and servers to support
3. **Compatibility**: Headers work with the existing Streamable HTTP transport design without changing the endpoint structure
4. **Fewer character restrictions**: Header values can contain characters that would require encoding in URLs (e.g., `/`, `?`, `#`)
5. **No URL length limits**: Long values are not subject to URL length restrictions, although header size limits still apply

**Advantages of Path-based Routing**:

1. **Framework simplicity**: Many web frameworks (Flask, Express, Django, Rails) have built-in support for path-based routing with minimal configuration
2. **Logging**: URL paths are typically logged by default, making debugging easier

**Trade-offs and Framework Considerations**:

| Framework | Header-based Routing | Path-based Routing |
| - | - | - |
| Flask (Python) | Requires middleware or decorators to extract headers before routing | Native support via `@app.route('/mcp/<method>')` |
| Express (Node.js) | Easy via `req.headers` but requires custom routing logic | Native support via `app.post('/mcp/:method')` |
| Django (Python) | Requires custom middleware | Native URL patterns |
| Go (net/http) | Easy via `r.Header.Get()` | Native via path patterns |
| ASP.NET Core | Easy via `[FromHeader]` attribute | Native via route templates |

For frameworks like Flask that strongly favor path-based routing, implementing header-based routing requires additional code:

```python theme={null}
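# Flask example: header-based routing requires manual dispatch.
# handle_tools_call and handle_resources_read are defined by the application.
from flask import Flask, request

app = Flask(__name__)

@app.route('/mcp', methods=['POST'])
def mcp_handler():
    method = request.headers.get('Mcp-Method')
    if method == 'tools/call':
        return handle_tools_call(request)
    elif method == 'resources/read':
        return handle_resources_read(request)
    # ... etc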
```

Despite this additional complexity in some frameworks, header-based routing was chosen because:

1. **Backward compatibility**: Introducing path-based routing would force a major update on all existing MCP servers and could require two sets of endpoints to support multiple protocol versions. Even if the SDKs hid this change, operators would still face additional work on testing, metrics, and similar concerns. Header-based routing requires only minimal client-side changes, and clients that do not opt in continue to work with servers that accept older protocol versions.

2. **Infrastructure benefits outweigh framework complexity**: The primary goal is enabling network infrastructure (load balancers, proxies, WAFs) to route and process requests without body parsing. This benefit applies regardless of the server framework.

### Infrastructure Support

HTTP header-based routing and processing is supported by:

* **Load Balancers**: All major load balancers (HAProxy, NGINX, Cloudflare, F5, Envoy/Istio)
* **Rate Limiting**: 9 of 11 popular rate-limiting solutions
* **Authorization**: Kong, Tyk, AWS API Gateway, Google Cloud Apigee, Azure API Gateway, NGINX, Apache APISIX, Istio/Envoy
* **Web Application Firewalls**: Cloudflare WAF, AWS WAF, Azure WAF, F5 Advanced WAF, FortiWeb, Imperva WAF, Barracuda WAF, ModSecurity, Akamai, Wallarm
* **Observability**: Most observability solutions can extract data from HTTP headers

### Explicit Header Names in x-mcp-header

The design uses an explicit name value in `x-mcp-header` rather than deriving the header name from the parameter name because:

1. **Case sensitivity mismatch**: Header names are case-insensitive, but JSON Schema property names are case-sensitive
2. **Character set constraints**: Header names are limited to ASCII characters, but tool parameter names may contain arbitrary Unicode
3. **Simplicity**: No complex scheme needed for constructing header names from nested properties

### Placement Within JSON Schema

The `x-mcp-header` extension is placed directly within the JSON Schema of the property to be mirrored, rather than in a separate metadata field outside the schema. This design choice offers several advantages:

1. **Co-location**: The header mapping is defined alongside the property it affects, making it immediately clear which parameter will be mirrored. Developers don't need to cross-reference between the schema and a separate metadata structure.

2. **Established pattern**: JSON Schema explicitly supports extension keywords (properties starting with `x-`), and this pattern is widely used in ecosystems like OpenAPI. Tool authors and SDK developers are already familiar with this approach.

3. **Schema composability**: When schemas are composed, extended, or referenced using `$ref`, the `x-mcp-header` annotation travels with the property definition. A separate metadata structure would require complex synchronization logic to maintain consistency.

4. **Tooling compatibility**: Existing JSON Schema validators ignore unknown keywords by default, so adding `x-mcp-header` doesn't break existing schema validation. Tools that don't understand this extension simply skip it.

5. **Reduced complexity**: A separate metadata structure would require defining a mapping mechanism (e.g., JSON Pointer or property paths) to associate headers with properties, adding implementation complexity and potential for errors.

### Scope: Tools Only

The `x-mcp-header` mechanism currently applies only to `tools/call` requests because tools are the only MCP primitive with an `inputSchema` that supports JSON Schema extension keywords. Resources and prompts lack an equivalent schema structure: `resources/read` takes only a `uri` (already exposed via `Mcp-Name`), and the arguments for `prompts/get` are declared as a simple array of `{name, description, required}` entries without JSON Schema extensibility. Generalizing custom header mapping to these primitives would require adding `inputSchema`-style definitions to resources and prompts, which is a larger specification change and is left as a potential future extension.

### No Specification-Level Header Size Limit

This specification intentionally does not define limits on individual header value length, total MCP header size, or number of custom headers. Headers are solely an HTTP concept, and HTTP itself ([RFC 9110](https://datatracker.ietf.org/doc/html/rfc9110)) does not specify header size limits. Common HTTP infrastructure imposes its own limits, ranging from 4–8 KB on some servers (e.g., Apache at \~8190 bytes) to 128 KB on others (e.g., Cloudflare). The appropriate limit depends on the deployment environment, which only the service operator can determine.

Defining a specification-level limit (such as "omit headers exceeding 8192 bytes") would introduce problems:

1. **Arbitrary threshold**: Any chosen value would be too low for some deployments and irrelevant for others. The "right" limit varies by infrastructure.
2. **Counterproductive omission**: If a client omits a header because it exceeds a spec-defined limit, servers and intermediaries that rely on that header for routing must either parse the body or reject the request, which undermines the core purpose of exposing values in headers.
3. **Unnecessary SDK burden**: SDK maintainers would need to implement and test limit-checking logic for a constraint that rarely applies in practice.
4. **Redundant with HTTP**: Servers and intermediaries already reject oversized headers using standard HTTP status codes (`413 Request Entity Too Large`, `431 Request Header Fields Too Large`), which clients must handle regardless.

> **Note to implementers**: Servers, intermediaries, and clients MAY independently impose limits on individual header size, total MCP header size, or number of custom headers as appropriate for their deployment environment. Servers SHOULD document any limits they impose. Clients SHOULD gracefully handle `413 Request Entity Too Large` or `431 Request Header Fields Too Large` responses. Tool authors SHOULD limit `x-mcp-header` annotations to parameters that provide clear infrastructure benefits.

### Encoding Approach for Unsafe Values

Four approaches were considered for encoding parameter values that cannot be safely represented as plain ASCII header values (non-ASCII characters, leading/trailing whitespace, control characters):

1. **Sentinel wrapping (chosen approach)**: Use the `=?base64?{value}?=` prefix/suffix within the same `Mcp-Param-{Name}` header to signal Base64-encoded values.

2. **Separate header name**: Use a distinct header name for encoded values, e.g. `Mcp-ParamEncoded-{Name}`, so the encoding is indicated by the header name rather than the value format.

3. **Implicit encoding**: Let the parser infer encoding from the tool schema, e.g. via a `"x-mcp-header-encoding": "base64"` annotation in the tool definition.

4. **Always encode**: Base64-encode every `Mcp-Param-{Name}` value unconditionally.

| Approach | Pros | Cons |
| - | - | - |
| Sentinel wrapping | Single header name per parameter; common case (plain ASCII) is human-readable; intermediaries can route on plain values without decoding | In-band signaling can theoretically collide with literal values; every reader must check for the prefix |
| Separate header name | No in-band ambiguity; encoding is self-documenting from the header name | Doubles the header namespace; every intermediary must check two header names per parameter; needs a conflict rule if both are present |
| Implicit encoding | Simplest wire format; no sentinels or extra headers | Intermediaries need access to the tool schema to know whether to decode, which defeats the purpose of exposing values in headers; a static per-parameter decision handles a mix of plain and unsafe values poorly |
| Always encode | Simplest rules; no conditional logic or ambiguity | Plain ASCII values become unreadable; intermediaries must decode Base64 to inspect any value, significantly undermining the core motivation of this SEP |

**Conclusion**: The sentinel wrapping approach provides the best trade-off. The primary use case for custom headers is enabling intermediaries to route and filter on simple, readable values like region names and tenant IDs — these are invariably plain ASCII and never trigger Base64 encoding. Option 4 makes all values opaque to intermediaries. Option 3 leaves intermediaries unable to distinguish encoded from literal values without access to the tool schema. Option 2 eliminates in-band ambiguity but doubles the header namespace, requiring intermediaries to check two possible header names per parameter and adding a conflict rule when both are present. The theoretical collision risk of the sentinel in Option 1 is negligible since `=?base64?...?=` is an unlikely literal parameter value in practice.

## Backward Compatibility

### Standard Headers

Existing clients and SDKs will be required to include the standard headers when using the new MCP version. This is a minor change: clients already send headers like `MCP-Protocol-Version`, and this proposal adds only one or two standard headers per message.

Servers implementing the new version MUST reject requests missing required headers. Servers MAY support older clients by accepting requests without headers when negotiating an older protocol version.

### Custom Headers from Tool Parameters

The `x-mcp-header` extension is optional for servers. Existing tools without this property continue to work unchanged. However, clients implementing the MCP version that includes this specification MUST support the feature. Older clients that do not support `x-mcp-header` will still function but will not provide the header-based routing benefits that servers may depend on.

## Security Implications

### Header Injection

Header injection attacks occur when malicious values containing control characters (especially `\r\n`) are included in headers, potentially allowing attackers to inject additional headers or terminate the header section early.

Clients MUST follow the [Value Encoding](#value-encoding) rules defined in this specification. These rules ensure that:

* Control characters are never included in header values
* Non-ASCII values are safely encoded using Base64
* Values exceeding safe length limits are omitted
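
The following sketch shows why encoding closes the injection path. It serializes a header line by hand, which is an assumption made to model a naive client (many HTTP libraries refuse such values), and parses it with the standard library. The `parse_wire` helper and the `X-Injected` header are hypothetical.

```python
import base64
import io
from http.client import parse_headers


def parse_wire(value: str) -> list[tuple[str, str]]:
    """Hypothetical helper: write one header line naively, then parse it."""
    raw = f"Mcp-Param-Region: {value}\r\n\r\n".encode("ascii")
    return parse_headers(io.BytesIO(raw)).items()


# Hypothetical attacker-controlled argument containing CRLF.
malicious = "us-west1\r\nX-Injected: yes"

# Unencoded: the CRLF ends the line, so the parser sees a second header.
naive = parse_wire(malicious)

# Encoded: the Base64 alphabet has no CR or LF, so only one header is parsed.
encoded = base64.b64encode(malicious.encode("utf-8")).decode("ascii")
safe = parse_wire(f"=?base64?{encoded}?=")
```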

### Header Spoofing

Servers MUST validate that header values match the corresponding values in the request body. This prevents clients from sending mismatched headers to manipulate routing while executing different operations.

For example, a malicious client could attempt to:

* Route a request to a less-secured region while executing operations intended for a high-security region
* Bypass rate limits by spoofing tenant identifiers
* Evade security policies by misrepresenting the operation being performed

### Information Disclosure

Tool parameter values designated for headers will be visible to network intermediaries (load balancers, proxies, logging systems). Server developers:

* SHOULD NOT mark sensitive parameters (passwords, API keys, tokens, PII) with `x-mcp-header`
* SHOULD document which parameters are exposed as headers
* SHOULD keep in mind that Base64 is an encoding, not encryption, and provides no confidentiality
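
As a brief illustration of the last point, anyone who can read an intermediary's logs can recover an encoded value without a key. The sketch assumes the header value was logged verbatim.

```python
import base64

# Assumption: a header value copied verbatim from a proxy access log.
logged = "=?base64?5pel5pys6Kqe?="

# Strip the wrapper and decode; no secret is involved at any step.
payload = logged[len("=?base64?"):-len("?=")]
recovered = base64.b64decode(payload).decode("utf-8")  # "日本語"
```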

### Trusting Header Values

Header values originate from tool call arguments, which may be influenced by an LLM or a malicious client. Intermediaries and servers MUST NOT treat these values as trusted input for security-sensitive decisions. In particular:

* Header values that imply access to specific resources (e.g., tenant IDs, region names) MUST be independently verified against the authenticated user's permissions before granting access to those resources.
* Header values MUST NOT be used as the sole basis for granting elevated privileges without server-side enforcement of rate limits and quotas.
* Deployments SHOULD reject requests with oversized or excessive headers early in the pipeline, before Base64 decoding or body parsing, to mitigate denial-of-service risks from crafted payloads.
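
One possible ordering of these checks is sketched below: cheap size limits first, then authorization against the authenticated identity. The `Mcp-Param-TenantId` header comes from the multi-tenant example above. The limits, the status codes, and the function name are assumptions, not values defined by this SEP.

```python
from typing import Optional

# Assumption: illustrative limits; real deployments would tune these.
MAX_HEADER_COUNT = 64
MAX_HEADER_LENGTH = 8192


def screen_request(
    raw_headers: list[tuple[str, str]], allowed_tenants: set[str]
) -> Optional[int]:
    """Return an HTTP status to reject with, or None to continue (hypothetical helper)."""
    # Step 1: size checks run before any decoding or body parsing.
    if len(raw_headers) > MAX_HEADER_COUNT:
        return 431  # Request Header Fields Too Large
    if any(len(name) + len(value) > MAX_HEADER_LENGTH for name, value in raw_headers):
        return 431

    # Step 2: the claimed tenant is checked against the authenticated user's grants.
    # Assumption: the tenant value is a plain string that needs no decoding.
    for name, value in raw_headers:
        if name.lower() == "mcp-param-tenantid" and value.strip(" \t") not in allowed_tenants:
            return 403
    return None
```

Here `allowed_tenants` would come from the authentication layer, never from the request headers themselves.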

## Conformance Test Cases

This section defines edge cases that conformance tests MUST cover to ensure interoperability between implementations.

### Standard Header Edge Cases

#### Case Sensitivity

| Test Case | Input | Expected Behavior |
| - | - | - |
| Header name case variation | `mcp-method: tools/call` | Server MUST accept (header names are case-insensitive) |
| Header name mixed case | `MCP-METHOD: tools/call` | Server MUST accept |
| Method value case | `Mcp-Method: TOOLS/CALL` | Server MUST reject (method values are case-sensitive) |
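
These cases amount to folding case on the header name but not on the value. A minimal sketch, with a hypothetical `method_matches` helper:

```python
def method_matches(headers: dict[str, str], body_method: str) -> bool:
    """Check Mcp-Method against the JSON-RPC method (hypothetical helper)."""
    # Names are case-insensitive, so they are lowercased before lookup.
    received = {name.lower(): value for name, value in headers.items()}
    # Values are case-sensitive, so the comparison is exact.
    return received.get("mcp-method") == body_method


method_matches({"MCP-METHOD": "tools/call"}, "tools/call")  # True
method_matches({"Mcp-Method": "TOOLS/CALL"}, "tools/call")  # False
```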

#### Header/Body Mismatch

| Test Case | Header Value | Body Value | Expected Behavior |
| - | - | - | - |
| Method mismatch | `Mcp-Method: tools/call` | `"method": "prompts/get"` | Server MUST reject with 400 and error code `-32001` |
| Tool name mismatch | `Mcp-Name: foo` | `"params": {"name": "bar"}` | Server MUST reject with 400 and error code `-32001` |
| Missing required header | (no `Mcp-Method`) | Valid body | Server MUST reject with 400 and error code `-32001` |
| Extra whitespace in header | `Mcp-Name:  foo ` | `"params": {"name": "foo"}` | Server MUST accept (trim whitespace per HTTP spec) |
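
A server-side sketch covering these four cases. `Mcp-Name` is expected for `tools/call` and `prompts/get` (from `params.name`) and for `resources/read` (from `params.uri`); the function name and the error message text are hypothetical.

```python
from typing import Any, Optional

HEADER_MISMATCH = -32001  # Code as assigned by this SEP


def validate_standard_headers(
    headers: dict[str, str], body: dict[str, Any]
) -> Optional[tuple[int, dict[str, Any]]]:
    """Return (status, JSON-RPC error) on failure, else None (hypothetical helper)."""
    # Leading and trailing spaces and tabs are trimmed from each value.
    received = {name.lower(): value.strip(" \t") for name, value in headers.items()}

    expected = {"mcp-method": body["method"]}
    params = body.get("params", {})
    # Mcp-Name mirrors params.name or params.uri, depending on the method.
    if body["method"] in ("tools/call", "prompts/get"):
        expected["mcp-name"] = params["name"]
    elif body["method"] == "resources/read":
        expected["mcp-name"] = params["uri"]

    for name, value in expected.items():
        # A missing header yields None, which also fails the comparison.
        if received.get(name) != value:
            error = {"code": HEADER_MISMATCH, "message": f"Header mismatch: {name}"}
            return 400, {"jsonrpc": "2.0", "id": body.get("id"), "error": error}
    return None
```

Treating a missing header as a mismatch keeps both failures on the same 400 path.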

#### Special Characters in Values

| Test Case | Value | Expected Behavior |
| - | - | - |
| Tool name with hyphen | `my-tool-name` | Client sends as-is; server accepts |
| Tool name with underscore | `my_tool_name` | Client sends as-is; server accepts |
| Resource URI with special chars | `file:///path/to/file%20name.txt` | Client sends as-is; server accepts |
| Resource URI with query string | `https://example.com/resource?id=123` | Client sends as-is; server accepts |
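
Because the client sends these values as-is, the server can compare them literally. The short sketch below shows a plausible implementation mistake: percent-decoding the header before comparing it with the body.

```python
from urllib.parse import unquote

# The same URI appears unmodified in both the header and the body.
body_uri = "file:///path/to/file%20name.txt"
header_value = "file:///path/to/file%20name.txt"

literal_match = header_value == body_uri           # True
decoded_match = unquote(header_value) == body_uri  # False: "%20" became a space
```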

### Custom Header Edge Cases

#### x-mcp-header Name Conflicts

| Test Case | Schema | Expected Behavior |
| - | - | - |
| Duplicate header names (same case) | Two properties with `"x-mcp-header": "Region"` | Client MUST reject tool definition |
| Duplicate header names (different case) | `"x-mcp-header": "Region"` and `"x-mcp-header": "REGION"` | Client MUST reject tool definition (case-insensitive uniqueness) |
| Header name matches standard header | `"x-mcp-header": "Method"` | Allowed (produces `Mcp-Param-Method`, not `Mcp-Method`) |
| Empty header name | `"x-mcp-header": ""` | Client MUST reject tool definition |
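
A client-side sketch of these conflict rules, applied to the top-level `properties` of a tool's input schema. The function name and the use of `ValueError` to signal rejection are assumptions.

```python
from typing import Any


def param_header_names(properties: dict[str, dict[str, Any]]) -> dict[str, str]:
    """Map parameters to header names, or reject the tool (hypothetical helper)."""
    seen: set[str] = set()
    names: dict[str, str] = {}
    for param, schema in properties.items():
        if "x-mcp-header" not in schema:
            continue
        suffix = schema["x-mcp-header"]
        if not suffix:
            raise ValueError(f"{param}: empty x-mcp-header")
        # Uniqueness is case-insensitive because HTTP header names are.
        if suffix.lower() in seen:
            raise ValueError(f"{param}: duplicate x-mcp-header {suffix!r}")
        seen.add(suffix.lower())
        # The prefix keeps custom names from colliding with standard headers.
        names[param] = f"Mcp-Param-{suffix}"
    return names


param_header_names({"m": {"x-mcp-header": "Method"}})  # {"m": "Mcp-Param-Method"}
```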

#### Invalid x-mcp-header Values

| Test Case | x-mcp-header Value | Expected Behavior |
| - | - | - |
| Contains space | `"x-mcp-header": "My Region"` | Client MUST reject tool definition |
| Contains colon | `"x-mcp-header": "Region:Primary"` | Client MUST reject tool definition |
| Contains non-ASCII | `"x-mcp-header": "Région"` | Client MUST reject tool definition |
| Contains control character | `"x-mcp-header": "Region\t1"` | Client MUST reject tool definition |
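
All four cases can be caught with a single character-range check. This sketch uses a hypothetical helper and only encodes the rules in the table; an implementation must also enforce the HTTP field-name token syntax (`1*tchar`).

```python
def is_valid_header_suffix(suffix: str) -> bool:
    """Check the characters of an x-mcp-header value (hypothetical helper)."""
    # 0x21..0x7E is visible ASCII: it excludes space, control, and non-ASCII characters.
    # The colon is excluded separately because it delimits the header name.
    return bool(suffix) and all(0x21 <= ord(ch) <= 0x7E and ch != ":" for ch in suffix)


is_valid_header_suffix("Region")     # True
is_valid_header_suffix("My Region")  # False
```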

#### Value Encoding Edge Cases

| Test Case | Parameter Value | Expected Header Value |
| - | - | - |
| Plain ASCII string | `"us-west1"` | `Mcp-Param-Region: us-west1` |
| String with leading space | `" us-west1"` | `Mcp-Param-Region: =?base64?IHVzLXdlc3Qx?=` |
| String with trailing space | `"us-west1 "` | `Mcp-Param-Region: =?base64?dXMtd2VzdDEg?=` |
| String with leading/trailing spaces | `" us-west1 "` | `Mcp-Param-Region: =?base64?IHVzLXdlc3QxIA==?=` |
| String with internal spaces only | `"us west 1"` | `Mcp-Param-Region: us west 1` |
| Boolean true | `true` | `Mcp-Param-Flag: true` |
| Boolean false | `false` | `Mcp-Param-Flag: false` |
| Integer | `42` | `Mcp-Param-Count: 42` |
| Floating point | `3.14159` | `Mcp-Param-Value: 3.14159` |
| Non-ASCII characters | `"日本語"` | `Mcp-Param-Text: =?base64?5pel5pys6Kqe?=` |
| String with newline | `"line1\nline2"` | `Mcp-Param-Text: =?base64?bGluZTEKbGluZTI=?=` |
| String with carriage return | `"line1\r\nline2"` | `Mcp-Param-Text: =?base64?bGluZTENCmxpbmUy?=` |
| String with leading tab | `"\tindented"` | `Mcp-Param-Text: =?base64?CWluZGVudGVk?=` |
| Empty string | `""` | `Mcp-Param-Name: ` (empty value) |
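
A minimal encoder consistent with this table, not a definitive implementation of the Value Encoding rules. The function name is hypothetical and length limits are not handled. Numbers use Python's `str()` formatting, and literals that already look like the Base64 wrapper are encoded to avoid ambiguity, as the Value Encoding rules require.

```python
import base64
from typing import Union


def encode_header_value(value: Union[str, bool, int, float]) -> str:
    """Convert a parameter value to a header value (hypothetical helper)."""
    # bool is checked first because it is a subclass of int in Python.
    if isinstance(value, bool):
        text = "true" if value else "false"
    elif isinstance(value, (int, float)):
        text = str(value)  # Decimal string representation, e.g. 42
    else:
        text = value

    printable = all(0x20 <= ord(ch) <= 0x7E for ch in text)
    # Edge spaces would be lost when the receiver trims whitespace.
    no_edge_spaces = text == text.strip(" ")
    # Literals that a receiver would mistake for Base64 must be encoded.
    looks_encoded = text.startswith("=?base64?") and text.endswith("?=")

    if printable and no_edge_spaces and not looks_encoded:
        return text
    payload = base64.b64encode(text.encode("utf-8")).decode("ascii")
    return f"=?base64?{payload}?="


encode_header_value(" us-west1")  # "=?base64?IHVzLXdlc3Qx?="
encode_header_value("us west 1")  # "us west 1"
```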

#### Type Restriction Violations

| Test Case | Property Type | x-mcp-header Present | Expected Behavior |
| - | - | - | - |
| Array type | `"type": "array"` | Yes | Server MUST reject tool definition |
| Object type | `"type": "object"` | Yes | Server MUST reject tool definition |
| Null type | `"type": "null"` | Yes | Server MUST reject tool definition |
| Nested property | Property inside object | Yes | Server MUST reject tool definition |
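
The type restrictions can be checked with a recursive walk over the schema. A minimal sketch, where the allowed types are the primitives `string`, `integer`, and `boolean` (`number` is not permitted); the function name is hypothetical, and only nesting through `properties` is inspected.

```python
from typing import Any

# The primitive types that may be mirrored into headers.
ALLOWED_TYPES = ("string", "integer", "boolean")


def find_type_violations(
    properties: dict[str, dict[str, Any]], prefix: str = ""
) -> list[str]:
    """Return paths of properties with an invalid x-mcp-header (hypothetical helper)."""
    violations = []
    for name, schema in properties.items():
        path = prefix + name
        if "x-mcp-header" in schema and schema.get("type") not in ALLOWED_TYPES:
            violations.append(path)
        # Recurse so annotations on nested properties are checked too.
        violations += find_type_violations(schema.get("properties", {}), path + ".")
    return violations
```

Any non-empty result would cause the tool definition to be rejected.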

### Server Validation Edge Cases

#### Base64 Decoding

| Test Case | Header Value | Expected Behavior |
| - | - | - |
| Valid Base64 | `=?base64?SGVsbG8=?=` | Server decodes to `"Hello"` and validates |
| Invalid Base64 padding | `=?base64?SGVsbG8?=` | Server MUST reject with 400 and error code `-32001`; Intermediary MAY reject with 400 status code |
| Invalid Base64 characters | `=?base64?SGVs!!!bG8=?=` | Server MUST reject with 400 and error code `-32001`; Intermediary MAY reject with 400 status code |
| Missing prefix | `SGVsbG8=` | Server treats as literal value, not Base64 |
| Missing suffix | `=?base64?SGVsbG8=` | Server treats as literal value, not Base64 |
| Non-lowercase prefix | `=?BASE64?SGVsbG8=?=` | Server treats as literal value, not Base64 |
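
A decoding sketch consistent with these cases. The function name is hypothetical, and it assumes the caller maps a `ValueError` to the 400 response.

```python
import base64
import re

# Case-sensitive on purpose: "=?BASE64?" does not match and is treated as a literal.
ENCODED = re.compile(r"=\?base64\?(.*)\?=")


def decode_header_value(value: str) -> str:
    """Decode a wrapped value, or return a literal unchanged (hypothetical helper)."""
    match = ENCODED.fullmatch(value)
    if match is None:
        return value  # Prefix or suffix is missing
    # validate=True rejects characters outside the Base64 alphabet instead of skipping them.
    # Bad padding, bad characters, and bad UTF-8 all raise subclasses of ValueError.
    return base64.b64decode(match.group(1), validate=True).decode("utf-8")


decode_header_value("=?base64?SGVsbG8=?=")  # "Hello"
decode_header_value("SGVsbG8=")             # "SGVsbG8="
```

Strict validation matters here because a lenient decoder would discard the `!!!` and accept the invalid-characters case.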

#### Null and Missing Values

| Test Case | Scenario | Expected Behavior |
| - | - | - |
| Parameter with x-mcp-header is null | `"region": null` | Client MUST omit header |
| Parameter with x-mcp-header is missing | Parameter not in arguments | Client MUST omit header |
| Optional parameter present | Optional parameter provided | Client MUST include header |
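
A client-side sketch of the omit/include decision. The function name, the `mirrored` mapping from parameter name to `x-mcp-header` value, and the `encode` callback (standing in for the Value Encoding rules) are hypothetical.

```python
from typing import Any, Callable


def build_param_headers(
    mirrored: dict[str, str],
    arguments: dict[str, Any],
    encode: Callable[[Any], str],
) -> dict[str, str]:
    """Build Mcp-Param-* headers for one tool call (hypothetical helper)."""
    headers = {}
    for param, suffix in mirrored.items():
        value = arguments.get(param)
        # None covers both an explicit JSON null and an absent parameter.
        # An identity check keeps falsy values such as 0, False, and "".
        if value is None:
            continue
        headers[f"Mcp-Param-{suffix}"] = encode(value)
    return headers


# Assumption: str is a sufficient encoder for this plain example.
build_param_headers({"region": "Region"}, {"region": None}, str)  # {}
```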

#### Missing Header with Value in Body

| Test Case | Header Present | Body Value | Expected Behavior |
| - | - | - | - |
| Standard header omitted, value in body | No `Mcp-Name` | `"params": {"name": "foo"}` | Server MUST reject with 400 and error code `-32001`; Intermediary MAY reject with 400 status code |
| Custom header omitted, value in body | No `Mcp-Param-Region` | `"region": "us-west1"` | Server MUST reject with 400 and error code `-32001`; Intermediary MAY reject with 400 status code |
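
One way to detect both cases is to derive the expected header names from the body and subtract the ones received. This sketch assumes tool arguments live under `params.arguments`; the function name and the `mirrored` mapping are hypothetical.

```python
from typing import Any


def omitted_headers(
    headers: dict[str, str], params: dict[str, Any], mirrored: dict[str, str]
) -> list[str]:
    """Return headers implied by the body but not sent (hypothetical helper)."""
    expected = []
    if "name" in params:
        expected.append("Mcp-Name")
    arguments = params.get("arguments", {})
    for param, suffix in mirrored.items():
        # Null or absent arguments carry no header, so none is expected.
        if arguments.get(param) is not None:
            expected.append(f"Mcp-Param-{suffix}")

    present = {name.lower() for name in headers}
    return [name for name in expected if name.lower() not in present]
```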

## Reference Implementation

*To be provided before this SEP reaches Final status.*

Implementation requirements:

* **Server SDKs**: Provide a mechanism (attribute/decorator) for marking parameters with `x-mcp-header`
* **Client SDKs**: Implement the client behavior for extracting and encoding header values
* **Validation**: Both sides must validate header/body consistency

## Changes since SEP became Final

This SEP is preserved as a historical record of what was accepted. The list below tracks changes made to the specification after this SEP reached Final status. Refer to the current [specification](https://modelcontextprotocol.io/specification) for the authoritative, up-to-date requirements.

* **`HeaderMismatch` error code reassigned from `-32001` to `-32020`.** This SEP originally assigned `HeaderMismatch` to `-32001`. The error-code allocation update in [#2907](https://github.com/modelcontextprotocol/modelcontextprotocol/pull/2907) reassigned `HeaderMismatch` to `-32020`. All references to `-32001` above should be read as `-32020` when implementing against the current specification.