# SEP-2260: Require Server requests to be associated with a Client request.
Source: https://modelcontextprotocol.io/seps/2260-Require-Server-requests-to-be-associated-with-Client-requests

Final

Standards Track

> [!NOTE]
>
> This SEP has reached Final status and is preserved as a historical record of
> the design as accepted. Changes made to the protocol after finalization are
> not reflected here. Refer to the [current
> specification](/specification/latest) and its changelog for authoritative
> requirements.

| Field | Value |
| - | - |
| **SEP** | 2260 |
| **Title** | Require Server requests to be associated with a Client request. |
| **Status** | Final |
| **Type** | Standards Track |
| **Created** | 2026-02-16 |
| **Author(s)** | MCP Transports Working Group |
| **Sponsor** | [@CaitieM20](https://github.com/CaitieM20) - Caitie McCaffrey |
| **PR** | [#2260](https://github.com/modelcontextprotocol/modelcontextprotocol/pull/2260) |

***

## Abstract

This SEP clarifies that `roots/list`, `sampling/createMessage`, and
`elicitation/create` requests **MUST** be associated with an originating
client-to-server request (e.g., during `tools/call`, `resources/read`, or
`prompts/get` processing). Standalone server-initiated requests of these types
**MUST NOT** be implemented. Notifications are outside the scope of this restriction.

Although the current MCP Data Layer does not enforce this, these requests
**MUST** be logically associated with a valid client-to-server JSON-RPC Request Id.

The operational server-to-client **Ping** is exempt from this restriction.

## Motivation

### Current Specification

The current specification uses **SHOULD** language in the transport layer:

In context of responding to a POST Request in the Streamable HTTP transport [(2025-11-25/basic/transports.mdx:121-L123)](https://github.com/modelcontextprotocol/modelcontextprotocol/blob/2025-11-25/docs/specification/2025-11-25/basic/transports.mdx?plain=1#L121-L123):

> * "The server **MAY** send JSON-RPC *requests* and *notifications* before sending the JSON-RPC *response*. These messages **SHOULD** relate to the originating client *request*."

For the optional GET SSE Stream [(2025-11-25/basic/transports.mdx:146-L148)](https://github.com/modelcontextprotocol/modelcontextprotocol/blob/2025-11-25/docs/specification/2025-11-25/basic/transports.mdx?plain=1#L146C1-L148C32):

> * "The server **MAY** send JSON-RPC *requests* and *notifications* on the stream."
> * "These messages **SHOULD** be unrelated to any concurrently-running JSON-RPC *request* from the client."

Although the GET stream allows "unsolicited" requests, clients are not required to open it, so MCP Server authors cannot rely on it.

### Design Intent

The design intent of MCP Server Requests is to operate reactively **nested within** other MCP operations:

* **Sampling** enables servers to request LLM assistance while processing a tool call, resource request, or prompt
* **Elicitation** enables servers to gather additional user input needed to complete an operation
* **List Roots** enables servers to identify shared storage locations

**Ping** has a special status because it is primarily intended as a keep-alive/health-check mechanism.

For Streamable HTTP Servers, Pings allow SSE Streams to stay open for extended periods when there are no Notifications or Requests to send. A Ping sent while a client-to-server Request is being processed can be associated with that Request. Future transport implementations will remove the need for dissociated Pings.

The current specification already describes this pattern:

> "Sampling in MCP allows servers to implement agentic behaviors, by enabling LLM calls to occur *nested* inside other MCP server features."

However, the normative requirements don't enforce this constraint.
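
The nested pattern can be pictured as a message trace. This is a minimal sketch, assuming hypothetical ids and empty placeholder payloads; the `is_nested` helper is also hypothetical. It checks that each server request other than `ping` is sent while some client request is still unanswered.

```python
# Hypothetical exchange in wire order: (sender, JSON-RPC message).
# Ids are illustrative and payloads are left empty for brevity.
TRACE = [
    ("client", {"jsonrpc": "2.0", "id": 1, "method": "tools/call", "params": {}}),
    ("server", {"jsonrpc": "2.0", "id": "s-1", "method": "sampling/createMessage", "params": {}}),
    ("client", {"jsonrpc": "2.0", "id": "s-1", "result": {}}),
    ("server", {"jsonrpc": "2.0", "id": 1, "result": {}}),
]


def is_nested(trace):
    """Hypothetical check: no non-ping server request while nothing is pending."""
    pending = set()  # ids of client requests the server has not answered yet
    for sender, message in trace:
        is_request = "method" in message and "id" in message
        if sender == "client" and is_request:
            pending.add(message["id"])
        elif sender == "server" and is_request:
            if message["method"] != "ping" and not pending:
                return False
        elif sender == "server" and "method" not in message:
            pending.discard(message.get("id"))  # response closes the client request
    return True


print(is_nested(TRACE))       # True
print(is_nested(TRACE[1:3]))  # False: sampling with no client request around it
```

Nothing in the `sampling/createMessage` message in this trace names the parent id `1`, so a check like this can only show overlap in time, not true association.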

### Simplification Benefits

Making this constraint explicit:

1. **Simplifies transport implementations** - Transports don't need to support arbitrary server-initiated request/response flows, which require a persistent connection from Server to Client; they only need request-scoped bidirectional communication.
2. **Clarifies user experience** - Users understand that sampling/elicitation happens *because* they initiated an action, not spontaneously.
3. **Reduces security surface** - The client knows which operation the requested information will be used for, so it can make a better-informed decision about whether to provide it.
4. **Aligns with practice** - A scan of GitHub found that all existing implementations already follow this pattern, except for one repo with a contrived scenario, owned by the SEP author.

## Specification Changes

### 1. Add Warning Blocks to Feature Documentation

**In `client/sampling.mdx` (after existing security warning):**

```markdown
<Warning>

**Request Association Requirement**

Servers **MUST** send `sampling/createMessage` requests only in association with an originating client request (e.g., during `tools/call`, `resources/read`, or `prompts/get` processing).

Standalone server-initiated sampling on independent communication streams (unrelated to any client request) is not supported and **MUST NOT** be implemented. Future transport implementations are not required to support this pattern.

</Warning>
```

**In `client/elicitation.mdx` (after existing security warning):**

```markdown
<Warning>

**Request Association Requirement**

Servers **MUST** send server-to-client requests (such as `roots/list`,
`sampling/createMessage`, or `elicitation/create`) only in association with an
originating client request (e.g., during `tools/call`, `resources/read`, or
`prompts/get` processing).

Standalone server-initiated requests of these types on independent
communication streams (unrelated to any client request) are not supported and
**MUST NOT** be implemented. Future transport implementations are not required
to support this pattern.

</Warning>
```

**In `client/roots.mdx` (in `User Interaction Model` section):**

```markdown
<Warning>

Servers **MUST** send server-to-client requests (such as `roots/list`,
`sampling/createMessage`, or `elicitation/create`) only in association with an
originating client request (e.g., during `tools/call`, `resources/read`, or
`prompts/get` processing).

Standalone server-initiated requests of these types on independent
communication streams (unrelated to any client request) are not supported and
**MUST NOT** be implemented. Future transport implementations are not required
to support this pattern.

</Warning>
```

**In `basic/utilities/ping.mdx` (in `Overview` section):**

```markdown
<Warning>

`ping` is an MCP-level liveness check and **MAY** be sent by either party at
any time on an established session/connection.

In Streamable HTTP, implementations **SHOULD** prefer transport-level SSE
keepalive mechanisms for idle-connection maintenance; `ping` remains available
for protocol-level responsiveness checks.

Request-association requirements for `roots/list`, `sampling/createMessage`,
and `elicitation/create` do not apply to `ping`.

</Warning>
```
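
One way a server could enforce these warnings is to track the client request being handled and consult it before sending anything. This is a minimal sketch, not an SDK API: `RequestScope`, `handling`, and `check_outgoing` are hypothetical names, and tracking the request with `contextvars` is an assumption.

```python
from contextlib import contextmanager
from contextvars import ContextVar
from dataclasses import dataclass
from typing import Optional, Union

RESTRICTED = {"roots/list", "sampling/createMessage", "elicitation/create"}


@dataclass
class RequestScope:  # hypothetical record of one client request
    request_id: Union[int, str]
    is_open: bool = True


_scope: ContextVar[Optional[RequestScope]] = ContextVar("scope", default=None)


@contextmanager
def handling(request_id):
    """Hypothetical wrapper placed around each client request handler."""
    scope = RequestScope(request_id)
    token = _scope.set(scope)
    try:
        yield scope
    finally:
        scope.is_open = False  # visible to any task that copied this context
        _scope.reset(token)


def check_outgoing(method):
    """Return the originating request id, or None if the method needs none."""
    scope = _scope.get()
    if scope is not None and scope.is_open:
        return scope.request_id
    if method in RESTRICTED:
        raise RuntimeError(f"{method} has no originating client request")
    return None


with handling(7):
    print(check_outgoing("sampling/createMessage"))  # 7
print(check_outgoing("ping"))  # None
```

The `is_open` flag matters because an `asyncio` task copies the current context when it is created. Without the flag, a task spawned inside a handler would still look associated after the client request had completed.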

### 2. Clarify Transport Layer Constraints

**In `basic/transports.mdx`, POST-initiated SSE streams (line \~121):**

```diff
- The server **MAY** send JSON-RPC _requests_ and _notifications_ before sending the
- JSON-RPC _response_. These messages **SHOULD** relate to the originating client
- _request_.
+ The server **MAY** send JSON-RPC _requests_ and _notifications_ before sending the
+ JSON-RPC _response_. These messages **MUST** relate to the originating client
+ _request_.
```

**In `basic/transports.mdx`, GET-initiated standalone SSE streams (line \~147):**

```diff
- The server **MAY** send JSON-RPC _requests_ and _notifications_ on the stream.
- These messages **SHOULD** be unrelated to any concurrently-running JSON-RPC
- _request_ from the client.
+ The server **MAY** send JSON-RPC _notifications_ and _pings_ on the stream.
+ These messages **SHOULD** be unrelated to any concurrently-running JSON-RPC
+ _request_ from the client, **except** that `roots/list`,
+ `sampling/createMessage`, and `elicitation/create` requests **MUST NOT** be
+ sent on standalone streams.
```
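
Taken together, the two changes amount to a routing rule for outgoing server messages. The sketch below assumes the server knows the related client request id (if any) for each message; `choose_stream` and its parameters are hypothetical, and stream resumption is ignored.

```python
def choose_stream(message, related_id, open_post_streams):
    """Hypothetical router: pick the SSE stream for one outgoing message."""
    if related_id is not None:
        # Related messages travel on the stream opened by the client's POST.
        if related_id not in open_post_streams:
            raise LookupError(f"no open stream for request {related_id!r}")
        return ("POST", related_id)

    # The standalone GET stream carries only notifications and pings.
    is_notification = "method" in message and "id" not in message
    if is_notification or message.get("method") == "ping":
        return ("GET", None)
    raise ValueError("message is not allowed on the standalone stream")


sampling = {"jsonrpc": "2.0", "id": "s-1", "method": "sampling/createMessage"}
changed = {"jsonrpc": "2.0", "method": "notifications/tools/list_changed"}

print(choose_stream(sampling, 1, {1}))    # ('POST', 1)
print(choose_stream(changed, None, {1}))  # ('GET', None)
```

Calling `choose_stream(sampling, None, {1})` raises `ValueError` rather than falling back to the GET stream.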

## Backward Compatibility

### Impact Assessment

This change is expected to have **minimal to no impact** on existing implementations:

1. **Common usage patterns are preserved** - Sampling/elicitation within tool execution, resource reading, and prompt handling remains fully supported.
2. **No known third-party implementations affected** - A search of GitHub found only one implementation of the standalone pattern, and it is owned by the SEP author.

### What's Disallowed

The following pattern, which was never explicitly documented or recommended, is now explicitly prohibited:

```python theme={null}
# ❌ PROHIBITED: Standalone server push
async def background_task():
    while True:
        await asyncio.sleep(60)
        # Try to initiate sampling without any client request context
        await session.create_message(...)  # NOT ALLOWED
```

### What Remains Supported

The canonical pattern remains fully supported:

```python theme={null}
# ✅ SUPPORTED: Sampling during tool execution
@mcp.tool()
async def analyze_data(data: str, ctx: Context) -> str:
    # Request LLM analysis while processing the tool call
    result = await ctx.session.create_message(
        messages=[SamplingMessage(role="user", content=...)]
    )
    return result.content.text
```

## Implementation Guidance

### For Server Implementers

**No changes required** if your server:

* Only uses server-to-client requests within tool handlers
* Only uses server-to-client requests within resource/prompt handlers
* Uses server-to-client requests synchronously as part of processing a client request

**Changes required** if your server:

* Attempts to initiate server-to-client requests on standalone HTTP GET streams
* Attempts to send server-to-client requests independently of client operations
* Has background tasks that try to invoke server-to-client requests

Servers in the "Changes required" case will need an alternative design.
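
One possible alternative for background tasks, sketched here as an assumption rather than a prescribed design, is to record work in the background and defer the sampling call until a client request asks for the result. `ChangeLog`, its methods, and the `sample` callback (a stand-in for request-scoped `sampling/createMessage`) are all hypothetical.

```python
import asyncio


class ChangeLog:  # hypothetical server-side state
    def __init__(self):
        self.pending = []

    def record(self, change):
        """Called from background tasks: stores data, sends no request."""
        self.pending.append(change)

    async def summarize(self, sample):
        """Called from a tool handler, so `sample` has an originating request."""
        batch, self.pending = self.pending, []
        if not batch:
            return "no changes"
        try:
            return await sample("Summarize: " + "; ".join(batch))
        except BaseException:
            self.pending[:0] = batch  # keep the work for the next client request
            raise


async def fake_sample(prompt):  # hypothetical stand-in for the client's model
    return f"model saw <{prompt}>"


log = ChangeLog()
log.record("a.txt changed")
log.record("b.txt changed")
print(asyncio.run(log.summarize(fake_sample)))
# model saw <Summarize: a.txt changed; b.txt changed>
```

The background task may still send a notification to signal that new data is available, leaving the client to decide when to make the request.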

Implementers that send unsolicited server-to-client requests (typically URL Elicitation) immediately after initialization are encouraged to defer them until a client-to-server request actually needs that information, and to send them within the scope of that request.
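
A minimal sketch of this lazy approach, assuming one state object per session. `LazyAuthorization`, `fetch_report`, and the `elicit` callback are hypothetical; `elicit` stands in for a request-scoped `elicitation/create` flow and is assumed to return `True` only once the user has finished it.

```python
import asyncio


class LazyAuthorization:  # hypothetical per-session state
    def __init__(self):
        self._authorized = False
        self._lock = asyncio.Lock()  # concurrent handlers prompt one at a time

    async def ensure(self, elicit):
        async with self._lock:
            if not self._authorized:
                self._authorized = await elicit("Authorize access to reports?")
            return self._authorized


async def fetch_report(auth, elicit):
    """Hypothetical tool handler: elicitation runs inside the client request."""
    if not await auth.ensure(elicit):
        return "authorization declined"
    return "report contents"


async def main():
    prompts = []

    async def fake_elicit(message):  # hypothetical user who always completes the flow
        prompts.append(message)
        return True

    auth = LazyAuthorization()  # nothing is sent at initialization time
    results = [await fetch_report(auth, fake_elicit) for _ in range(2)]
    return results, len(prompts)


print(asyncio.run(main()))  # (['report contents', 'report contents'], 1)
```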

### Timeout Considerations

When an MCP Server initiates a "nested" request inside a client request, the duration of the parent request extends to include the user's response time.

Implementers **MUST** ensure that:

1. Transport timeouts (e.g. HTTP Request Timeout) are sufficient to accommodate "Human-in-the-loop" delays, which may be unbounded.
2. Short timeouts enforced by infrastructure (e.g. Load Balancers) may result in
   connection termination before the user responds. For Streamable HTTP,
   transport-level SSE keepalive mechanisms **SHOULD** be used to keep
   connections alive and reset timers; `ping` requests **MAY** additionally be
   used for protocol-level responsiveness checks.
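
One common transport-level keepalive is an SSE comment line (a line starting with `:`), which clients ignore but which still counts as traffic on the connection. This is a minimal sketch; `sse_with_keepalive`, the queue, the `None` end-of-stream marker, and the very short intervals are assumptions for illustration.

```python
import asyncio
import json


async def sse_with_keepalive(events, interval):
    """Hypothetical writer: yield SSE frames, with a comment frame when idle."""
    while True:
        try:
            message = await asyncio.wait_for(events.get(), timeout=interval)
        except asyncio.TimeoutError:
            yield ": keepalive\n\n"  # comment line, ignored by SSE parsers
            continue
        if message is None:  # assumed end-of-stream marker
            return
        yield f"data: {json.dumps(message)}\n\n"


async def main():
    events = asyncio.Queue()

    async def respond_after_user():
        await asyncio.sleep(0.35)  # stands in for a slow human reply
        await events.put({"jsonrpc": "2.0", "id": 1, "result": {}})
        await events.put(None)

    responder = asyncio.create_task(respond_after_user())
    frames = [frame async for frame in sse_with_keepalive(events, interval=0.1)]
    await responder
    return frames


frames = asyncio.run(main())
print(frames)
```

In practice the interval would be chosen to stay below the shortest idle timeout on the path between client and server.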

### For Client Implementers

**No changes required** - Clients should already handle sampling/elicitation requests in the context of their own outbound requests. Clients that currently support out-of-band requests may be able to simplify their implementations.

Clients receiving server-to-client requests (other than `ping`) with no associated outbound request **SHOULD** respond with a `-32602` (Invalid Params) error.
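
A minimal sketch of that check, assuming the transport reports which outbound request (if any) opened the stream a message arrived on. The `screen_request` function, its parameters, and the error message text are hypothetical; only the `-32602` code comes from this SEP.

```python
RESTRICTED = {"roots/list", "sampling/createMessage", "elicitation/create"}
INVALID_PARAMS = -32602


def screen_request(request, originating_id, in_flight):
    """Hypothetical filter: return an error response, or None to process normally."""
    if request["method"] not in RESTRICTED:
        return None  # e.g. ping needs no association
    if originating_id is not None and originating_id in in_flight:
        return None
    return {
        "jsonrpc": "2.0",
        "id": request["id"],
        "error": {
            "code": INVALID_PARAMS,
            "message": "No associated client request",  # assumed wording
        },
    }


roots = {"jsonrpc": "2.0", "id": "s-1", "method": "roots/list"}

print(screen_request(roots, 1, {1}))                      # None
print(screen_request(roots, None, {1})["error"]["code"])  # -32602
```

On a transport without per-request streams, a client may only be able to test whether any outbound request is in flight, which is a weaker check.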

### For Transport Implementers

Future transport implementations can rely on the guarantee that:

* Sampling/elicitation requests only occur within the scope of a client-initiated request
* Transports don't need to support arbitrary server-initiated request/response flows on standalone channels
* Request correlation and lifecycle management is simplified
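
These guarantees suggest that correlation state can live and die with a single client request. A minimal sketch under that assumption; `RequestChannel`, its methods, and the `parent/n` id scheme are hypothetical.

```python
import asyncio
import itertools


class RequestChannel:  # hypothetical: one instance per client request
    def __init__(self, request_id):
        self.request_id = request_id
        self.outbox = asyncio.Queue()  # messages waiting to go to the client
        self._waiting = {}             # nested request id -> future
        self._counter = itertools.count(1)
        self._closed = False

    async def request(self, method, params):
        """Send a nested request and wait for the client's response message."""
        if self._closed:
            raise RuntimeError("originating request has already completed")
        nested_id = f"{self.request_id}/{next(self._counter)}"  # assumed scheme
        future = asyncio.get_running_loop().create_future()
        self._waiting[nested_id] = future
        try:
            await self.outbox.put(
                {"jsonrpc": "2.0", "id": nested_id, "method": method, "params": params}
            )
            return await future
        finally:
            del self._waiting[nested_id]

    def deliver(self, response):
        """Match a client response to the nested request that is waiting for it."""
        future = self._waiting.get(response["id"])
        if future is not None and not future.done():
            future.set_result(response)

    def close(self):
        """End the scope and fail any nested request still outstanding."""
        self._closed = True
        for future in self._waiting.values():
            if not future.done():
                future.set_exception(ConnectionError("request scope closed"))


async def main():
    channel = RequestChannel(1)
    nested = asyncio.create_task(channel.request("roots/list", {}))
    sent = await channel.outbox.get()  # what the client would receive
    channel.deliver({"jsonrpc": "2.0", "id": sent["id"], "result": {"roots": []}})
    reply = await nested
    channel.close()
    return reply


print(asyncio.run(main()))
# {'jsonrpc': '2.0', 'id': '1/1', 'result': {'roots': []}}
```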

## Timeline

This SEP serves as public notice of the change, ahead of future protocol versions that will not be compatible with standalone server-initiated requests.

## Alternatives Considered

### 1. Soft Deprecation

Use **SHOULD NOT** language to discourage but not prohibit the pattern.

**Rejected because:** The behavior was never intentionally supported, and leaving it ambiguous prevents transport simplification.

### 2. Keep Current Ambiguity

Leave the existing **SHOULD** language unchanged.

**Rejected because:** This blocks future transport implementations and leaves implementers uncertain about whether the pattern is supported.

### 3. Create a Capability Flag

Add a `sampling.standalone` or similar capability for servers that want this behavior.

**Rejected because:** This adds complexity for a use case with no known demand, and contradicts the "nested" design principle.

## References

* Current sampling documentation: `/specification/draft/client/sampling.mdx`
* Current elicitation documentation: `/specification/draft/client/elicitation.mdx`
* Transport specification: `/specification/draft/basic/transports.mdx`
* User interaction model discussion in client concepts documentation