# SEP-2322: Multi Round-Trip Requests
Source: https://modelcontextprotocol.io/seps/2322-MRTR

> [!NOTE]
>
> This SEP has reached Final status and is preserved as a historical record of
> the design as accepted. Changes made to the protocol after finalization are
> not reflected here. Refer to the [current
> specification](/specification/latest) and its changelog for authoritative
> requirements.

| Field | Value |
| - | - |
| **SEP** | 2322 |
| **Title** | Multi Round-Trip Requests |
| **Status** | Final |
| **Type** | Standards Track |
| **Created** | 2026-02-03 |
| **Author(s)** | Mark D. Roth ([@markdroth](https://github.com/markdroth)), Caitie McCaffrey ([@CaitieM20](https://github.com/CaitieM20)), Gabriel Zimmerman ([@gjz22](https://github.com/gjz22)) |
| **Sponsor** | Caitie McCaffrey ([@CaitieM20](https://github.com/CaitieM20)) |
| **PR** | [#2322](https://github.com/modelcontextprotocol/modelcontextprotocol/pull/2322) |

***

## Abstract

This proposal specifies a simple way to handle server-initiated requests
in the context of a client-initiated request (e.g., an elicitation
request in the context of a tool call) without requiring either a
storage layer shared across server instances or stateful load
balancing. This significantly reduces the cost of operating MCP servers
at scale in the common case. It also reduces the HTTP transport's
dependence on SSE streams, which cause problems in the many
environments that cannot support long-lived connections.

The proposed mechanism replaces the current approach to sending server-initiated requests. This is a breaking change.

This SEP also specifies the subset of client requests during which a server can
send a server-initiated request. This scope is narrower than in the current spec and is also a breaking change.

A breaking change is necessary because adoption of server-initiated request features like Elicitation, Sampling, and ListRoots is very low, or blocked entirely, for many Remote MCP servers and Server Hosted Clients due to the operational complexity of supporting SSE streams and server-side state.

## Motivation

Note: This SEP is intended to provide a generic mechanism for handling
any server-initiated request in the context of any client-initiated
request. For clarity, throughout this document, we will specifically
discuss tool calls as a proxy for any client-initiated request, but it
should be read as applying equally to (e.g.) resource or prompt
requests; similarly, we will discuss elicitation requests as a proxy for
any server-initiated request, but it should be read as applying equally
to (e.g.) sampling requests.

We start with the observation that there are two types of MCP tools:

1. **Ephemeral**: No state is accumulated on the server side.
   * If the server needs more info to process the tool call, it can start
     from scratch when it gets that additional info.
   * Examples: weather app, accessing email
2. **Persistent**: State is accumulated on the server side.
   * Server may generate a large amount of state before requesting more
     info from the client, and it may need to pick up that state to
     continue processing after it receives the info from the client.
   * Server may need to continue processing in the background while
     waiting for more info from the client, in which case server-side
     state is needed to track that ongoing processing.
   * Examples: accessing an agent, spinning up a VM and needing user
     interaction to manipulate the VM

The vast majority of MCP tools will be ephemeral, and it is extremely
common for tools to be deployed in a horizontally scaled, load-balanced
service, so we need to optimize for this case.

Today, if a tool needs to send an elicitation request in order to make
progress, the workflow works like this:

1. Client sends tool call request. For this example, let's assume that
   the load balancers happen to send this request to server instance A.
2. Server A opens an SSE stream and sends the elicitation request on that
   stream.
3. Client sends the elicitation response as a separate request, for which
   the load balancers will choose a server instance completely
   independently of the one they chose in step 1. In this example,
   let's assume that the load balancers happen to send this request to
   server instance B.
4. Server A must somehow discover the elicitation response delivered to
   server B.
5. Server A then sends the tool call result on the SSE stream opened in
   step 2.

```mermaid theme={null}
sequenceDiagram
    participant C as Client
    participant LB as Load Balancer
    participant SA as Server Instance A
    participant SB as Server Instance B
    Note over C,SA: 1. Initial Request
    C->>LB: Tool Call (Start)
    LB->>SA: Route to Instance A
    activate SA
    SA-->>C: Elicitation Request (SSE Stream Open)
    Note right of SA: Server A holds memory,<br/>waiting for response...

    Note over C,SB: 2. User Responds
    C->>LB: Elicitation Result
    LB->>SB: Route to Instance B (Stateless LB)
    activate SB

    Note over SA,SB: A is waiting, but B has the data.
    Note over SA,SB: Requires Shared Storage to bridge this gap.

    deactivate SA
    deactivate SB
```

The difficult part here is step 4, which requires statefulness on the
server side: something must match up the elicitation response that
arrived at one server instance with the original ongoing tool call on a
different server instance.
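
The gap in step 4 can be modeled in a few lines. This is a minimal sketch, assuming each instance tracks its waiting tool calls in process memory; `ServerInstance`, its methods, and the elicitation ID are hypothetical and do not come from any MCP SDK.

```typescript
// Hypothetical model of one server instance in the SSE-based flow.
class ServerInstance {
  // Elicitation ID -> name of the tool call waiting for the answer.
  // This map exists only in this instance's memory.
  private readonly pending = new Map<number, string>();

  startElicitation(elicitationId: number, toolName: string): void {
    this.pending.set(elicitationId, toolName);
  }

  // Returns the waiting tool call, or undefined if this instance has none.
  acceptResponse(elicitationId: number): string | undefined {
    const toolName = this.pending.get(elicitationId);
    this.pending.delete(elicitationId);
    return toolName;
  }
}

const serverA = new ServerInstance();
const serverB = new ServerInstance();

// Steps 1 and 2: the tool call lands on A, which starts an elicitation.
serverA.startElicitation(7, "get_weather");

// Step 3: the load balancer sends the response to B.
const seenByB = serverB.acceptResponse(7); // undefined
// Only A could have matched it.
const seenByA = serverA.acceptResponse(7); // "get_weather"
```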

There are two main approaches that can be used to solve this problem today:

* **Persistent Storage Layer Shared Across Server Instances**: Servers can
  deploy and manage a persistent storage layer (e.g., PostgreSQL, Redis,
  DynamoDB), which allows multiple server instances to match up the
  elicitation response on one server instance with the original ongoing
  tool call on a different server instance. This approach has a number
  of drawbacks:
  * The persistent storage layer is **extremely expensive**, especially for
    ephemeral tools that may not already have such a layer (e.g., a weather
    tool).
  * The persistent storage layer imposes significant reliability concerns:
    it becomes a critical dependency and therefore a potential single
    point of failure. To avoid that, it must provide high availability,
    replication, and backup mechanisms.
  * The persistent storage layer becomes a bottleneck, limiting horizontal
    scalability. Geographic distribution requires either expensive
    global replication or sticky routing.
  * The persistent storage layer also imposes significant operational
    complexity. In horizontally scaled deployments, it requires
    distributed locking or consensus protocols. It also requires special
    garbage collection logic to determine when shared state can be cleaned
    up, which involves a careful trade-off: aggressive cleanup reduces
    storage costs but limits how long users have to respond, whereas
    less aggressive cleanup accommodates slow users but increases
    storage costs.
  * This approach requires special behavior in the tool implementation to
    integrate with the persistent storage layer. The MCP SDKs today have
    no hooks for this sort of storage layer integration, which makes it
    very hard to write the tool as inline code via the SDKs.
* **Statefulness in Load Balancing**: With the use of cookies, it is
  possible for the load balancing layer to ensure that the elicitation
  response in step 3 is delivered to the same server instance that the
  original request was delivered to in step 1. This approach, while
  often cheaper than a persistent storage layer, has the following
  drawbacks:
  * It requires special configuration and behavior in the load
    balancers, which is often difficult to manage.
  * It breaks normal load balancing models, resulting in uneven load
    distribution, thus increasing the cost of running the service.
  * It requires special behavior in clients to propagate the cookies
    used for statefulness.
  * It requires the tool implementation to match up the elicitation
    request with the ongoing tool call. (The MCP SDKs have some code to
    handle this, but it's still a very strange pattern in the HTTP
    world.)
  * It is not fault tolerant. If the server instance goes down, all
    state is lost, and the tool call would need to start over from
    scratch. (This doesn't necessarily matter for ephemeral tools,
    but it is an issue for persistent tools.)

Both approaches also rely on an SSE stream, which causes problems in
environments that cannot support long-lived connections, and both require
an instance of the tool to stay in memory on a particular server instance
indefinitely. This is especially problematic for elicitation requests,
since the user may take an unbounded amount of time to respond (e.g.,
days or months) or may never respond at all.

The goal of this SEP is to propose a simpler way to handle the pattern
of server-initiated requests within the context of a client-initiated
request. Specifically, we need to make it cheaper to support this pattern
in the common case of an ephemeral tool in a horizontally scaled,
load-balanced deployment. The solution must therefore not depend on an
SSE stream, a persistent storage layer, or stateful load balancing. That
in turn means avoiding dependencies between requests: servers must be
able to process each request using only the information present in that
request.

Note that while the goal here is to optimize the common case of ephemeral
tools, we do want to continue to support persistent tools, which generally
already require a persistent storage layer.

## Specification

This SEP proposes a new mechanism for handling server requests in the
context of a client request. This new mechanism will have a slightly
different workflow for ephemeral tools and persistent tools, the latter
of which will leverage Tasks. However, both workflows will use the same
data structures.

### Schema Changes

First, we introduce the notion of `InputRequests`, which represents
a set of one or more server-initiated requests to be sent to the client,
and `InputResponses`, which represents the client's responses to
those requests. Each is stored in a map with string keys. For
`InputRequests`, the map values are server-initiated requests (e.g.,
elicitation or sampling requests), whereas for `InputResponses`, the map
values are the responses to those requests. Here's how that would look
in the TypeScript MCP schema:

```typescript theme={null}
export type InputRequest =
  CreateMessageRequest | ElicitRequest | ListRootsRequest;

export interface InputRequests {
  [key: string]: InputRequest;
}

export type InputResponse =
  CreateMessageResult | ElicitResult | ListRootsResult;

export interface InputResponses {
  [key: string]: InputResponse;
}
```

The keys are assigned by the server when issuing the requests. The client
will send the response for each request using the corresponding key.
For example, a server might send the following input requests:

```json5 theme={null}
"inputRequests": {
  // Elicitation request.
  "github_login": {
    "method": "elicitation/create",
    "params": {
      "mode": "form",
      "message": "Please provide your GitHub username",
      "requestedSchema": {
        "type": "object",
        "properties": {
          "name": {
            "type": "string"
          }
        },
        "required": ["name"]
      }
    }
  },
  // Sampling request.
  "capital_of_france" : {
    "method": "sampling/createMessage",
    "params": {
      "messages": [
        {
          "role": "user",
          "content": {
            "type": "text",
            "text": "What is the capital of France?"
          }
        }
      ],
      "modelPreferences": {
        "hints": [
          {
            "name": "claude-3-sonnet"
          }
        ],
        "intelligencePriority": 0.8,
        "speedPriority": 0.5
      },
      "systemPrompt": "You are a helpful assistant.",
      "maxTokens": 100
    }
  }
}
```

The client would then send the responses in the following form:

```json5 theme={null}
"inputResponses": {
  // Elicitation response (ElicitResult).
  "github_login": {
    "action": "accept",
    "content": {
      "name": "octocat"
    }
  },
  // Sampling response (CreateMessageResult).
  "capital_of_france": {
    "role": "assistant",
    "content": {
      "type": "text",
      "text": "The capital of France is Paris."
    },
    "model": "claude-3-sonnet-20240307",
    "stopReason": "endTurn"
  }
}
```
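
A client can build `inputResponses` by dispatching each request on its `method` and storing the result under the key the server assigned. The following is a minimal sketch: the payload types are simplified stand-ins for the schema types, and `Handler` and `fulfillInputRequests` are hypothetical names rather than SDK APIs.

```typescript
// Simplified stand-ins for the schema types; payloads are left untyped.
interface InputRequest {
  method: string;
  params?: unknown;
}
type InputRequests = Record<string, InputRequest>;
type InputResponses = Record<string, unknown>;

// Hypothetical: a function that prompts the user, calls a model, etc.
type Handler = (params: unknown) => Promise<unknown>;

async function fulfillInputRequests(
  requests: InputRequests,
  handlers: ReadonlyMap<string, Handler>,
): Promise<InputResponses> {
  const entries: [string, unknown][] = [];
  for (const [key, request] of Object.entries(requests)) {
    const handler = handlers.get(request.method);
    if (handler === undefined) {
      throw new Error(`No handler for ${request.method}`);
    }
    // The response is stored under the server-assigned key, unchanged.
    entries.push([key, await handler(request.params)]);
  }
  return Object.fromEntries(entries);
}
```

The sketch awaits each handler in turn so that a user is shown one elicitation at a time; a client could just as well run independent requests concurrently.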

The result and request-parameter types that carry these maps look like this:

```typescript theme={null}
export interface InputRequiredResult extends Result {
  // Requests issued by the server that must be completed before the
  // client can retry the original request.
  inputRequests?: InputRequests;
  // Request state to be passed back to the server when the client
  // retries the original request.
  // Note: The client must treat this as an opaque blob; it must not
  // interpret it in any way.
  requestState?: string;
}

// RequestParams type that includes input responses and request state.
// These parameters may be included in any client-initiated request.
export interface InputResponseRequestParams extends RequestParams {
  // New field to carry the responses for the server's requests from the
  // InputRequiredResult message. For each key in the response's inputRequests
  // field, the same key must appear here with the associated response.
  inputResponses?: InputResponses;
  // Request state passed back to the server from the client.
  requestState?: string;
}
```
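
The rule that every key in `inputRequests` must reappear in `inputResponses` is easy to check before retrying. A minimal sketch, where `missingResponseKeys` is a hypothetical helper and the map values are placeholders:

```typescript
// Hypothetical helper: keys the server asked for that have no response yet.
function missingResponseKeys(
  inputRequests: Record<string, unknown> = {},
  inputResponses: Record<string, unknown> = {},
): string[] {
  const answered = new Set(Object.keys(inputResponses));
  return Object.keys(inputRequests).filter((key) => !answered.has(key));
}

const missing = missingResponseKeys(
  { github_login: {}, capital_of_france: {} },
  { github_login: { action: "accept" } },
); // ["capital_of_france"]
```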

Since this change makes the response to method calls like `tools/call` polymorphic, we are adding a new field to `Result` that indicates its `ResultType`. The client should parse this field to determine the type of the `Result` contained in the message. If the field is absent, the client should assume a `ResultType` of `"complete"` for backwards compatibility.

Extensions **MAY** add additional `ResultType` values. The set of supported `ResultType` values **MUST** consist of the values defined in the core protocol plus any additional values from supported extensions that are advertised via capabilities.

The Client **SHOULD** treat unrecognized values as invalid protocol responses.

The schema change will look like this:

```typescript theme={null}
/**
 * Common result fields.
 *
 * @category Common Types
 */
export interface Result {
  _meta?: MetaObject;
  // New field to indicate the type of the result, which allows the client to determine how to parse the result object. If no resultType is specified "complete" should be assumed.
  resultType: ResultType;
  [key: string]: unknown;
}

export type ResultType =
  | "complete" // the request completed successfully and the result contains the final content.
  | "input_required" // the request is incomplete and the result contains an {@link InputRequiredResult} object
  | string; // open to extensions
```

We anticipate this field will be useful for future extensibility, since it allows us to introduce new types of results and can also apply to `tasks`.
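
The three rules for `resultType` (default to `"complete"`, accept values from advertised extensions, reject anything else) can be combined in one function. This is a sketch under stated assumptions: `WireResult`, `resolveResultType`, and the extension value `"example_ext"` are hypothetical, and throwing is only one way to surface an invalid protocol response.

```typescript
// Hypothetical view of a result as received; older servers omit resultType.
interface WireResult {
  resultType?: string;
  [key: string]: unknown;
}

const CORE_RESULT_TYPES = ["complete", "input_required"];

function resolveResultType(
  result: WireResult,
  extensionTypes: readonly string[] = [], // values advertised via capabilities
): string {
  const supported = new Set([...CORE_RESULT_TYPES, ...extensionTypes]);
  // Backwards compatibility: a missing field means "complete".
  const resultType = result.resultType ?? "complete";
  if (!supported.has(resultType)) {
    throw new Error(`Invalid protocol response: resultType ${resultType}`);
  }
  return resultType;
}

const legacy = resolveResultType({ content: [] }); // "complete"
const extended = resolveResultType({ resultType: "example_ext" }, [
  "example_ext",
]); // "example_ext"
```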

These types will be used in two different workflows, one for ephemeral
tools and another for persistent tools.

### Server-Initiated Request Support for Client Requests

Many `ClientRequest` types have no clear use case in which a Server would need to
request more information from the Client. This SEP builds upon [SEP-2260](https://modelcontextprotocol.io/seps/2260-Require-Server-requests-to-be-associated-with-Client-requests) and further restricts when a Server can send a Server-Initiated Request to the Client.

Servers MAY send `InputRequiredResult` responses on the following Client Requests:

| ClientRequest | ServerResult | InputRequiredResult Supported |
| - | - | - |
| `GetPromptRequest` | `GetPromptResult` | Yes |
| `ReadResourceRequest` | `ReadResourceResult` | Yes |
| `CallToolRequest` | `CallToolResult` | Yes |
| `GetTaskPayloadRequest` | `GetTaskPayloadResult` | Yes |

Servers MUST NOT send `InputRequiredResult` responses on any other Client Requests. The table below lists the `ClientRequest` types this excludes as of the writing of this SEP.

| ClientRequest | InputRequiredResult Supported |
| - | - |
| `PingRequest` | No |
| `InitializeRequest` | No |
| `CompleteRequest` | No |
| `SetLevelRequest` | No |
| `ListPromptsRequest` | No |
| `ListResourcesRequest` | No |
| `ListResourceTemplatesRequest` | No |
| `SubscribeRequest` | No |
| `UnsubscribeRequest` | No |
| `ListToolsRequest` | No |
| `GetTaskRequest` | No |
| `ListTasksRequest` | No |
| `CancelTaskRequest` | No |
| `TaskInputResponseRequest` | No |
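
Because the restriction is an allowlist, a server can enforce it at the single point where it builds the result. A minimal sketch follows; `inputRequired` is a hypothetical helper, and the mapping from request types to JSON-RPC method names (other than `tools/call`) is an assumption to be checked against the schema.

```typescript
// Assumed method names for the four request types that are allowed.
const INPUT_REQUIRED_METHODS: ReadonlySet<string> = new Set([
  "prompts/get", // GetPromptRequest
  "resources/read", // ReadResourceRequest
  "tools/call", // CallToolRequest
  "tasks/result", // GetTaskPayloadRequest
]);

// Hypothetical helper: builds the result only for allowed methods.
function inputRequired(method: string, inputRequests: Record<string, unknown>) {
  if (!INPUT_REQUIRED_METHODS.has(method)) {
    throw new Error(`InputRequiredResult is not allowed for ${method}`);
  }
  return { resultType: "input_required" as const, inputRequests };
}
```

An allowlist also rejects request types added to the protocol later, which matches the "any other Client Requests" wording.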

### Ephemeral Tool Workflow

For the ephemeral use case, in addition to input requests, we introduce
the concept of request state. When the server needs more information,
it sends the request state to the client, which echoes it back on the
retry, allowing the server to remain stateless.

We will adopt the following workflow for ephemeral tools:

1. Client sends tool call request.
2. Server sends back a single response indicating that the request is
   incomplete. The response may include input requests that the client
   must complete. It may also include some request state that the client
   must echo back to the server. This response terminates the original
   request. It will normally be sent as a single response, not on an
   SSE stream, although for now (this may change in a future SEP) it is
   also legal to send this response on an SSE stream following (e.g.)
   progress notifications. If this incomplete response is sent on an
   SSE stream, it must be the last message on the SSE stream, just as if
   it were a normal response.
3. Client sends a new tool call request, completely independent of the
   original one. This new tool call includes responses to the input
   requests from step 2. It also includes the request state specified by
   the server in step 2.
4. Server sends back a CallToolResponse.

```mermaid theme={null}
sequenceDiagram
    participant U as User
    participant C as Client
    participant S as Server (Stateless)
    C->>S: tools/call (id: 1)
    note right of S: Server needs more info<br/>Generates requestState
    S-->>C: InputRequiredResult (id: 1, inputRequests, requestState)
    note over C,S: Initial Request Terminated

    C->>U: Prompts user for input
    U-->>C: Provides responses

    C->>S: tools/call (id: 2, inputResponses, requestState)
    note right of S: Server reconstitutes state<br/>Completes execution
    S-->>C: Result (id: 2, final content)
```

Note that the requests in steps 1 and 3 are completely independent: the
server that processes the request in step 3 does not need any
information that is not directly present in the request. To support this
decoupling, the JSON-RPC `id` MUST differ between the requests sent in
step 1 and step 3.

Note that both the `inputRequests` and `requestState` fields affect
only the client's next retry of the original request. They will not
be used for any other request that the client may be sending in parallel
(e.g., a tool list or even another tool call).
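
The client side of this workflow can be sketched as a loop that issues a fresh `id` on every attempt and keeps the retry fields local to one logical call. `Send`, `Fulfill`, `callWithRetries`, and the `maxRounds` limit are hypothetical additions for illustration, not part of this SEP or of an SDK.

```typescript
type JsonObject = Record<string, unknown>;

interface WireResult {
  resultType?: string;
  inputRequests?: JsonObject;
  requestState?: string;
  [key: string]: unknown;
}

// Hypothetical transport and input-gathering callbacks.
type Send = (id: number, method: string, params: JsonObject) => Promise<WireResult>;
type Fulfill = (requests: JsonObject) => Promise<JsonObject>;

let nextId = 1;

async function callWithRetries(
  send: Send,
  fulfill: Fulfill,
  method: string,
  originalParams: JsonObject,
  maxRounds = 10, // assumed safeguard against a server that never completes
): Promise<WireResult> {
  // Local to this call, so parallel requests never see these fields.
  let retryFields: JsonObject = {};
  for (let round = 0; round < maxRounds; round++) {
    // Every attempt gets a new JSON-RPC id.
    const result = await send(nextId++, method, {
      ...originalParams,
      ...retryFields,
    });
    if (result.resultType !== "input_required") {
      return result;
    }
    // Only the latest result determines the next retry.
    retryFields = {};
    if (result.inputRequests !== undefined) {
      retryFields.inputResponses = await fulfill(result.inputRequests);
    }
    if (result.requestState !== undefined) {
      retryFields.requestState = result.requestState; // echoed verbatim
    }
  }
  throw new Error(`No complete result after ${maxRounds} rounds`);
}
```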

<details>
  <summary>Click to expand Example Flow for Ephemeral Tools</summary>
  **Example Flow for Ephemeral Tools**

  Note: This is a contrived example, just to illustrate the flow.

  1. The client sends the initial call tool request:

  ```json theme={null}
  {
    "jsonrpc": "2.0",
    "id": 2,
    "method": "tools/call",
    "params": {
      "name": "get_weather",
      "arguments": {
        "location": "New York"
      }
    }
  }
  ```

  2. The server responds with an incomplete response, indicating that the
     client needs to respond to an elicitation request in order for the tool
     call to complete, and including request state to be passed back:

  ```json theme={null}
  {
    "jsonrpc": "2.0",
    "id": 2,
    "result": {
      "resultType": "input_required",
      "inputRequests": {
        "github_login": {
          "method": "elicitation/create",
          "params": {
            "mode": "form",
            "message": "Please provide your GitHub username",
            "requestedSchema": {
              "type": "object",
              "properties": {
                "name": {
                  "type": "string"
                }
              },
              "required": ["name"]
            }
          }
        }
      },
      "requestState": "foo"
    }
  }
  ```

  3. The client then retries the original tool call, this time including the
     response to the server's input request and the request state:

  ```json theme={null}
  {
    "jsonrpc": "2.0",
    "id": 3,
    "method": "tools/call",
    "params": {
      "name": "get_weather",
      "arguments": {
        "location": "New York"
      },
      "inputResponses": {
        "github_login": {
          "action": "accept",
          "content": {
            "name": "octocat"
          }
        }
      },
      "requestState": "foo"
    }
  }
  ```

  4. Finally, the server completes the tool call:

  ```json theme={null}
  {
    "jsonrpc": "2.0",
    "id": 3,
    "result": {
      "resultType": "complete",
      "content": [
        {
          "type": "text",
          "text": "Current weather in New York:\nTemperature: 72°F\nConditions: Partly cloudy"
        }
      ],
      "isError": false
    }
  }
  ```
</details>
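
On the server, the same handler serves both attempts and decides what to do purely from the request it receives. A minimal sketch of the `get_weather` flow, where `handleGetWeather`, the simplified types, the handling of a declined elicitation, and the placeholder output text are assumptions; it omits `requestState` because it has nothing to carry between attempts.

```typescript
// Simplified stand-ins for the schema types.
interface ElicitResult {
  action: "accept" | "decline" | "cancel";
  content?: Record<string, unknown>;
}
interface WeatherParams {
  arguments: { location: string };
  inputResponses?: Record<string, ElicitResult>;
}
type ToolResult =
  | { resultType: "input_required"; inputRequests: Record<string, unknown> }
  | {
      resultType: "complete";
      content: { type: "text"; text: string }[];
      isError: boolean;
    };

function handleGetWeather(params: WeatherParams): ToolResult {
  const login = params.inputResponses?.["github_login"];
  const username = login?.content?.["name"];
  if (login === undefined || (login.action === "accept" && typeof username !== "string")) {
    // First attempt or missing answer: ask for the username and end this request.
    return {
      resultType: "input_required",
      inputRequests: {
        github_login: {
          method: "elicitation/create",
          params: {
            mode: "form",
            message: "Please provide your GitHub username",
            requestedSchema: {
              type: "object",
              properties: { name: { type: "string" } },
              required: ["name"],
            },
          },
        },
      },
    };
  }
  if (login.action !== "accept") {
    // Assumption: a declined answer ends the call with an error.
    const text = "A GitHub username is required.";
    return { resultType: "complete", content: [{ type: "text", text }], isError: true };
  }
  // Placeholder: a real tool would look up the weather here.
  const text = `Weather in ${params.arguments.location} for ${username}`;
  return { resultType: "complete", content: [{ type: "text", text }], isError: false };
}
```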

#### Real-World Example for Ephemeral Workflow

This example demonstrates how `requestState` enables a multi-round-trip
elicitation flow driven by [Azure DevOps custom
rules](https://learn.microsoft.com/en-us/azure/devops/organizations/settings/work/custom-rules?view=azure-devops).
The scenario involves an `update_work_item` tool that transitions a Bug
work item to "Resolved." ADO custom rules require specific fields when
certain state transitions occur, and the server uses iterative
elicitation to gather them. It accumulates context in `requestState`
across rounds so that the final update can be executed without any
server-side storage.

<details>
  <summary>Click to expand ADO Custom Rules Example</summary>

  **Background — ADO Custom Rules in effect:**

  * *Rule 1:* When State changes to "Resolved" → require the "Resolution"
    field (e.g., Fixed, Won't Fix, Duplicate, By Design).
  * *Rule 2:* When Resolution is "Duplicate" → require the "Duplicate Of"
    field (a link to the original work item).

  ##### Round 1 — Tool call triggers state change, server elicits Resolution

  1. The client invokes the `update_work_item` tool to resolve Bug #4522:

  ```json theme={null}
  {
    "jsonrpc": "2.0",
    "id": 1,
    "method": "tools/call",
    "params": {
      "name": "update_work_item",
      "arguments": {
        "workItemId": 4522,
        "fields": { "System.State": "Resolved" }
      }
    }
  }
  ```

  2. The server recognizes that setting State to "Resolved" triggers
     Rule 1, which requires a Resolution value. Rather than failing the
     call, the server returns an incomplete response with an elicitation
     request. No `requestState` is needed yet, since the original tool
     call arguments will be re-sent on retry:

  ```json theme={null}
  {
    "jsonrpc": "2.0",
    "id": 1,
    "result": {
      "resultType": "input_required",
      "inputRequests": {
        "resolution": {
          "method": "elicitation/create",
          "params": {
            "message": "Resolving Bug #4522 requires a resolution. How was this bug resolved?",
            "requestedSchema": {
              "type": "object",
              "properties": {
                "resolution": {
                  "type": "string",
                  "enum": ["Fixed", "Won't Fix", "Duplicate", "By Design"],
                  "description": "Resolution type for this bug"
                }
              },
              "required": ["resolution"]
            }
          }
        }
      }
    }
  }
  ```

  3. The user selects "Duplicate". The client retries the original tool
     call with the elicitation response:

  ```json theme={null}
  {
    "jsonrpc": "2.0",
    "id": 2,
    "method": "tools/call",
    "params": {
      "name": "update_work_item",
      "arguments": {
        "workItemId": 4522,
        "fields": { "System.State": "Resolved" }
      },
      "inputResponses": {
        "resolution": {
          "action": "accept",
          "content": { "resolution": "Duplicate" }
        }
      }
    }
  }
  ```

  ##### Round 2 — Resolution triggers another rule, server elicits Duplicate Of

  4. The server merges the user's response and sees that Resolution =
     "Duplicate" triggers Rule 2, requiring a "Duplicate Of" link. It
     returns another incomplete response, this time encoding the
     already-gathered resolution in `requestState` so it is available
     regardless of which server instance handles the next retry:

  ```json theme={null}
  {
    "jsonrpc": "2.0",
    "id": 2,
    "result": {
      "resultType": "input_required",
      "inputRequests": {
        "duplicate_of": {
          "method": "elicitation/create",
          "params": {
            "message": "Since this is a duplicate, which work item is the original?",
            "requestedSchema": {
              "type": "object",
              "properties": {
                "duplicateOfId": {
                  "type": "number",
                  "description": "Work item ID of the original bug"
                }
              },
              "required": ["duplicateOfId"]
            }
          }
        }
      },
      "requestState": "eyJyZXNvbHV0aW9uIjoiRHVwbGljYXRlIn0..."
    }
  }
  ```

  5. The user provides the original work item ID. The client retries the
     tool call, echoing back the `requestState` and including the new
     elicitation response:

  ```json theme={null}
  {
    "jsonrpc": "2.0",
    "id": 3,
    "method": "tools/call",
    "params": {
      "name": "update_work_item",
      "arguments": {
        "workItemId": 4522,
        "fields": { "System.State": "Resolved" }
      },
      "inputResponses": {
        "duplicate_of": {
          "action": "accept",
          "content": { "duplicateOfId": 4301 }
        }
      },
      "requestState": "eyJyZXNvbHV0aW9uIjoiRHVwbGljYXRlIn0..."
    }
  }
  ```

  ##### Final — Server completes the update

  6. The server decodes the `requestState` (which contains the
     resolution), reads the `inputResponses` (which contain the
     duplicate ID), and now has all required fields. It completes the
     tool call:

  ```json theme={null}
  {
    "jsonrpc": "2.0",
    "id": 3,
    "result": {
      "resultType": "complete",
      "content": [
        {
          "type": "text",
          "text": "Bug #4522 resolved as Duplicate of Bug #4301. State set to Resolved and duplicate link created."
        }
      ],
      "isError": false
    }
  }
  ```

  **Key takeaway:** Across both elicitation rounds, the server held no
  in-memory or persisted state. The `requestState` field carried the
  accumulated context through the client, and any server instance could
  have handled any individual round.
</details>
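
All three rounds of this flow can be served by one stateless function. The sketch below assumes `requestState` is base64-encoded JSON holding the resolution; the helper names and simplified types are hypothetical, and the actual Azure DevOps update is left out.

```typescript
interface UpdateParams {
  arguments: { workItemId: number; fields: Record<string, string> };
  inputResponses?: Record<string, { action: string; content?: Record<string, unknown> }>;
  requestState?: string;
}
type UpdateResult =
  | { resultType: "input_required"; inputRequests: Record<string, unknown>; requestState?: string }
  | { resultType: "complete"; content: { type: "text"; text: string }[]; isError: boolean };

const RESOLUTIONS = ["Fixed", "Won't Fix", "Duplicate", "By Design"];

// Hypothetical helper: reads one field from an accepted elicitation.
function accepted(params: UpdateParams, key: string, field: string): unknown {
  const response = params.inputResponses?.[key];
  return response?.action === "accept" ? response.content?.[field] : undefined;
}

// Hypothetical helper: malformed state is treated as absent.
function savedResolution(state?: string): unknown {
  if (state === undefined) return undefined;
  try {
    return JSON.parse(atob(state))?.resolution;
  } catch {
    return undefined;
  }
}

// Hypothetical helper: builds a single-field elicitation request.
function elicit(message: string, field: string, schema: object) {
  const requestedSchema = { type: "object", properties: { [field]: schema }, required: [field] };
  return { method: "elicitation/create", params: { message, requestedSchema } };
}

function complete(text: string): UpdateResult {
  return { resultType: "complete", content: [{ type: "text", text }], isError: false };
}

function updateWorkItem(params: UpdateParams): UpdateResult {
  const { workItemId, fields } = params.arguments;
  if (fields["System.State"] !== "Resolved") {
    return complete(`Bug #${workItemId} updated.`);
  }

  // Rule 1: Resolved requires a Resolution. Decoded state is untrusted,
  // so it goes through the same check as a fresh answer.
  const resolution =
    accepted(params, "resolution", "resolution") ?? savedResolution(params.requestState);
  if (typeof resolution !== "string" || !RESOLUTIONS.includes(resolution)) {
    const request = elicit("How was this bug resolved?", "resolution", {
      type: "string",
      enum: RESOLUTIONS,
    });
    return { resultType: "input_required", inputRequests: { resolution: request } };
  }
  if (resolution !== "Duplicate") {
    return complete(`Bug #${workItemId} resolved as ${resolution}.`);
  }

  // Rule 2: Duplicate requires a link; carry the resolution forward.
  const duplicateOfId = accepted(params, "duplicate_of", "duplicateOfId");
  if (typeof duplicateOfId !== "number") {
    const request = elicit("Which work item is the original?", "duplicateOfId", {
      type: "number",
    });
    return {
      resultType: "input_required",
      inputRequests: { duplicate_of: request },
      requestState: btoa(JSON.stringify({ resolution })),
    };
  }
  return complete(`Bug #${workItemId} resolved as Duplicate of Bug #${duplicateOfId}.`);
}
```

For brevity, a declined elicitation simply causes the question to be asked again; a production tool would more likely end the call.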

#### Use Cases for Request State

The `requestState` field allows multiple round trips on the same
logical request. There are two main use cases for this.

##### Use Case 1: Rolling Upgrades

Let's say that you are doing a rolling upgrade of your horizontally
scaled server instances to deploy a new version of a tool implementation.
The old version had two input requests with keys "github_login" and
"google_login". The new version still uses the "github_login" input
request, but it replaces the "google_login" input request with a new
"microsoft_login" input request.

If the first request goes to an old version of the server but the second
attempt (which includes the input responses) goes to a new version,
then the server will see the result for "github_login", which it needs,
but it won't see a result for "microsoft_login".
(It will also see the result for "google_login", but it no longer needs
that, so it doesn't matter.) At this point, the server needs to send a
new input request for "microsoft_login", but it also doesn't want
to lose the answer it already received for "github_login", so it
would use the kind of state proposed in 1685 to retain that information
without having to store the state on the server side.

The workflow here would look like this:

1. Client sends tool call request that hits a server instance running
   the old version.
2. Server sends back an incomplete response indicating the input
   requests for "github_login" and "google_login".
3. Client sends a new tool call request that includes the responses to
   the input requests for "github_login" and "google_login". This
   time it hits a server instance running the new version.
4. Server sends back another incomplete response indicating the
   input request for "microsoft_login", which the client has not
   already provided. However, the response also includes request state
   containing the already-provided "github_login" response, so that the
   client does not need to prompt the user for the same information a
   second time.
5. Client sends a third tool call request that includes the response to
   the "microsoft_login" input request as well as echoing back the
   request state provided by the server in step 4.
6. Server now sees the "github_login" info in the request state and the
   "microsoft_login" info in the input responses, so the request
   contains everything the server needs to perform the tool call and
   send back a complete response.
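
The new version's logic in steps 4 and 6 amounts to merging saved and fresh answers, then asking only for what is still missing. A minimal sketch, assuming plain JSON state; `planRound` is hypothetical, and a real server would validate the state and bind login data to the authenticated user.

```typescript
type Answers = Record<string, unknown>;
type Plan =
  | { done: true; answers: Answers }
  | { done: false; missing: string[]; requestState: string };

// Hypothetical helper: decides whether another round trip is needed.
function planRound(
  required: readonly string[],
  inputResponses: Answers = {},
  requestState?: string,
): Plan {
  // Assumption: state is plain JSON; validation is omitted for brevity.
  const saved: Answers = requestState === undefined ? {} : JSON.parse(requestState);
  const known = new Map(Object.entries({ ...saved, ...inputResponses }));

  // Keep only what this version needs; stale keys are dropped.
  const answers: Answers = Object.fromEntries(
    required.filter((key) => known.has(key)).map((key) => [key, known.get(key)]),
  );
  const missing = required.filter((key) => !known.has(key));
  return missing.length === 0
    ? { done: true, answers }
    : { done: false, missing, requestState: JSON.stringify(answers) };
}

const newVersionKeys = ["github_login", "microsoft_login"];

// Step 4: answers meant for the old version reach the new version.
const step4 = planRound(newVersionKeys, {
  github_login: { action: "accept", content: { name: "octocat" } },
  google_login: { action: "accept", content: { name: "unused" } },
});
```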

##### Use Case 2: Load Shedding

Let's say that you have an MCP server instance that is processing many
tool calls and notices that it's too heavily loaded, so it wants to
move one of the ongoing tool calls to a different server instance.
However, it has already done a significant amount of processing on that
tool call, so it does not want to simply fail the call and have the
client start over from scratch on another server instance; instead, it
wants to preserve the state it has already accumulated, so that
whichever server instance resumes processing can pick up from where the
original server instance left off. This can be accomplished by sending
an incomplete response that contains request state but no input
requests.

The workflow here would look like this:

1. Client sends the original request, which the load balancers route
   to server instance A.
2. Server instance A does some of the computation before deciding that it
   needs to shed load. It sends an incomplete response with its
   accumulated state in the `requestState` field but without the
   `inputRequests` field.
3. Client retries the request with the `requestState` field attached.
   The load balancers route this request to server instance B.
4. Server instance B starts from the state it sees in the `requestState`
   field, picks up the computation where server instance A left off,
   and eventually returns a complete response.
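
The steps above can be sketched with a toy computation that sums the integers from 1 to `n`. The `sumTo` function, the `Progress` shape, and the `maxSteps` parameter (a stand-in for a real overload signal) are all hypothetical.

```typescript
interface Progress {
  next: number; // next integer to add
  total: number; // sum accumulated so far
}
type SumResult =
  | { resultType: "input_required"; requestState: string }
  | { resultType: "complete"; total: number };

function sumTo(n: number, maxSteps: number, requestState?: string): SumResult {
  const progress: Progress =
    requestState === undefined ? { next: 1, total: 0 } : JSON.parse(requestState);
  // The state came from the client, so check its shape before using it.
  if (!Number.isInteger(progress?.next) || !Number.isInteger(progress?.total)) {
    throw new Error("Invalid requestState");
  }

  let { next, total } = progress;
  for (let steps = 0; next <= n; steps++, next++) {
    if (steps === maxSteps) {
      // Shed load: state only, no inputRequests.
      return { resultType: "input_required", requestState: JSON.stringify({ next, total }) };
    }
    total += next;
  }
  return { resultType: "complete", total };
}

// Instance A stops after four steps; instance B resumes from its state.
const fromA = sumTo(10, 4);
const fromB =
  fromA.resultType === "input_required" ? sumTo(10, 100, fromA.requestState) : fromA;
```

The shape check does not stop a client from altering `total`, so state whose integrity matters would also need cryptographic protection.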

#### Protocol Requirements for Ephemeral Workflow

1. **Server Behavior:**
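   * Servers MAY respond to any supported client-initiated request (see
     [Server-Initiated Request Support for Client Requests](#server-initiated-request-support-for-client-requests))
     with an `InputRequiredResult`. This message MAY be sent either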
     as a standalone response or as the final message on an SSE stream,
     although implementations are encouraged to prefer the former.
     If using an SSE stream, servers MUST NOT send any message on the
     stream after the incomplete response message.
   * The `InputRequiredResult` MAY include an
     `inputRequests` field.
   * The `InputRequiredResult` MAY include a
     `requestState` field. If specified, this field is an opaque
     string that is meaningful only to the server. Servers are free to
     encode the state in any format (e.g., plain JSON, base64-encoded
     JSON, encrypted JWT, serialized binary, etc.).
   * If a request contains a `requestState` field, servers MUST always
     validate that state, as the client is an untrusted intermediary.
     If tampering is a concern, servers SHOULD encrypt the `requestState`
     field using an encryption algorithm of their choice (e.g., they can
     use AES-GCM or a signed JWT) to ensure both confidentiality and
     integrity. Note that there is also a risk of replaying/hijacking
     attacks, where an authenticated attacker resends state that was
     originally sent to a different user. Therefore, if the request
     state contains any data that is specific to the original user, the
     server MUST use some mechanism to cryptographically bind the data
     to the original user and MUST verify that the `requestState` data
     sent by the client is associated with the currently authenticated
     user. Servers using plaintext state MUST treat the decoded
     values as untrusted input and validate them the same way they would
     validate any client-supplied data.

2. **Client Behavior:**
   * If a client receives an `InputRequiredResult` message that
     contains the `inputRequests` field, the client
     MUST construct the requested input before retrying the original
     request. In contrast, if the message does *not* contain the
     `inputRequests` field, the client MAY retry the original
     request immediately.
   * If a client receives an `InputRequiredResult` message
     that contains the `requestState` field, it MUST echo back the
     exact value of that field when retrying the original request.
     Clients MUST NOT inspect, parse, modify, or make any assumptions
     about the `requestState` contents. If the `InputRequiredResult` does
     not contain a `requestState` field, the client MUST NOT include one
     in the retry.
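
One way a client might satisfy these rules is a retry loop like the sketch below. The `send` and `fulfill` callbacks, the `max_rounds` cap, and the scripted server are hypothetical, and `requestState` is assumed to sit in `params` next to `inputResponses`.

```python
import itertools

_ids = itertools.count(1)


def call_with_retries(send, fulfill, method, params, max_rounds=10):
    """Hypothetical helper: retries until the result is not input_required."""
    extra = {}
    for _ in range(max_rounds):  # the cap is an assumption, not in the SEP
        request = {"jsonrpc": "2.0", "id": next(_ids), "method": method,
                   "params": {**params, **extra}}
        response = send(request)
        if "error" in response:
            raise RuntimeError(response["error"])
        result = response["result"]
        if result.get("resultType") != "input_required":
            return result

        # Rebuild from scratch so a stale requestState is never resent.
        extra = {}
        if "inputRequests" in result:
            extra["inputResponses"] = {
                key: fulfill(req)
                for key, req in result["inputRequests"].items()
            }
        if "requestState" in result:
            # Echoed verbatim; the client never parses it.
            extra["requestState"] = result["requestState"]
    raise RuntimeError("too many input_required rounds")


# Hypothetical scripted server: asks for input once, then completes.
sent = []
replies = iter([
    {"resultType": "input_required", "requestState": "opaque-1",
     "inputRequests": {"github_login": {"method": "elicitation/create"}}},
    {"resultType": "complete", "content": []},
])


def fake_send(request):
    sent.append(request)
    return {"jsonrpc": "2.0", "id": request["id"], "result": next(replies)}


final = call_with_retries(
    fake_send,
    lambda req: {"action": "accept", "content": {"name": "alice"}},
    "tools/call",
    {"name": "get_weather", "arguments": {"location": "New York"}},
)
```

Each retry is a new request with a new `id`, and the extra fields come only from the most recent `InputRequiredResult`.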

### Persistent Tool Workflow

The persistent tool workflow builds on [`Tasks`](https://modelcontextprotocol.io/specification/draft/basic/utilities/tasks), which already provide a mechanism for this: the `input_required` Task Status allows the server to indicate that additional information is needed to finish processing the task.

The workflow for `Tasks` is as follows:

1. Server sets Task Status to `input_required`. The server can pause
   processing the request at this point.
2. Client retrieves the Task Status by calling `tasks/get` and sees that more information is needed.
3. Client calls `tasks/result`.
4. Server returns the `InputRequests` object.
5. Client sends a `tasks/input_response` request that includes an `InputResponses` object along with the `Task` metadata field.
6. Server sets Task Status back to `working` and resumes processing.

```mermaid theme={null}
sequenceDiagram
    participant U as User
    participant C as Client
    participant S as Server (Stateful)
    C->>S: tools/call (id: 1, task config)
    S-->>C: Result (id: 1, taskId, status: working)

    note over C,S: Client polls for status
    C->>S: tasks/get (id: 2, taskId)
    S-->>C: Result (id: 2, status: input_required)

    C->>S: tasks/result (id: 3, taskId)
    S-->>C: Result (id: 3, inputRequests)

    C->>U: Prompts user for input
    U-->>C: Provides responses

    C->>S: tasks/input_response (id: 4, taskId, inputResponses)
    S-->>C: Result (id: 4, acknowledged)

    note over C,S: Processing resumes, Client polls
    C->>S: tasks/get (id: 5, taskId)
    S-->>C: Result (id: 5, status: completed)

    C->>S: tasks/result (id: 6, taskId)
    S-->>C: Result (id: 6, final content)
```

Since `Tasks` have state associated with them and are likely to be longer running and more costly to compute, the request for more information does not end the originally requested operation (e.g., the tool call). Instead, the server can resume processing once the necessary information is provided.

To align with MRTR semantics, the server will respond to the `tasks/result` request with an `InputRequests` object; the request and its response share the same JSON-RPC `id`. When the client replies with an `InputResponses` object, it sends a new client request with a new JSON-RPC `id`, which therefore needs a new method name. We propose `tasks/input_response`.
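
A minimal sketch of the server side of this workflow, assuming an echo tool that needs one string from the user. The `EchoTaskServer` class, its in-memory store, and the `step` method (standing in for a background worker) are hypothetical; timestamps, TTLs, and error responses are left out.

```python
RELATED_TASK = "io.modelcontextprotocol/related-task"
ECHO_INPUT = {
    "method": "elicitation/create",
    "params": {
        "mode": "form",
        "message": "Please provide the input string to echo back",
        "requestedSchema": {"type": "object",
                            "properties": {"input": {"type": "string"}},
                            "required": ["input"]},
    },
}


class EchoTaskServer:
    """Hypothetical stateful server; a dict stands in for durable storage."""

    def __init__(self):
        self.tasks = {}

    def create(self, task_id):
        self.tasks[task_id] = {"status": "working", "input": None}

    def step(self, task_id):
        # Stand-in for a background worker: pause for input, or finish.
        task = self.tasks[task_id]
        if task["status"] == "working":
            missing = task["input"] is None
            task["status"] = "input_required" if missing else "completed"

    def handle(self, request):
        method, params = request["method"], request["params"]
        if method == "tasks/input_response":
            task_id = params["_meta"][RELATED_TASK]["taskId"]
        else:
            task_id = params["taskId"]
        task = self.tasks[task_id]
        meta = {RELATED_TASK: {"taskId": task_id}}

        if method == "tasks/get":
            result = {"taskId": task_id, "status": task["status"]}
        elif method == "tasks/result" and task["status"] == "input_required":
            result = {"resultType": "input_required", "_meta": meta,
                      "inputRequests": {"echo_input": ECHO_INPUT}}
        elif method == "tasks/result" and task["status"] == "completed":
            text = f"Echo: {task['input']}"
            result = {"resultType": "complete", "_meta": meta,
                      "content": [{"type": "text", "text": text}]}
        elif method == "tasks/input_response":
            answer = params["inputResponses"].get("echo_input", {})
            value = answer.get("content", {}).get("input")
            # Resume only on usable input; otherwise the status is unchanged.
            if (task["status"] == "input_required"
                    and answer.get("action") == "accept"
                    and isinstance(value, str)):
                task.update(input=value, status="working")
            result = {"_meta": meta}
        else:
            raise NotImplementedError(f"{method} not modeled in this sketch")
        return {"jsonrpc": "2.0", "id": request["id"], "result": result}


server = EchoTaskServer()
server.create("t1")
server.step("t1")
reply = server.handle({"id": 2, "method": "tasks/get",
                       "params": {"taskId": "t1"}})
print(reply["result"]["status"])  # prints input_required
```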

The workflow above and the example below do not use any of the optional Task Status Notifications, although this SEP does not preclude their use.

<details>
  <summary>Click to expand Example Flow for Persistent Tools</summary>

  The example below walks through the entire Task message flow for an Echo Tool that can request additional information from the client via Elicitation.

  1. **Client Request** to invoke EchoTool.

  ```json theme={null}
  {
    "jsonrpc": "2.0",
    "id": 1,
    "method": "tools/call",
    "params": {
      "name": "echo",
      "task": {
        "ttl": 60000
      }
    }
  }
  ```

  2. **Server Response** with a `Task`

  ```json theme={null}
  {
    "id": 1,
    "jsonrpc": "2.0",
    "result": {
      "task": {
        "taskId": "echo_dc792e24-01b5-4c0a-abcb-0559848ca3c5",
        "status": "working",
        "statusMessage": "Task has been created for echo tool invocation.",
        "createdAt": "2026-01-27T03:32:48.3148180Z",
        "lastUpdatedAt": "2026-01-27T03:32:48.3148180Z",
        "ttl": 60000,
        "pollInterval": 100
      }
    }
  }
  ```

  3. **Client Request** periodically checks the status of the `Task` using
     `tasks/get`.

  ```json theme={null}
  {
    "jsonrpc": "2.0",
    "id": 2,
    "method": "tasks/get",
    "params": {
      "taskId": "echo_dc792e24-01b5-4c0a-abcb-0559848ca3c5"
    }
  }
  ```

  4. **Server Response** with Task status `input_required`

  ```json theme={null}
  {
    "id": 2,
    "jsonrpc": "2.0",
    "result": {
      "taskId": "echo_dc792e24-01b5-4c0a-abcb-0559848ca3c5",
      "status": "input_required",
      "statusMessage": "Input Required to Proceed call tasks/result",
      "createdAt": "2026-01-27T03:38:07.7534643Z",
      "lastUpdatedAt": "2026-01-27T03:38:07.7534643Z",
      "ttl": 60000,
      "pollInterval": 100
    }
  }
  ```

  5. **Client Request** calls `tasks/result` to discover what input is
     required to proceed.

  ```json theme={null}
  {
    "jsonrpc": "2.0",
    "id": 3,
    "method": "tasks/result",
    "params": {
      "taskId": "echo_dc792e24-01b5-4c0a-abcb-0559848ca3c5"
    }
  }
  ```

  6. **Server Response** returns `inputRequests` to request additional input

  ```json theme={null}
  {
    "id": 3,
    "jsonrpc": "2.0",
    "result": {
      "resultType": "input_required",
      "inputRequests": {
        "echo_input": {
          "method": "elicitation/create",
          "params": {
            "mode": "form",
            "message": "Please provide the input string to echo back",
            "requestedSchema": {
              "type": "object",
              "properties": {
                "input": { "type": "string" }
              },
              "required": ["input"]
            }
          }
        }
      }
    },
    "_meta": {
      "io.modelcontextprotocol/related-task": {
        "taskId": "echo_dc792e24-01b5-4c0a-abcb-0559848ca3c5"
      }
    }
  }
  ```

  7. **Client Request** calls `tasks/input_response` after presenting the
     Elicitation to the user and collecting the input.

  ```json theme={null}
  {
    "jsonrpc": "2.0",
    "id": 4,
    "method": "tasks/input_response",
    "params": {
      "inputResponses": {
        "echo_input": {
          "action": "accept",
          "content": {
            "input": "Hello World!"
          }
        }
      },
      "_meta": {
        "io.modelcontextprotocol/related-task": {
          "taskId": "echo_dc792e24-01b5-4c0a-abcb-0559848ca3c5"
        }
      }
    }
  }
  ```

  8. **Server Response** should acknowledge receipt of the
     `tasks/input_response` message with a `JSONRPCResponse`. If the message
     was successfully received, a `JSONRPCResultResponse` is sent that includes the
     `taskId`. If an error occurs, a `JSONRPCErrorResponse` is sent. On success,
     the `Task` status changes to `working` and the server can proceed to
     complete the `Task` using the provided input.

  ```json theme={null}
  {
    "id": 4,
    "jsonrpc": "2.0",
    "result": {
      "_meta": {
        "io.modelcontextprotocol/related-task": {
          "taskId": "echo_dc792e24-01b5-4c0a-abcb-0559848ca3c5"
        }
      }
    }
  }
  ```

  9. **Client Request** continues to poll the Task status using `tasks/get`
     until the server responds with Task status `completed`.

  ```json theme={null}
  {
    "jsonrpc": "2.0",
    "id": 5,
    "method": "tasks/get",
    "params": {
      "taskId": "echo_dc792e24-01b5-4c0a-abcb-0559848ca3c5"
    }
  }
  ```

  10. **Server Response** with Task status `completed`

  ```json theme={null}
  {
    "id": 5,
    "jsonrpc": "2.0",
    "result": {
      "taskId": "echo_dc792e24-01b5-4c0a-abcb-0559848ca3c5",
      "status": "completed",
      "statusMessage": "Task has been completed successfully, call tasks/result",
      "createdAt": "2026-01-27T03:38:07.7534643Z",
      "lastUpdatedAt": "2026-01-27T03:38:08.1234567Z",
      "ttl": 60000,
      "pollInterval": 100
    }
  }
  ```

  11. **Client Request** calls `tasks/result` to get the final result of the
      `Task` from the server.

  ```json theme={null}
  {
    "id": 6,
    "jsonrpc": "2.0",
    "method": "tasks/result",
    "params": {
      "taskId": "echo_dc792e24-01b5-4c0a-abcb-0559848ca3c5"
    }
  }
  ```

  12. **Server Response** with the final result of the `Task`

  ```json theme={null}
  {
    "id": 6,
    "jsonrpc": "2.0",
    "result": {
      "resultType": "complete",
      "isError": false,
      "content": [
        {
          "type": "text",
          "text": "Echo: Hello World!"
        }
      ],
      "_meta": {
        "io.modelcontextprotocol/related-task": {
          "taskId": "echo_dc792e24-01b5-4c0a-abcb-0559848ca3c5"
        }
      }
    }
  }
  ```
</details>

#### Protocol Requirements for Persistent Workflow

1. **Server Behavior:**
   * Servers MAY respond to `tasks/get` by indicating that the task
     is in state `input_required`.
   * Servers MUST include an `inputRequests` field in the
     `tasks/result` response when the task is in state `input_required`.

2. **Client Behavior:**
   * When `tasks/get` shows state `input_required`, clients MUST call
     `tasks/result` to get the input requests. Clients SHOULD construct the results of those requests, and then call `tasks/input_response` with the input responses to provide the required input for the task.
   * Clients MAY choose not to fulfill the input requests, in which case they can cancel the task.
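
A client following these rules might drive a task roughly as sketched below. The `rpc` and `fulfill` callbacks and the scripted server are hypothetical; `pollInterval` is assumed to be in milliseconds, and cancellation is assumed to use the `tasks/cancel` method from the Tasks utility.

```python
import time

RELATED_TASK = "io.modelcontextprotocol/related-task"


def drive_task(rpc, task_id, fulfill):
    """Hypothetical helper. rpc(method, params) returns the result object;
    fulfill(request) returns a response, or None to decline."""
    ref = {"taskId": task_id}
    while True:
        info = rpc("tasks/get", ref)
        if info["status"] == "working":
            # Assumed: milliseconds, with an arbitrary 1000 ms default.
            time.sleep(info.get("pollInterval", 1000) / 1000)
        elif info["status"] == "input_required":
            pending = rpc("tasks/result", ref)
            if pending.get("resultType") != "input_required":
                return pending  # the task finished between the two calls
            responses = {key: fulfill(req)
                         for key, req in pending["inputRequests"].items()}
            if any(value is None for value in responses.values()):
                return rpc("tasks/cancel", ref)  # assumed method name
            rpc("tasks/input_response",
                {"inputResponses": responses, "_meta": {RELATED_TASK: ref}})
        else:
            # Any other status is treated as terminal in this sketch.
            return rpc("tasks/result", ref)


# Hypothetical scripted server replies, in call order.
calls = []
script = iter([
    {"status": "input_required"},
    {"resultType": "input_required",
     "inputRequests": {"echo_input": {"method": "elicitation/create"}}},
    {},
    {"status": "working", "pollInterval": 1},
    {"status": "completed"},
    {"resultType": "complete",
     "content": [{"type": "text", "text": "Echo: Hello World!"}]},
])


def fake_rpc(method, params):
    calls.append(method)
    return next(script)


result = drive_task(
    fake_rpc, "t1",
    lambda req: {"action": "accept", "content": {"input": "Hello World!"}},
)
print(result["content"][0]["text"])  # prints Echo: Hello World!
```

Because the loop returns to `tasks/get` after sending input, a server that still needs information can leave the status at `input_required` and the client will be asked again.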

### Interactions Between Ephemeral and Persistent Workflows

If a tool implementation needs the client to respond to a set of
input requests before it can even start processing but then later
needs to do persistent processing, it can start using the ephemeral
workflow and then switch to the persistent workflow by creating a task
at that point. This avoids the need for the server to store state until
it actually has the information needed to start processing the request.
This workflow would look like this:

1. Client sends a tool call request with task metadata.
2. Server sends back an `InputRequiredResult` containing `inputRequests`, indicating that more information is needed to process the request. This terminates the original request.
3. Client sends a new tool call request, completely independent of the
   original one, which includes the `inputResponses` object along with the task metadata.
4. Server sends back a task ID, indicating that it will be processing the
   request in the background. All subsequent interaction will be done
   via the Tasks API.

Note that the opposite is not true: Once a tool implementation returns a
task, it has committed to storing state on the server side for the
duration of the task, and there is no way to transition back to the
ephemeral model. All subsequent interactions must be performed via the
Tasks API.
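
The switch from the ephemeral to the persistent workflow might look like the sketch below, which writes nothing to storage until the input has arrived. The `build_report` tool, the `report_title` key, and the `task_store` dict are hypothetical.

```python
import uuid

task_store = {}  # hypothetical stand-in for durable task storage

TITLE_REQUEST = {
    "method": "elicitation/create",
    "params": {
        "mode": "form",
        "message": "Please provide a title for the report",
        "requestedSchema": {"type": "object",
                            "properties": {"title": {"type": "string"}},
                            "required": ["title"]},
    },
}


def build_report(params):
    """Hypothetical tool: ephemeral until input arrives, then a task."""
    answer = params.get("inputResponses", {}).get("report_title", {})
    title = answer.get("content", {}).get("title")
    if answer.get("action") != "accept" or not isinstance(title, str):
        # Ephemeral phase: nothing is stored. For brevity, a declined
        # answer is simply requested again.
        return {"resultType": "input_required",
                "inputRequests": {"report_title": TITLE_REQUEST}}

    # Persistent phase: the server now owns state for the task's lifetime.
    task_id = str(uuid.uuid4())
    task_store[task_id] = {"status": "working", "title": title}
    return {"task": {"taskId": task_id, "status": "working",
                     "ttl": params["task"]["ttl"]}}


call = {"name": "build_report", "task": {"ttl": 60000}}
first = build_report(call)
stored_after_first = len(task_store)
second = build_report({**call, "inputResponses": {
    "report_title": {"action": "accept", "content": {"title": "Q1"}}}})
print(stored_after_first, len(task_store))  # prints 0 1
```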

### Guidance for Error Handling

This section provides implementation guidance for error handling in scenarios where the client provides unexpected or malformed data in the `inputResponses` object.

As with any received request, the server SHOULD validate that the data provided by the client is a valid `inputResponses` object and that the information inside can be correctly parsed. Protocol errors that prevent the request from being processed, such as malformed JSON, an invalid schema, or an internal server error, should return a `JSONRPCErrorResponse` with an appropriate error code and message.

If additional parameters are provided in the `inputResponses` object, the server SHOULD treat them as optional parameters. Therefore, it SHOULD ignore any unexpected information in the `inputResponses` object that it does not recognize or need.

The client may also fail to send all the information requested in previous `inputRequests`. If the missing information is necessary for the server to process the request, then it SHOULD respond with a new `InputRequiredResult`.

We discussed returning a specific application-level error code; however, the client may not have enough information to recover in all scenarios. Therefore, we decided to rely on the existing mechanics of requesting more input via `InputRequiredResult`, so that a client can always recover by having the server request the necessary information again.

Malicious clients could intentionally send incorrect information in the `inputResponses` object and generate load on the server by causing it to repeatedly request the same information. However, this concern is not new to this workflow, since malicious clients could already generate load by sending malformed requests. Server implementers can use standard techniques like rate limiting and throttling to protect themselves from such attacks.

In the ephemeral workflow, handling missing input would look like the following:

1. The client retries the original tool call, this time including the `inputResponses` object, but that object is missing required information that the server needs to process the request.

```json theme={null}
{
  "jsonrpc": "2.0",
  "id": 3,
  "method": "tools/call",
  "params": {
    "name": "get_weather",
    "arguments": {
      "location": "New York"
    },
    "inputResponses": {
      "not_requested_info": {
        "action": "accept",
        "content": {
          "not_requested_param_name": "Information the server did not request"
        }
      }
    }
  }
}
```

2. The server responds with an incomplete response, indicating that the client needs to respond to an elicitation request in order for the tool call to complete, and including request state to be passed back:

```json theme={null}
{
  "jsonrpc": "2.0",
  "id": 2,
  "result": {
    "resultType": "input_required",
    "inputRequests": {
      "github_login": {
        "method": "elicitation/create",
        "params": {
          "mode": "form",
          "message": "Please provide your GitHub username",
          "requestedSchema": {
            "type": "object",
            "properties": {
              "name": {
                "type": "string"
              }
            },
            "required": ["name"]
          }
        }
      }
    }
  }
}
```

In the persistent workflow, this would look like the following:

Step 7 from above: **Client Request**. The client mistakenly or maliciously sends unexpected but well-formed data to the server in response to the input request.

```json theme={null}
{
  "jsonrpc": "2.0",
  "id": 4,
  "method": "tasks/input_response",
  "params": {
    "inputResponses": {
      "echo_input": {
        "action": "accept",
        "content": {
          "not_requested_parameter": "Information the server did not request."
        }
      }
    },
    "_meta": {
      "io.modelcontextprotocol/related-task": {
        "taskId": "echo_dc792e24-01b5-4c0a-abcb-0559848ca3c5"
      }
    }
  }
}
```

Step 8 from above: **Server Response**. The server acknowledges receipt of the response by sending a `JSONRPCResultResponse`. However, since the response is missing required information, the server does not proceed with processing the task and leaves the Task status as `input_required`. The next time the client calls `tasks/result`, the server responds with `inputRequests` asking for the necessary information again.

```json theme={null}
{
  "id": 4,
  "jsonrpc": "2.0",
  "result": {
    "_meta": {
      "io.modelcontextprotocol/related-task": {
        "taskId": "echo_dc792e24-01b5-4c0a-abcb-0559848ca3c5"
      }
    }
  }
}
```
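
For the ephemeral workflow, the three cases above (malformed, unexpected, and missing data) could be combined as in this sketch. The `check_input_responses` helper is hypothetical, the error reply uses the JSON-RPC `-32602` (Invalid params) code, and only the presence of `required` fields is checked rather than the full JSON Schema.

```python
INVALID_PARAMS = -32602  # JSON-RPC code


def check_input_responses(request, needed):
    """Hypothetical helper. Returns (responses, None) if processing can
    continue, or (None, reply) if `reply` should be sent instead."""
    envelope = {"jsonrpc": "2.0", "id": request["id"]}
    responses = request["params"].get("inputResponses", {})

    # Malformed data: a protocol error.
    if not isinstance(responses, dict) or any(
        key in responses and not isinstance(responses[key], dict)
        for key in needed
    ):
        error = {"code": INVALID_PARAMS, "message": "Invalid inputResponses"}
        return None, {**envelope, "error": error}

    # Missing data: ask again. This helper keeps no requestState,
    # so it repeats every needed request.
    missing = []
    for key, input_request in needed.items():
        schema = input_request["params"]["requestedSchema"]
        content = responses.get(key, {}).get("content")
        if not isinstance(content, dict) or any(
            name not in content for name in schema.get("required", [])
        ):
            missing.append(key)
    if missing:
        result = {"resultType": "input_required", "inputRequests": needed}
        return None, {**envelope, "result": result}

    # Unexpected data: keys the server did not request are dropped.
    return {key: responses[key] for key in needed}, None


needed = {"github_login": {
    "method": "elicitation/create",
    "params": {
        "mode": "form",
        "message": "Please provide your GitHub username",
        "requestedSchema": {
            "type": "object",
            "properties": {"name": {"type": "string"}},
            "required": ["name"],
        },
    },
}}
request = {"id": 3, "params": {"inputResponses": {
    "not_requested_info": {"action": "accept", "content": {}}}}}
responses, reply = check_input_responses(request, needed)
print(list(reply["result"]["inputRequests"]))  # prints ['github_login']
```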

## Rationale

We considered a bidirectional stream approach to replace SSE streams.
However, that approach would have made the wire protocol more
complicated (e.g., it would have required HTTP/2 or HTTP/3). Also, it
would not have eliminated problems for environments that cannot support
long-lived connections, nor would it have addressed fault tolerance
issues.

There was discussion about whether the input requests should be a
map or just a single object, possibly leveraging some field inside of
the requests (e.g., the elicitation ID) to differentiate between them.
We decided that the map makes sense, since it structurally guarantees
the uniqueness of keys, which removes the need for explicit conflict
checks in SDKs and applications.
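
A small sketch of the difference, assuming a hypothetical alternative in which requests are told apart by an embedded ID field. Both helper functions and the `elicitationId` field name are illustrative only.

```python
def index_by_embedded_id(requests):
    """Hypothetical alternative: uniqueness must be checked explicitly."""
    index = {}
    for request in requests:
        key = request["elicitationId"]  # illustrative field name
        if key in index:
            raise ValueError(f"duplicate id: {key}")
        index[key] = request
    return index


def pair_by_map_key(input_requests, input_responses):
    """Map form: a dict cannot hold the same key twice, so no check is
    needed. Unanswered requests are paired with None."""
    return {key: (request, input_responses.get(key))
            for key, request in input_requests.items()}


pairs = pair_by_map_key(
    {"github_login": {"method": "elicitation/create"}},
    {"github_login": {"action": "accept", "content": {"name": "alice"}}},
)
print(pairs["github_login"][1]["action"])  # prints accept
```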

In the persistent workflow, we considered including the input requests
directly in the `tasks/get` response, rather than requiring the client
to see the `input_required` status and then call `tasks/result` to get
the input requests. We decided to keep those two things separate in
deference to implementations that use separate infrastructure for task
state and for the actual tool implementation; the idea is that the
`tasks/get` call should have a consistent latency profile, regardless of
what the task state actually is. We recognize that this requires an
extra round-trip to the server, but we can optimize this in the future
if it becomes a problem.

## Backward Compatibility

Today, many SDKs support elicitation in an inline but asynchronous fashion: the tool waits for
the elicitation response before sending the tool call response on the original SSE stream. This works for MCP Servers that run as a single process or can ensure sticky routing of requests.

```python theme={null}
def my_tool():
  do_work()
  await elicit_more_info()
  do_more_work()
  return tool_result
```

SDKs MAY continue to support this style of elicitation for existing tools and for backwards compatibility; however, they SHOULD mark this pattern as legacy/deprecated.

Moving forward, examples and SDKs need to support the new style of elicitation, where the code cannot assume that the same process handles both tool calls. This programming model is less appealing, but it ensures that MCP Servers can go from a single-process stdio MCP Server to a multi-process remote MCP Server without major rewrites, and that we have a single recommended way to do elicitation.

```python theme={null}
def my_tool(request):
  if(request.requestState):
      state = decode(request.requestState)
  if(request.inputResponses):
      additionalInfo = decode(request.inputResponses)

  do_work(state, additionalInfo)
  if(more_info_needed):
    return IncompleteResponse();
  else
    do_more_work()
    return tool_result
```
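
A runnable sketch of this style, assuming a hypothetical tool that asks for two logins in sequence and carries the first answer forward in `requestState`. The `STEPS` list, the `elicit` and `accept` helpers, and the plain JSON state format are illustrative only.

```python
import json

STEPS = ["github_login", "microsoft_login"]  # hypothetical input sequence


def elicit(key):
    # Hypothetical helper that builds a form elicitation request.
    return {"method": "elicitation/create", "params": {
        "mode": "form",
        "message": f"Please provide your name for {key}",
        "requestedSchema": {"type": "object",
                            "properties": {"name": {"type": "string"}},
                            "required": ["name"]},
    }}


def login_tool(params):
    # All progress comes from the request; nothing lives in the process.
    # Plain JSON keeps the sketch short; a real server must validate it.
    state = json.loads(params.get("requestState", "{}"))
    for key, response in params.get("inputResponses", {}).items():
        name = response.get("content", {}).get("name")
        if key in STEPS and response.get("action") == "accept" and name:
            state[key] = name

    for key in STEPS:
        if key not in state:
            return {"resultType": "input_required",
                    "inputRequests": {key: elicit(key)},
                    "requestState": json.dumps(state)}

    text = ", ".join(state[key] for key in STEPS)
    return {"resultType": "complete",
            "content": [{"type": "text", "text": text}]}


def accept(key, name):
    # Hypothetical helper that builds the client's inputResponses.
    return {key: {"action": "accept", "content": {"name": name}}}


r1 = login_tool({})
r2 = login_tool({"requestState": r1["requestState"],
                 "inputResponses": accept("github_login", "alice-gh")})
r3 = login_tool({"requestState": r2["requestState"],
                 "inputResponses": accept("microsoft_login", "alice-ms")})
print(r3["content"][0]["text"])  # prints alice-gh, alice-ms
```

Since `login_tool` reads no shared variables that change between calls, each of the three calls could be served by a different process.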

Another option we considered was to offer two separate programming models that developers could choose between based on their MCP Server deployment (single-process or multi-process), which would have preserved the await semantics. However, this would have added complexity to the developer experience and made it more difficult for developers to switch between single-process and multi-process deployments.

## Security Implications

Because `requestState` passes through the client, malicious or
compromised clients could attempt to modify it to alter server behavior,
bypass authorization checks, or corrupt server logic. To mitigate this,
we require servers to validate this state as described in the protocol
requirements above.
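
One possible way to detect tampering and bind state to a user is sketched below. It swaps in HMAC-SHA256 so that only the standard library is needed, which gives integrity but not confidentiality; state that must stay secret would need encryption such as AES-GCM. The `seal` and `unseal` helpers, the token layout, and the expiry field are assumptions, not part of this SEP.

```python
import base64
import hashlib
import hmac
import json
import secrets
import time


def _tag(key, body):
    return hmac.new(key, body.encode(), hashlib.sha256).hexdigest()


def seal(state, user_id, key, ttl_seconds=300):
    """Hypothetical token layout: base64url(payload) + '.' + hex HMAC."""
    payload = {"sub": user_id, "exp": time.time() + ttl_seconds,
               "state": state}
    body = base64.urlsafe_b64encode(json.dumps(payload).encode()).decode()
    return f"{body}.{_tag(key, body)}"


def unseal(token, user_id, key):
    body, _, tag = token.rpartition(".")
    # Verify the tag in constant time before parsing anything.
    if not hmac.compare_digest(tag.encode(), _tag(key, body).encode()):
        raise ValueError("requestState failed integrity check")
    payload = json.loads(base64.urlsafe_b64decode(body))
    # Reject state that was issued to a different authenticated user.
    if payload["sub"] != user_id:
        raise ValueError("requestState belongs to another user")
    # The expiry (an assumption) limits how long a token can be replayed.
    if time.time() > payload["exp"]:
        raise ValueError("requestState expired")
    return payload["state"]


# Demo key; in practice every server instance would need the same key.
key = secrets.token_bytes(32)
token = seal({"step": 2}, "alice", key)
print(unseal(token, "alice", key))  # prints {'step': 2}
```

The `user_id` passed to `unseal` should come from the server's own authentication of the current request, never from the request parameters.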

## Reference Implementation

TBD

### Acknowledgments

Thanks to Luca Chang (@LucaButBoring) for his valuable input on how to
integrate input requests into Tasks.