# SEP-2468: Recommend Issuer (iss) Parameter in MCP Auth Responses
Source: https://modelcontextprotocol.io/seps/2468-recommend-issuer-claim-for-auth

> [!NOTE]
>
> This SEP has reached Final status and is preserved as a historical record of
> the design as accepted. Changes made to the protocol after finalization are
> not reflected here. Refer to the [current
> specification](/specification/latest) and its changelog for authoritative
> requirements.

| Field | Value |
| - | - |
| **SEP** | 2468 |
| **Title** | Recommend Issuer (iss) Parameter in MCP Auth Responses |
| **Status** | Final |
| **Type** | Standards Track |
| **Created** | 2026-03-25 |
| **Author(s)** | Emily Lauber ([@EmLauber](https://github.com/EmLauber)) |
| **Sponsor** | [@pcarleton](https://github.com/pcarleton) |
| **PR** | [#2468](https://github.com/modelcontextprotocol/modelcontextprotocol/pull/2468) |

***

## Abstract

This SEP recommends that authorization servers include an explicit issuer (`iss`) parameter in Model Context Protocol (MCP) authorization responses, and requires clients to validate it, in order to mitigate authorization mix-up attacks. Binding each authorization response to a specific authorization server identity lets MCP clients reliably detect and reject responses from an unexpected issuer, improving protocol robustness in environments with multiple identity providers (IdPs). This SEP follows [RFC 9207](https://datatracker.ietf.org/doc/rfc9207/).

## Motivation

The Model Context Protocol increasingly operates in environments where multiple authorization servers, identity providers, and intermediaries coexist. In such environments, OAuth mix-up attacks become a realistic threat. In a mix-up attack, an attacker causes a client to associate an authorization response with the wrong authorization server, potentially leading to token leakage or privilege escalation.

OAuth specifications describe two mitigations for mix-up attacks: requiring the issuer (`iss`) parameter, or using a unique `redirect_uri` for each issuer a client interacts with. A unique `redirect_uri` per issuer is not possible with Client ID Metadata Documents (CIMD, the recommended registration approach) and is operationally expensive with Dynamic Client Registration (DCR). This SEP therefore recommends that MCP environments use the issuer mitigation.

Requiring an explicit `iss` parameter in MCP authorization responses provides a simple, interoperable, and well-understood mechanism to bind responses to the correct authorization server and prevent mix-up attacks by construction. However, not every authorization server sends the issuer parameter. This SEP therefore proposes that clients MUST validate the issuer when it is provided, and that authorization servers supporting MCP scenarios SHOULD send it. Future SEPs and releases may change the SHOULD to a MUST.

## Specification

### Issuer Parameter Requirement

MCP authorization servers SHOULD include an issuer (`iss`) parameter in authorization responses, including error responses, as defined in [RFC 9207](https://datatracker.ietf.org/doc/html/rfc9207#section-2). Authorization servers that do so MUST advertise it by setting `authorization_response_iss_parameter_supported: true` in their authorization server metadata.
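
As a non-normative illustration, the sketch below shows one way a server could attach `iss` to both success and error redirects and advertise that behavior in its metadata. The URLs, the `code` and `state` values, and the `authorization_redirect` helper are hypothetical, and the metadata is trimmed to the two fields relevant here.

```python
from urllib.parse import urlencode

# Hypothetical client callback and issuer, chosen for illustration only.
REDIRECT_URI = "https://client.example.org/callback"

# Excerpt of authorization server metadata; real documents carry more fields.
METADATA = {
    "issuer": "https://as.example.com",
    "authorization_response_iss_parameter_supported": True,
}


def authorization_redirect(redirect_uri: str, params: dict) -> str:
    """Hypothetical helper: append params plus `iss` to the redirect URI."""
    # `iss` is read from the metadata so the two values cannot drift apart.
    query = urlencode({**params, "iss": METADATA["issuer"]})
    # Preserve any query component already present in the redirect URI.
    separator = "&" if "?" in redirect_uri else "?"
    return f"{redirect_uri}{separator}{query}"


success = authorization_redirect(REDIRECT_URI, {"code": "abc123", "state": "xyz"})
failure = authorization_redirect(REDIRECT_URI, {"error": "access_denied", "state": "xyz"})

print(success)
# https://client.example.org/callback?code=abc123&state=xyz&iss=https%3A%2F%2Fas.example.com
```

Routing success and error responses through the same helper makes it harder to omit `iss` on the error path.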

The `iss` parameter MUST:

* Exactly match the issuer identifier advertised via metadata discovery
* Be a URL that uses the `https` scheme without query or fragment components ([RFC 8414 Section 2](https://datatracker.ietf.org/doc/html/rfc8414#section-2))
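
These two constraints can be sketched as a single predicate. This is a minimal, non-normative check; the function name and example URLs are hypothetical, and requiring a non-empty host is an added assumption.

```python
from urllib.parse import urlsplit


def is_conforming_iss(iss: str, advertised_issuer: str) -> bool:
    """Hypothetical check of the two constraints on the `iss` value."""
    # Constraint 1: exact match with the issuer advertised in metadata.
    if iss != advertised_issuer:
        return False
    # Constraint 2: no query or fragment. Scanning for the delimiters also
    # catches empty components such as a trailing "?" or "#".
    if "?" in iss or "#" in iss:
        return False
    parts = urlsplit(iss)
    # https scheme; the non-empty host requirement is an assumption.
    return parts.scheme == "https" and bool(parts.netloc)


tenant = "https://as.example.com/tenant1"  # hypothetical issuer with a path
print(is_conforming_iss(tenant, tenant))  # True
print(is_conforming_iss("http://as.example.com", "http://as.example.com"))  # False
```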

### Client Validation Requirements

MCP clients MUST validate the `iss` parameter in authorization responses by:

* Determining the expected issuer for the authorization request
* Comparing the received `iss` value against the expected issuer
* Rejecting the authorization response if the values do not match exactly

If issuer validation fails, the client **MUST** treat the response as invalid and abort the authorization flow.
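
The steps above can be sketched as a callback handler. This is a non-normative example that assumes the response arrives in the query string and that the expected issuer was recorded earlier. The names and URLs are hypothetical, rejecting a repeated `iss` is an added assumption, and the handling of a missing `iss` follows the behavior described under Reference Implementation. Other checks, such as `state` validation, are left out.

```python
from urllib.parse import parse_qs, urlsplit


class AuthorizationAborted(Exception):
    """Hypothetical error signalling that the flow must not continue."""


def handle_callback(callback_url: str, expected_issuer: str, iss_advertised: bool) -> str:
    """Hypothetical handler: validate `iss`, then return the authorization code."""
    # parse_qs decodes the form-urlencoded values before comparison.
    params = parse_qs(urlsplit(callback_url).query, keep_blank_values=True)
    iss_values = params.get("iss", [])

    if len(iss_values) > 1:
        # Assumption: a repeated `iss` is treated as invalid.
        raise AuthorizationAborted("multiple iss values")
    if iss_values:
        if iss_values[0] != expected_issuer:
            raise AuthorizationAborted("issuer mismatch")
    elif iss_advertised:
        raise AuthorizationAborted("iss missing although the server advertises it")

    # `error` and `code` are only read after the issuer check has passed.
    if "error" in params:
        raise AuthorizationAborted(params["error"][0])
    if "code" not in params:
        raise AuthorizationAborted("missing code")
    return params["code"][0]


url = "https://client.example.org/callback?code=abc123&iss=https%3A%2F%2Fas.example.com"
print(handle_callback(url, "https://as.example.com", iss_advertised=True))  # abc123
```

Running the issuer check first means the code is never forwarded to a token endpoint when the response came from an unexpected server.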

## Rationale

The `iss` value is already used in OpenID Connect and JWT-based token validation. Extending its use to MCP authorization responses:

* Leverages existing ecosystem knowledge and tooling
* Avoids introducing MCP‑specific security mechanisms
* Provides a clear and auditable security control for deployments

### Alternatives considered

Introducing MCP‑specific issuer binding fields

* Rejected in favor of reusing established OAuth/OIDC mechanisms.

Requiring a unique `redirect_uri` per issuer

* Client ID Metadata Documents (CIMD) are static and cannot enumerate every issuer. With Dynamic Client Registration (DCR) the approach is technically possible, but DCR has operational drawbacks in MCP deployments that make it undesirable to depend on for a security property. RFC 9207 works uniformly across registration approaches.

Discarding `iss` when the server does not advertise support (strict RFC 9207 §2.4 SHOULD)

* RFC 9207 §2.4 states that clients SHOULD discard responses carrying `iss` from servers that do not set `authorization_response_iss_parameter_supported`, but explicitly leaves the decision to local policy ("specific guidance is out of scope"). This SEP specifies comparison instead. The recorded issuer always comes from a metadata document the client has already validated per RFC 8414 §3.3, so a present `iss` can be checked against an authentic baseline. Rejection on mismatch remains unconditional, so the only behavioral difference is accepting a response whose `iss` matches that baseline, which is not a relaxation. In practice, authorization servers often begin emitting `iss` before their metadata is updated, and discarding responses in that window would reject legitimate flows without any security benefit.
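
The claim that the discard and compare policies differ in only one case can be checked by enumerating the inputs. The sketch below models both policies under the assumption that a missing `iss` is rejected only when the server advertises support; the function, its `discard_unadvertised` flag, and the issuer URLs are hypothetical.

```python
from typing import Optional

# Hypothetical issuers for illustration.
EXPECTED = "https://as.example.com"
OTHER = "https://attacker.example.net"


def accepts(iss: Optional[str], advertised: bool, discard_unadvertised: bool) -> bool:
    """Hypothetical model of both policies; True means the response is accepted."""
    if iss is None:
        # Assumption: absence is only rejected when support was advertised.
        return not advertised
    if discard_unadvertised and not advertised:
        # Strict reading of RFC 9207 section 2.4: drop the response.
        return False
    # Comparison against the recorded issuer; a mismatch is always rejected.
    return iss == EXPECTED


# Collect every input on which the two policies disagree.
differences = [
    (advertised, iss)
    for advertised in (True, False)
    for iss in (EXPECTED, OTHER, None)
    if accepts(iss, advertised, True) != accepts(iss, advertised, False)
]
print(differences)  # [(False, 'https://as.example.com')]
```

In this model, the only disagreement is a matching `iss` from a server that does not advertise support; a mismatched `iss` is rejected under both policies.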

## Backward Compatibility

The `iss` parameter is additive on the wire. Client validation introduces a behavioral change for hosts whose authorization server advertises `authorization_response_iss_parameter_supported: true` but whose callback handling does not yet pass `iss` to the SDK; those flows will be rejected until the host extracts `iss` from the redirect URI alongside `code`. SDKs are expected to widen callback signatures additively (e.g., an optional `iss` argument) so existing call sites continue to compile. Authorization servers that do not advertise support are unaffected.

The accompanying RFC 8414 Section 3.3 metadata-validation requirement restates an existing RFC MUST; clients that were not already enforcing it may surface latent issuer misconfigurations on upgrade.
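
A minimal sketch of an additively widened callback signature, showing why a legacy call site stays valid yet can still be rejected at run time. `PendingAuth` and `finish_authorization` are hypothetical stand-ins, not the API of any MCP SDK, and the issuer URL and code value are placeholders.

```python
from dataclasses import dataclass
from typing import Optional


@dataclass
class PendingAuth:
    """Hypothetical per-request state recorded by an SDK."""
    expected_issuer: str
    iss_advertised: bool


def finish_authorization(pending: PendingAuth, code: str, iss: Optional[str] = None) -> bool:
    """Hypothetical SDK entry point; True means `code` may be exchanged."""
    # `iss` defaults to None, so calls written before it existed remain valid.
    if iss is None:
        return not pending.iss_advertised
    return iss == pending.expected_issuer


ISSUER = "https://as.example.com"  # placeholder issuer
advertising = PendingAuth(ISSUER, iss_advertised=True)
silent = PendingAuth(ISSUER, iss_advertised=False)

print(finish_authorization(silent, "abc123"))  # True: legacy host, unaffected
print(finish_authorization(advertising, "abc123"))  # False: host must forward iss
print(finish_authorization(advertising, "abc123", iss=ISSUER))  # True: updated host
```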

## Security Implications

This proposal mitigates mix-up attacks; the security considerations for the mechanism itself are documented in [RFC 9207 Section 4](https://datatracker.ietf.org/doc/html/rfc9207#section-4). In particular, the mitigation depends on clients establishing the expected issuer before redirecting and on comparing issuers with a simple string comparison, without URL normalization. See also the MCP [security best practices](/docs/tutorials/security/security_best_practices).
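
The sketch below illustrates both dependencies: the issuer is validated against the metadata (RFC 8414 §3.3) and recorded before the redirect, then compared without normalization on return. Keying the record by the OAuth `state` value and keeping it in memory are assumptions made for brevity; the function names and URLs are hypothetical.

```python
import secrets

# Assumption: an in-memory map from `state` to the expected issuer.
pending_issuers = {}


def begin_authorization(requested_issuer: str, metadata: dict) -> str:
    """Hypothetical step run before the redirect; returns a fresh `state`."""
    # RFC 8414 section 3.3: the metadata `issuer` must be identical to the
    # issuer identifier used to locate the metadata document.
    if metadata.get("issuer") != requested_issuer:
        raise ValueError("metadata issuer does not match the requested issuer")
    state = secrets.token_urlsafe(32)
    pending_issuers[state] = metadata["issuer"]
    return state


def issuer_matches(state: str, iss: str) -> bool:
    """Hypothetical step run on the callback; each record is used once."""
    expected = pending_issuers.pop(state, None)
    # Plain string equality: no case folding or trailing-slash trimming.
    return expected is not None and iss == expected


ISSUER = "https://as.example.com"  # placeholder issuer
state = begin_authorization(ISSUER, {"issuer": ISSUER})
print(issuer_matches(state, ISSUER + "/"))  # False: differs by a trailing slash
```

Because the expected value is fixed before the user agent leaves the client, nothing in the authorization response can change the baseline it is compared against.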

## Reference Implementation

* Go SDK: [modelcontextprotocol/go-sdk#859](https://github.com/modelcontextprotocol/go-sdk/pull/859)
* TypeScript SDK: [modelcontextprotocol/typescript-sdk#1957](https://github.com/modelcontextprotocol/typescript-sdk/pull/1957)

Both record the expected issuer before redirect and compare any received `iss`, rejecting on absence only when the server advertises support.

***

### Acknowledgments

Thanks to Sam Morrow, Max Gerber, Aaron Parecki, Stephen Halter, Nate Barbettini, Karl McGuinness, and Den Delimarsky for reviews and discussion in the Auth Mix-Up Attack Prevention working group.