# SEP-2484: Require Conformance Tests for Standards Track SEPs to Reach Final Status
Source: https://modelcontextprotocol.io/seps/2484-conformance-tests-required-for-final-seps

> [!NOTE]
>
> This SEP has reached Final status and is preserved as a historical record of
> the design as accepted. Changes made to the protocol after finalization are
> not reflected here. Refer to the [current
> specification](/specification/latest) and its changelog for authoritative
> requirements.

| Field | Value |
| - | - |
| **SEP** | 2484 |
| **Title** | Require Conformance Tests for Standards Track SEPs to Reach Final Status |
| **Status** | Final |
| **Type** | Process |
| **Created** | 2026-03-27 |
| **Author(s)** | Paul Carleton ([@pcarleton](https://github.com/pcarleton)) |
| **Sponsor** | None |
| **PR** | [#2484](https://github.com/modelcontextprotocol/modelcontextprotocol/pull/2484) |

***

## Abstract

This SEP adds a conformance test requirement to the `Accepted → Final` transition for Standards Track SEPs. Before a Standards Track SEP that changes observable protocol behavior can be marked `Final`, a conformance scenario covering its normative requirements must be merged into the conformance repository, accompanied by a structured traceability file mapping each MUST/MUST NOT and SHOULD/SHOULD NOT to a check or a documented exclusion. This keeps the conformance suite synchronized with the specification as it evolves, gives SDK maintainers an executable target for implementation, and makes SEP-1730's tier percentages a meaningful measure of spec coverage. Process and Informational SEPs are exempt, as are Standards Track SEPs with no observable protocol behavior.

## Motivation

### The gap between specification and implementation

The MCP specification is written in English. SDK maintainers translate that English into code, and every translation is an opportunity for drift. SEP-1730 (SDK Tiering) already depends on conformance tests (Tier 1 requires a 100% pass rate, Tier 2 requires 80%), but no mechanism keeps the suite synchronized with the spec. When a SEP reaches `Final`, SDK maintainers implement from prose and hope they interpreted it the same way every other SDK did. Conformance tests arrive later, if at all, and when they do, they sometimes reveal that two "compliant" SDKs disagree.

### Why the existing reference implementation requirement is insufficient

A **reference implementation** proves the feature can be built: it is one valid interpretation. A **conformance test** defines what every implementation must do: it expresses the normative requirements as executable assertions. A TypeScript reference implementation tells a Rust maintainer little about whether their code is correct. A conformance test tells them precisely, and when the maintainer's reading of the spec and the test disagree, the disagreement surfaces an ambiguity in the spec itself.

### Keeping the conformance suite alive

The conformance suite is the yardstick against which SEP-1730's tier percentages are measured. If it falls behind the spec, an SDK could be "100% compliant" while missing major specification features. Tying tests to the SEP lifecycle creates a forcing function: the suite grows exactly as fast as the spec does.

## Specification

### Scope

This requirement applies **only** to Standards Track SEPs that introduce or modify **observable protocol behavior**: behavior a conformant peer can detect by inspecting messages on the wire, transport-observable side effects (HTTP status codes, headers, connection lifecycle, OAuth redirects), or process-observable side effects for local transports (stdio stream content, exit codes).

The following are **exempt**:

* **Process SEPs** (governance, workflow, community structure)
* **Informational SEPs** (guidelines, best practices without normative force)
* **Standards Track SEPs with no observable protocol behavior**, for example:
  * Documentation-only clarifications of existing behavior
  * Schema annotations that do not change validation or runtime behavior
  * Security recommendations describing implementation hardening rather than wire-level requirements
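
The scope rule reduces to two questions: is the SEP on the Standards Track, and can a conformant peer detect any of its changes? A minimal sketch of that decision follows. The `SepSummary` shape, its string values, `requiresConformanceScenario`, and the SEP numbers are hypothetical names chosen for illustration, not part of any MCP tooling.

```typescript
// Hypothetical model: none of these names are defined by this SEP.
type SepType = "standards-track" | "process" | "informational";

// The three kinds of observable behavior named in the scope definition.
type ObservableEffect = "wire-message" | "transport" | "local-process";

interface SepSummary {
  number: number;
  type: SepType;
  observableEffects: ObservableEffect[];
}

function requiresConformanceScenario(sep: SepSummary): boolean {
  // Process and Informational SEPs are always exempt.
  if (sep.type !== "standards-track") return false;
  // A Standards Track SEP is in scope only if a peer can detect a change.
  return sep.observableEffects.length > 0;
}

// Placeholder SEPs: one changes an HTTP header, one only clarifies docs.
const headerChange: SepSummary = {
  number: 1234,
  type: "standards-track",
  observableEffects: ["transport"],
};
const docsOnly: SepSummary = {
  number: 1235,
  type: "standards-track",
  observableEffects: [],
};

console.log(requiresConformanceScenario(headerChange)); // true
console.log(requiresConformanceScenario(docsOnly)); // false
```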

The conformance suite itself is not restricted to official SDKs. Any implementation (official SDK, community SDK, or custom deployment) may run it and report a compliance percentage.

### The requirement

For a Standards Track SEP in scope to transition from `Accepted` to `Final`:

1. **A conformance scenario** tagged with the SEP number is merged into the conformance repository, targeting that repository's draft spec-version tag for the upcoming release.
2. **A traceability file** accompanies the scenario (see [Traceability file](#traceability-file)).
3. **The scenario passes** against the SEP's reference implementation.
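
The three conditions can be sketched as a gate that lists whatever still blocks the transition. This assumes one scenario per SEP; `ScenarioState`, `unmetGates`, and the `"draft-placeholder"` tag are hypothetical stand-ins rather than the conformance repository's real data model or tag name.

```typescript
// Hypothetical record describing a scenario's status (assumed shape).
interface ScenarioState {
  sep: number;
  merged: boolean;
  specVersion: string;
  hasTraceabilityFile: boolean;
  passesOnReferenceImpl: boolean;
}

// Returns the unmet conditions; an empty array means this gate is satisfied.
function unmetGates(
  sepNumber: number,
  draftTag: string,
  scenarios: ScenarioState[],
): string[] {
  // Condition 1: tagged with the SEP, merged, and targeting the draft tag.
  const scenario = scenarios.find(
    (s) => s.sep === sepNumber && s.merged && s.specVersion === draftTag,
  );
  if (!scenario) return ["no merged scenario targeting the draft tag"];

  const unmet: string[] = [];
  // Condition 2: a traceability file accompanies the scenario.
  if (!scenario.hasTraceabilityFile) unmet.push("missing traceability file");
  // Condition 3: the scenario passes against the reference implementation.
  if (!scenario.passesOnReferenceImpl) unmet.push("fails on reference implementation");
  return unmet;
}

const draftTag = "draft-placeholder"; // assumption: not the real tag value
const knownScenarios: ScenarioState[] = [
  {
    sep: 1234,
    merged: true,
    specVersion: draftTag,
    hasTraceabilityFile: false,
    passesOnReferenceImpl: true,
  },
];

console.log(unmetGates(1234, draftTag, knownScenarios).join("; ")); // missing traceability file
```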

When that spec version is released, the scenario's spec-version tag is updated from the draft tag to the dated version as part of the normal release process. The conformance harness and the SDK under test must both recognize the draft tag as a negotiable protocol version so that the new requirements are actually exercised.
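
To see why both sides must recognize the draft tag, consider a simplified version negotiation in which a server accepts the requested version if it supports it and otherwise responds with an `UnsupportedProtocolVersionError` listing the versions it does support; the client then retries with a mutually supported version, or surfaces an error if none exists. In the sketch below, `negotiate`, `exercisesDraft`, and the `"draft-placeholder"` value are hypothetical, and the dated version is only an example.

```typescript
type SupportedVersions = string[];

// Simplified negotiation: accept the request if supported, else the client
// retries with a version from the error's `supported` list (undefined if none).
function negotiate(
  requested: string,
  clientVersions: SupportedVersions,
  supported: SupportedVersions,
): string | undefined {
  return supported.includes(requested)
    ? requested
    : clientVersions.find((version) => supported.includes(version));
}

// The new requirements are exercised only if the requests run on the draft tag.
function exercisesDraft(
  tag: string,
  harnessVersions: SupportedVersions,
  sdkVersions: SupportedVersions,
): boolean {
  return negotiate(tag, harnessVersions, sdkVersions) === tag;
}

const DRAFT_TAG = "draft-placeholder"; // hypothetical tag value
const harness: SupportedVersions = [DRAFT_TAG, "2026-07-28"];
const draftAwareSdk: SupportedVersions = ["2026-07-28", DRAFT_TAG];
const releasedOnlySdk: SupportedVersions = ["2026-07-28"];

console.log(exercisesDraft(DRAFT_TAG, harness, draftAwareSdk)); // true
console.log(exercisesDraft(DRAFT_TAG, harness, releasedOnlySdk)); // false
```

In the second case the server rejects the draft tag and the client retries on an older version, so the scenario's results would say nothing about the new requirements.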

### Traceability file

The traceability file is a structured file (`sep-NNNN.yaml`) in the conformance repository. It maps each normative requirement in the SEP's Specification section to the check that exercises it, or documents why it is excluded:

```yaml
sep: 1234
spec_url: https://modelcontextprotocol.io/specification/draft/section#anchor
requirements:
  # Covered requirements: each row names the check that exercises it.
  - check: sep-1234-foo-present
    text: "MUST include `foo` in the response"
  - check: sep-1234-bar-absent
    text: "MUST NOT send `bar` before initialization"
  - check: sep-1234-qux-present
    text: "SHOULD include `qux` when available"
  - check: sep-1234-baz-rejected
    text: "MUST reject requests with invalid `baz`"

  # Framework gap: observable but not yet testable, so it links an issue.
  - text: "MUST retry on 503"
    excluded: "Requires fault injection; not currently supported by framework"
    issue: https://github.com/modelcontextprotocol/conformance/issues/N
  # Not protocol-observable: the reason alone is enough.
  - text: "MUST be rendered in a monospace font"
    excluded: "Client rendering; not observable at the protocol level"
```

Structured data lets tooling link check failures back to spec sections and lets the conformance CLI report coverage per SEP.
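
A minimal sketch of both uses, assuming the YAML has already been parsed into an object with the field names from the example file. The type names and the `coverage` and `describeFailure` helpers are hypothetical and do not describe the conformance CLI's actual implementation or output.

```typescript
// Assumed shape of a parsed sep-NNNN.yaml; field names mirror the YAML keys.
type RequirementRow =
  | { check: string; text: string }
  | { excluded: string; text: string; issue?: string };

interface TraceabilityFile {
  sep: number;
  spec_url: string;
  requirements: RequirementRow[];
}

// Hypothetical helper: counts rows backed by a check versus excluded rows.
function coverage(file: TraceabilityFile) {
  const total = file.requirements.length;
  const checked = file.requirements.filter((r) => "check" in r).length;
  return { checked, excluded: total - checked, total };
}

// Hypothetical helper: maps a failing check id to its requirement and spec link.
function describeFailure(file: TraceabilityFile, checkId: string): string | undefined {
  const row = file.requirements.find((r) => "check" in r && r.check === checkId);
  return row ? `${row.text} (${file.spec_url})` : undefined;
}

const example: TraceabilityFile = {
  sep: 1234,
  spec_url: "https://modelcontextprotocol.io/specification/draft/section#anchor",
  requirements: [
    { check: "sep-1234-foo-present", text: "MUST include `foo` in the response" },
    { check: "sep-1234-baz-rejected", text: "MUST reject requests with invalid `baz`" },
    { text: "MUST be rendered in a monospace font", excluded: "Client rendering" },
  ],
};

const summary = coverage(example);
console.log(`SEP-${example.sep}: ${summary.checked}/${summary.total} checked`); // SEP-1234: 2/3 checked
console.log(describeFailure(example, "sep-1234-foo-present"));
```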

Exclusions come in two flavors. **Framework gap** exclusions (the behavior is observable but the framework can't express it yet) should link a tracking `issue`. **Not protocol-observable** exclusions (the requirement governs client rendering, implementation internals, or similar) need only the `excluded` reason. A SEP whose requirements are all of the second kind is exempt and doesn't need a scenario at all.
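
These exclusion rules can be sketched as two small checks. The file format has no field naming the flavor, so this example assumes a hypothetical `kind` value assigned by a reviewer; `gapsWithoutIssue` and `isExempt` are likewise illustrative names.

```typescript
// Assumption: `kind` is NOT in the YAML format; a reviewer supplies it here.
type ExclusionKind = "framework-gap" | "not-observable";

type ReviewedRow =
  | { check: string; text: string }
  | { excluded: string; text: string; kind: ExclusionKind; issue?: string };

// Framework gaps should link a tracking issue; list the ones that do not.
function gapsWithoutIssue(rows: ReviewedRow[]): string[] {
  return rows
    .filter((r) => "excluded" in r && r.kind === "framework-gap" && !r.issue)
    .map((r) => r.text);
}

// Exempt when every row is excluded as not protocol-observable.
function isExempt(rows: ReviewedRow[]): boolean {
  return rows.every((r) => "excluded" in r && r.kind === "not-observable");
}

const retryRow: ReviewedRow = {
  text: "MUST retry on 503",
  excluded: "Requires fault injection",
  kind: "framework-gap",
};
const fontRow: ReviewedRow = {
  text: "MUST be rendered in a monospace font",
  excluded: "Client rendering",
  kind: "not-observable",
};

console.log(gapsWithoutIssue([retryRow, fontRow]).join("; ")); // MUST retry on 503
console.log(isExempt([retryRow, fontRow])); // false
console.log(isExempt([fontRow])); // true
```

A single framework gap keeps the SEP in scope, because the behavior is still observable even if it cannot be tested yet.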

The sponsor verifies the traceability file is complete: every MUST, MUST NOT, SHOULD, and SHOULD NOT (and RFC 2119 equivalents: SHALL, REQUIRED, RECOMMENDED) in the SEP's Specification section has a row. Checks for SHOULD-level requirements report as warnings rather than failures. MAY requirements do not need rows. The sponsor does not review test code; that is the conformance repository's normal PR review. What counts as a normative requirement is the sponsor's call.
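
A keyword scan can give the sponsor a first pass at completeness. The sketch below assumes the Specification section is already split into sentences and that each row's `text` quotes its sentence verbatim; `requirementLevel`, `missingRows`, and the sample sentences are hypothetical.

```typescript
type RequirementLevel = "must" | "should" | "none";

// Case-sensitive match on the uppercase keywords. "MUST NOT" and
// "SHOULD NOT" are caught by their first word; MAY falls through to "none".
function requirementLevel(sentence: string): RequirementLevel {
  if (/\b(MUST|SHALL|REQUIRED)\b/.test(sentence)) return "must";
  if (/\b(SHOULD|RECOMMENDED)\b/.test(sentence)) return "should";
  return "none";
}

// Normative sentences that no row quotes.
// Assumption: row text is a verbatim substring of the spec sentence.
function missingRows(sentences: string[], rowTexts: string[]): string[] {
  return sentences.filter(
    (s) => requirementLevel(s) !== "none" && !rowTexts.some((t) => s.includes(t)),
  );
}

// Hypothetical spec sentences and traceability rows.
const specSentences = [
  "Servers MUST include `foo` in the response.",
  "Clients MUST NOT send `bar` before initialization.",
  "Servers SHOULD include `qux` when available.",
  "Servers MAY log the request.",
];
const rowTexts = [
  "MUST include `foo` in the response",
  "SHOULD include `qux` when available",
];

console.log(missingRows(specSentences, rowTexts).join("\n"));
// Clients MUST NOT send `bar` before initialization.
```

A scan like this treats a sentence with two keywords as one requirement and cannot tell a quoted keyword from a normative one, so it supports the sponsor's judgment rather than replacing it.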

### Who writes the tests

The **sponsor** is responsible for ensuring a conformance scenario is written. Scenarios are authored in TypeScript; contributors unfamiliar with the conformance repository should start with its [CONTRIBUTING guide](https://github.com/modelcontextprotocol/conformance/blob/main/CONTRIBUTING.md). In practice the SEP author is often best positioned, since writing the test surfaces ambiguities in the normative language that are cheaper to fix before `Final` than after.
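
A small sketch shows how writing a check exposes loose wording, using two requirements from the example traceability file. `CheckResult`, its status values, `checkResponse`, and the `quxAvailable` flag are hypothetical and are not the conformance repository's scenario API.

```typescript
// Hypothetical result type; the real framework defines its own.
interface CheckResult {
  id: string;
  outcome: "success" | "failure" | "warning";
}

function checkResponse(
  result: Record<string, unknown>,
  quxAvailable: boolean, // assumption: the test fixture controls this
): CheckResult[] {
  return [
    {
      // MUST-level: a miss is a failure. Here `foo: null` counts as present,
      // which is one reading the spec text would need to confirm.
      id: "sep-1234-foo-present",
      outcome: "foo" in result ? "success" : "failure",
    },
    {
      // SHOULD-level: a miss is only a warning, and only when `qux` is available.
      id: "sep-1234-qux-present",
      outcome: !quxAvailable || "qux" in result ? "success" : "warning",
    },
  ];
}

const outcomes = checkResponse({ foo: 1 }, true).map((c) => c.outcome);
console.log(outcomes.join(", ")); // success, warning
```

Two questions surface immediately: whether a `null` value satisfies "include", and what "when available" means to a peer that sees only messages.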

### Specification text is authoritative

Conformance tests are derived from and **subordinate to** the specification text. Where a test and the spec disagree, the spec is authoritative and the test is a bug.

### Conformance test disputes

If an implementer believes a merged conformance test contradicts the spec, they open an issue in the conformance repository citing the specific spec text. A test is considered disputed once a conformance maintainer applies the `disputed` label; disputed tests do not affect SEP-1730 tier assessments until resolved.
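
The label, not the act of opening an issue, is what removes a test from tiering. A minimal sketch, assuming each issue names one check and that a closed issue counts as resolved; `DisputeIssue` and `checksCountedForTier` are hypothetical names.

```typescript
// Hypothetical view of an issue in the conformance repository.
interface DisputeIssue {
  checkId: string;
  open: boolean; // assumption: closed means resolved
  labels: string[];
}

// Disputed means a maintainer applied the label and the issue is unresolved.
function isDisputed(issue: DisputeIssue): boolean {
  return issue.open && issue.labels.includes("disputed");
}

// Drops every check that has at least one active dispute.
function checksCountedForTier(checkIds: string[], issues: DisputeIssue[]): string[] {
  return checkIds.filter(
    (id) => !issues.some((issue) => issue.checkId === id && isDisputed(issue)),
  );
}

const issues: DisputeIssue[] = [
  { checkId: "check-a", open: true, labels: [] }, // reported, not yet labeled
  { checkId: "check-b", open: true, labels: ["disputed"] }, // active dispute
  { checkId: "check-c", open: false, labels: ["disputed"] }, // resolved
];

const counted = checksCountedForTier(["check-a", "check-b", "check-c"], issues);
console.log(counted.join(", ")); // check-a, check-c
```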

Most disputes resolve through normal issue triage: the test is fixed, the spec is clarified, or the dispute is closed with rationale. If the disagreement is fundamental (the disputing party and the conformance maintainers cannot agree on what the spec means), either party may escalate unilaterally to Core Maintainers for a ruling, though joint escalation is preferred since the goal is to resolve ambiguity rather than win an argument. The same escalation path is available to a sponsor if a scenario PR is blocked on non-technical grounds.

### Test stability and tiering

SEP-1730 tier assessments are run against a **pinned conformance release version**, not the tip of the conformance repository. New checks added to a SEP's scenario after the SEP is `Final` (whether additional edge cases or coverage of previously excluded requirements) land in the conformance repository's main branch, but they affect tier percentages only when the next tiering assessment adopts a newer conformance release.

This means SDK maintainers have a stable target between tiering waves, and the conformance suite can evolve continuously without surprise regressions in tier status.
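
The effect of pinning can be sketched with the pass-rate thresholds cited in the Motivation (100% for Tier 1, 80% for Tier 2). The release names, check ids, and `passRateTier` helper are hypothetical, and the sketch models only the pass rate, ignoring warnings, disputes, and any other SEP-1730 criteria.

```typescript
// Returns the best tier whose pass-rate threshold is met, if any.
// Assumption: pinnedChecks is non-empty.
function passRateTier(pinnedChecks: string[], passing: string[]): 1 | 2 | undefined {
  // Only checks in the pinned release enter the numerator and denominator.
  const passed = pinnedChecks.filter((id) => passing.includes(id)).length;
  if (passed === pinnedChecks.length) return 1; // 100%
  if (passed * 100 >= pinnedChecks.length * 80) return 2; // at least 80%
  return undefined;
}

// Hypothetical releases: the newer one adds a check after the SEP is Final.
const pinnedRelease = ["a", "b", "c", "d"];
const newerRelease = ["a", "b", "c", "d", "new-edge-case"];

// The SDK passes everything that existed when the release was pinned.
const sdkPassing = ["a", "b", "c", "d"];

console.log(passRateTier(pinnedRelease, sdkPassing)); // 1 (4 of 4)
console.log(passRateTier(newerRelease, sdkPassing)); // 2 (4 of 5)
```

The SDK's code is identical in both calls; only the release being measured against changes. Pinning defers the second result until an assessment adopts the newer release.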

### Sponsor responsibilities

SEP-1850 makes the sponsor responsible for tracking reference implementation progress before marking a SEP as `Final`. This SEP extends that responsibility: for Standards Track SEPs in scope, the sponsor also confirms that a conformance scenario tagged with the SEP number is merged with a complete traceability file, or that an exemption is documented in the SEP.

### Relationship to SEP-1730 (SDK Tiering)

This SEP strengthens SEP-1730's foundation without changing its tier definitions or thresholds. Tier assessments use pinned conformance releases, so new checks do not retroactively affect tier status. Disputed tests do not count toward tier percentages until resolved.

Scenario contributions covering existing spec behavior (not tied to a new SEP) remain welcome and are not required to carry a traceability file.

### Relationship to SEP-1627 (Conformance Testing)

This SEP **supersedes** SEP-1627 by accepting the conformance repository as the canonical home for conformance tests and formalizing its role in the SEP lifecycle. SEP-1627's golden-trace approach was not carried forward; the scenario-and-checks model trades language-neutral fixtures for runtime expressiveness. SEP-1627's protocol-debugger ideas remain valuable future work.

## Rationale

### Why gate `Final` rather than `Accepted`?

Gating `Accepted` would require tests before Core Maintainers have agreed the feature belongs in the spec, wasting effort on rejected SEPs.

That said, writing a conformance test *during* SEP drafting is often valuable: it forces precision in MUST/MUST NOT language and surfaces edge cases the prose glosses over. Authors are **encouraged** to draft a conformance scenario before Core Maintainer review, especially for SEPs with complex behavioral requirements. It is not required, because small SEPs may not justify the upfront effort, and a rejected SEP's test is wasted work.

Gating `Final` places the hard requirement where the reference implementation requirement already sits: the SEP has consensus, and the remaining work is implementation.

### Why a traceability file?

Without a defined coverage bar, "has a conformance test" would be relitigated on every SEP: does one check suffice, or must every MUST be covered? The traceability file makes coverage auditable: every normative statement has a row, and every row is either a check or a documented exclusion. "Sufficient" becomes "the file is complete."

The file also makes gaps visible. A SEP with ten MUSTs and eight exclusions is a signal: either the SEP is genuinely hard to test (the tracking issues say why) or the test author stopped early (the sponsor should push back).

### Why put the authorship obligation on the sponsor?

The sponsor already shepherds the SEP through review, tracks the reference implementation, and manages status transitions. "Ensure a conformance test is written" is a small addition to an existing role, and it gives the obligation a clear owner.

### Alternatives considered

**Require conformance tests in the SEP PR itself.** Rejected: couples two independent review processes with different maintainers and CI.

**Gate only "major" SEPs.** Rejected: "major" is subjective. The observable-behavior scope is objective: either a conformant peer can detect the change, or it cannot.

**Make conformance maintainers the sufficiency judges.** Rejected: concentrates veto power in a group not elected to approve spec changes. The traceability-file model lets the sponsor verify completeness without reading test code.

## Backward Compatibility

This SEP is **not retroactive**. SEPs that reached `Final` before this SEP takes effect are not required to add conformance tests, though contributions are welcome.

## Security Implications

None directly. Conformance tests that exercise security-relevant behavior (auth flows, input validation, transport security) improve the ecosystem's security posture by catching regressions, but this SEP does not mandate security-specific coverage beyond what the underlying SEP's MUSTs require.

## Reference Implementation

The conformance repository already demonstrates the scenario-tagging pattern this SEP formalizes:

* [`JsonSchema2020_12Scenario`](https://github.com/modelcontextprotocol/conformance/blob/main/src/scenarios/server/json-schema-2020-12.ts) (SEP-1613)
* [`ElicitationDefaultsScenario`](https://github.com/modelcontextprotocol/conformance/blob/main/src/scenarios/server/elicitation-defaults.ts) (SEP-1034)
* [`ServerSSEPollingScenario`](https://github.com/modelcontextprotocol/conformance/blob/main/src/scenarios/server/sse-polling.ts) (SEP-1699)
* [`ElicitationEnumsScenario`](https://github.com/modelcontextprotocol/conformance/blob/main/src/scenarios/server/elicitation-enums.ts) (SEP-1330)

The structured traceability file format and the scenario scaffolding tool (`npx @modelcontextprotocol/conformance new-scenario --sep <number>`) will be added to the conformance repository before this SEP reaches `Final`.

The process change is implemented by updating `docs/community/sep-guidelines.mdx` to add the conformance check to the `Accepted → Final` transition (see the accompanying changes in this PR).

## Prerequisites for Final status

Before this SEP itself can be marked `Final`, the following conformance-repository work must be complete:

* Structured traceability file format (`sep-NNNN.yaml`) and schema
* Scenario scaffolding tool
* Conformance harness supports a draft spec-version tag as a negotiable protocol version
* `MAINTAINERS.md` published and the repository listed in MCP governance documentation

These items form this SEP's own reference implementation checklist; they are not ongoing process requirements.