# SEP-2549: TTL for List Results
Source: https://modelcontextprotocol.io/seps/2549-TTL-for-list-results

Final

Standards Track

> [!NOTE]
>
> This SEP has reached Final status and is preserved as a historical record of
> the design as accepted. Changes made to the protocol after finalization are
> not reflected here. Refer to the [current
> specification](/specification/latest) and its changelog for authoritative
> requirements.

| Field | Value |
| - | - |
| **SEP** | 2549 |
| **Title** | TTL for List Results |
| **Status** | Final |
| **Type** | Standards Track |
| **Created** | 2026-04-09 |
| **Author(s)** | Caitie McCaffrey ([@CaitieM20](https://github.com/CaitieM20)) |
| **Sponsor** | [@CaitieM20](https://github.com/CaitieM20) |
| **PR** | [#2549](https://github.com/modelcontextprotocol/modelcontextprotocol/pull/2549) |

***

## Abstract

This SEP proposes adding two fields, `ttlMs` and `cacheScope`, to support caching of the result objects returned by `tools/list`, `prompts/list`, `resources/list`, `resources/read`, and `resources/templates/list`. The `ttlMs` field tells clients how long a response may be considered fresh before re-fetching, which lets them cache feature lists and reduce reliance on server-push notifications while remaining fully backward compatible. The `cacheScope` field controls who may cache a response. TTL supplements rather than replaces the existing notification mechanism; the two can coexist.

## Motivation

Today, MCP clients discover server features by invoking methods on the server. These calls return the current set of features. To learn about changes, clients rely on push notifications from the server. The table below maps each server method to its notification type.

| Server Method | Notification Type |
| - | - |
| `tools/list` | `notifications/tools/list_changed` |
| `prompts/list` | `notifications/prompts/list_changed` |
| `resources/list` | `notifications/resources/list_changed` |
| `resources/templates/list` | `notifications/resources/list_changed` |
| `resources/read` | `notifications/resources/updated` |

This approach has several limitations:

1. **HTTP-based transports require SSE Streams**: Many clients and servers have challenges supporting long lived SSE streams which are necessary for notifications. The goal is to make SSE streams an optional optimization, but support protocol functionality without them. A TTL allows clients to poll on a predictable schedule without relying on server-push notifications.

2. **Implementation complexity**: Both clients and servers must implement notification subscription and delivery infrastructure. Many simple servers have feature lists that change infrequently (or never), yet must still support the notification machinery if they want clients to stay current.

3. **No freshness signal**: Even clients that can receive notifications have no indication of how "stable" a list is. A server whose tool list changes once a day and one whose list changes every second look identical to the client — both simply send notifications when changes occur. A TTL provides an explicit freshness hint.

4. **Alignment with web standards**: HTTP caching (`Cache-Control: max-age`) and DNS TTLs have long demonstrated that time-based freshness hints are a simple, well-understood mechanism for reducing unnecessary refetches. MCP can benefit from the same pattern.

Adding a TTL field to these responses addresses each of the points above with a minimal, backward-compatible protocol change.

## Specification

### New interface: `CacheableResult`

A new `CacheableResult` interface is introduced as a standalone type extending `Result`. It owns the `ttlMs` and `cacheScope` fields.

#### Schema change (TypeScript)

```typescript
/**
 * A result that supports a time-to-live (TTL) hint for client-side caching.
 *
 * @internal
 */
export interface CacheableResult extends Result {
  /**
   * A hint from the server indicating how long (in milliseconds) the
   * client MAY cache this response before re-fetching. Semantics are
   * analogous to HTTP Cache-Control max-age.
   *
   * - If 0, the response SHOULD be considered immediately stale. The client
   *   MAY re-fetch every time the result is needed.
   * - If positive, the client SHOULD consider the result fresh for this many
   *   milliseconds after receiving the response.
   */
  ttlMs: number & { readonly minimum: 0 };

  /**
   * Indicates the intended scope of the cached response, analogous to HTTP
   * Cache-Control: public vs Cache-Control: private.
   *
   * - "public": Any client or intermediary (e.g., shared gateway, proxy)
   *   MAY cache the response and serve it to any user.
   * - "private": Only the requesting user's client MAY cache the response.
   *   Shared caches (e.g., multi-tenant gateways) MUST NOT serve a cached
   *   copy to a different user.
   *
   * Defaults to "public" if absent.
   */
  cacheScope: "public" | "private";
}
```
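As an illustration, the sketch below shows what a `tools/list` result carrying both fields might look like. The `Result` and `ListToolsResult` shapes are simplified stand-ins rather than the actual schema definitions, and the `get_weather` tool is hypothetical.

```typescript
// Simplified stand-in (assumption): only the index signature is modeled.
interface Result {
  [key: string]: unknown;
}

interface CacheableResult extends Result {
  ttlMs: number; // non-negative, in milliseconds
  cacheScope: "public" | "private";
}

// Simplified stand-in (assumption) for the tools/list result type.
interface ListToolsResult extends CacheableResult {
  tools: { name: string; inputSchema: { type: "object" } }[];
  nextCursor?: string;
}

const toolsResult: ListToolsResult = {
  // Hypothetical tool, for illustration only.
  tools: [{ name: "get_weather", inputSchema: { type: "object" } }],
  ttlMs: 5 * 60 * 1000, // fresh for five minutes after receipt
  cacheScope: "public", // the list is identical for every user
};
```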

### Semantics

A TTL is a freshness estimate, not a guarantee. Servers MAY change the underlying list before the TTL expires; servers that do so and have advertised `listChanged` SHOULD send the corresponding notification.

Servers MUST provide `ttlMs` on results returned by `tools/list`, `prompts/list`, `resources/list`, `resources/read`, and `resources/templates/list`.

`ttlMs` MUST be >= 0. If a server returns a negative value, clients SHOULD ignore it and treat it as 0 (immediately stale).

| Condition | Client behavior |
| - | - |
| `ttlMs` = 0 | Client SHOULD consider the response immediately stale and MAY re-fetch every time the result is needed. |
| `ttlMs` > 0 | Client SHOULD consider the response fresh for `ttlMs` milliseconds from receipt. |
| Relevant notification received while TTL is active | The notification invalidates the cached response. Client SHOULD re-fetch regardless of remaining TTL. |
| `cacheScope` = `"public"` | Any client or shared intermediary (gateway, proxy) MAY cache and serve the response to any user. |
| `cacheScope` = `"private"` | Only the requesting user's client MAY cache. Shared caches MUST NOT serve a cached copy to a different user. |

#### Freshness calculation

A client records the local time at which the response was received (`t_received`). The response is considered **fresh** while `now < t_received + ttlMs`. Once the TTL expires, the response is **stale** and the client SHOULD re-fetch on next access.
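A minimal sketch of this check, assuming all timestamps are milliseconds from the same local clock (the name `isFresh` is hypothetical):

```typescript
// Hypothetical helper: true while now < t_received + ttlMs.
function isFresh(
  tReceived: number,
  ttlMs: number,
  now: number = Date.now(),
): boolean {
  return now < tReceived + ttlMs;
}
```

Because the comparison is strict, a response with `ttlMs` = 0 is already stale at the instant it is received.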

Clients SHOULD NOT treat TTL as a polling interval that triggers automatic background refetches. The TTL is a **freshness hint**: the client checks freshness when it needs the list, and re-fetches only if stale. Implementations that do choose to poll SHOULD apply jitter and backoff.
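For an implementation that does choose to poll, one possible way to compute the next delay is exponential backoff with additive random jitter. The function name and all constants below are assumptions for illustration; this SEP does not prescribe a particular formula.

```typescript
// Hypothetical tuning values; none of these are mandated.
const MIN_DELAY_MS = 1000; // keeps ttlMs = 0 from becoming a busy loop
const MAX_DOUBLINGS = 5; // caps the backoff growth
const JITTER_FRACTION = 0.2; // adds up to 20% extra delay

function nextPollDelayMs(
  ttlMs: number,
  consecutiveFailures: number,
  random: () => number = Math.random,
): number {
  const base = Math.max(ttlMs, MIN_DELAY_MS);
  // Double the delay after each consecutive failure, up to the cap.
  const backedOff = base * 2 ** Math.min(consecutiveFailures, MAX_DOUBLINGS);
  // Jitter spreads out clients that received the same TTL at the same time.
  return backedOff + random() * JITTER_FRACTION * backedOff;
}
```

The jitter only lengthens the delay, so a poll never fires while the cached response is still fresh.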

Clients MAY re-fetch before the TTL expires if they have reason to believe the data has changed, for example after a tool call returns an unexpected error indicating that the method was not found or the parameters were invalid.
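A client might act on such errors by evicting its cached tool list, so that the next access re-fetches it. The sketch below uses the standard JSON-RPC 2.0 error codes; the handler name and the choice of method names as cache keys are assumptions.

```typescript
// Standard JSON-RPC 2.0 error codes.
const METHOD_NOT_FOUND = -32601;
const INVALID_PARAMS = -32602;

interface JsonRpcError {
  code: number;
  message: string;
}

// Hypothetical handler. Assumption: the cache is keyed by method name.
// Returns true if a cached tool list was evicted.
function onToolCallError(
  cache: Map<string, unknown>,
  error: JsonRpcError,
): boolean {
  if (error.code === METHOD_NOT_FOUND || error.code === INVALID_PARAMS) {
    return cache.delete("tools/list");
  }
  return false; // other errors say nothing about the list being outdated
}
```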

Clients MAY serve stale responses if re-fetching fails (e.g., because of network issues or server downtime). The TTL is a hint for how long the client can safely rely on the data, but real-world conditions may require flexibility.
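The on-access behavior described in this section can be sketched as a single lookup: return the cached value while it is fresh, re-fetch once it is stale, and fall back to the stale copy if the re-fetch fails. The names `getOrFetch`, `CacheEntry`, and `fetchResult` are hypothetical.

```typescript
// Hypothetical cache entry: the result plus the local time it was received.
interface CacheEntry<T> {
  value: T;
  tReceived: number;
}

async function getOrFetch<T extends { ttlMs: number }>(
  cache: Map<string, CacheEntry<T>>,
  key: string,
  fetchResult: () => Promise<T>, // assumption: sends the MCP request
  now: () => number = Date.now,
): Promise<T> {
  const entry = cache.get(key);
  if (entry && now() < entry.tReceived + entry.value.ttlMs) {
    return entry.value; // fresh: no request is sent
  }
  try {
    const value = await fetchResult();
    cache.set(key, { value, tReceived: now() });
    return value;
  } catch (err) {
    if (entry) return entry.value; // serve the stale copy on failure
    throw err; // nothing cached to fall back on
  }
}
```

No timer is involved: a request is sent only when the caller needs the result and no fresh copy is cached.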

### Cache scope

The `cacheScope` field controls who may cache a response:

* **`"public"`**: The response does not contain user-specific data. Any client, shared gateway, or caching proxy MAY store and serve the cached response to any user. This is appropriate for lists of tools, prompts, and resource templates that are identical for all users.
* **`"private"`**: The response contains user-specific data. Only the requesting user's client MAY cache it. Shared caches (e.g., multi-tenant API gateways) MUST NOT serve a `"private"` cached response to a different user. This is appropriate for `resources/read` results that depend on the authenticated user, or for filtered list results that vary per user.

This design mirrors HTTP `Cache-Control: public` vs `Cache-Control: private`, applying the same well-understood semantics at the MCP protocol level.
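A shared gateway can satisfy these rules by storing only `"public"` responses. The sketch below assumes a hypothetical `SharedCache` class and an opaque `requestKey` identifying the request; TTL handling is left out for brevity.

```typescript
type CacheScope = "public" | "private";

// Hypothetical cache shared by all users of a gateway.
class SharedCache<T extends { cacheScope?: CacheScope }> {
  private readonly entries = new Map<string, T>();

  // Returns true if the result was stored.
  put(requestKey: string, result: T): boolean {
    // Assumption: anything not explicitly "public" (including a missing
    // field from an older server) is treated as unsafe to share.
    if (result.cacheScope !== "public") return false;
    this.entries.set(requestKey, result);
    return true;
  }

  get(requestKey: string): T | undefined {
    return this.entries.get(requestKey);
  }
}
```

Since a `"private"` response never enters the shared store, it cannot be served to a different user.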

### Interaction with notifications

TTL and server-push notifications are complementary:

* A server MAY provide `ttlMs` without advertising `listChanged: true` in its capabilities. In this case the client relies entirely on TTL.
* A server MAY advertise `listChanged: true` **and** provide `ttlMs`. In this case the client can use the TTL to avoid unnecessary refetches between notifications, and the notification acts as an immediate invalidation signal.

```mermaid
sequenceDiagram
    participant C as Client
    participant S as Server

    C->>S: tools/list
    S-->>C: { tools: [...], ttlMs: 300000 }
    Note over C: Cache response, fresh for 5 min

    Note over C: 2 minutes later...
    C->>C: Need tools list → cache still fresh, use cached

    Note over C: 3 minutes later (TTL expired)...
    C->>C: Need tools list → cache stale
    C->>S: tools/list
    S-->>C: { tools: [...], ttlMs: 300000 }

    Note over S: Tools change before TTL expires
    S-->>C: notifications/tools/list_changed
    Note over C: Invalidate cache immediately
    C->>S: tools/list
    S-->>C: { tools: [...], ttlMs: 300000 }
```
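The invalidation step in the diagram can be sketched by mapping each notification to the cached results it affects, following the method-to-notification table in the Motivation section. The function name and the cache key format (method name, or `resources/read:` plus the URI) are assumptions.

```typescript
// Notification type -> list methods whose cached results it invalidates.
const INVALIDATES = new Map<string, string[]>([
  ["notifications/tools/list_changed", ["tools/list"]],
  ["notifications/prompts/list_changed", ["prompts/list"]],
  [
    "notifications/resources/list_changed",
    ["resources/list", "resources/templates/list"],
  ],
]);

// Hypothetical handler; evicts entries regardless of their remaining TTL.
function invalidateOnNotification(
  cache: Map<string, unknown>,
  method: string,
  params?: { uri?: string },
): void {
  if (method === "notifications/resources/updated") {
    // Assumption: resources/read results are keyed per URI.
    if (params?.uri !== undefined) cache.delete(`resources/read:${params.uri}`);
    return;
  }
  for (const key of INVALIDATES.get(method) ?? []) {
    cache.delete(key);
  }
}
```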

### Interaction with pagination

When a list result is paginated (includes `nextCursor`), each page is an independently cacheable response — consistent with how HTTP `Cache-Control` treats paginated resources. Specifically:

* Each page response carries its own `ttlMs` value. The freshness clock for each page starts at the time that page was received.
* Servers MAY return different `ttlMs` values on different pages (e.g., a longer TTL for early pages of a stable list, a shorter TTL for the final page).
* There is no cross-page consistency guarantee. If the underlying data changes between page fetches, clients may observe duplicates or gaps — the same trade-off that applies to HTTP paginated APIs.
* Clients that require a consistent snapshot of the full list SHOULD re-fetch from the beginning (without a cursor).
* If a cursor becomes invalid (e.g., the server returns an error for a previously valid cursor), the client SHOULD discard all cached pages and re-fetch from the beginning.

Servers MUST apply the same `cacheScope` to all response pages for a given list request. For example, if the first page of a `tools/list` response has `cacheScope: "private"`, all subsequent pages for that request MUST also be treated as `"private"`.
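The pagination rules above might be combined as follows: each page is cached under its cursor with its own receive time, and a failed cursor discards all pages and restarts from the beginning. The names `listAll`, `Page`, `items`, and `fetchPage` are hypothetical, and treating any error on a cursor request as an invalid cursor is a simplifying assumption.

```typescript
// Hypothetical, simplified page shape.
interface Page<T> {
  items: T[];
  nextCursor?: string;
  ttlMs: number;
}

interface CachedPage<T> {
  page: Page<T>;
  tReceived: number;
}

async function listAll<T>(
  pages: Map<string | undefined, CachedPage<T>>, // first page: key undefined
  fetchPage: (cursor?: string) => Promise<Page<T>>,
  now: () => number = Date.now,
  restartsLeft: number = 1, // bounds restarts so failures cannot loop forever
): Promise<T[]> {
  const items: T[] = [];
  let cursor: string | undefined = undefined;
  do {
    let cached: CachedPage<T> | undefined = pages.get(cursor);
    // Each page has its own freshness clock.
    if (!cached || now() >= cached.tReceived + cached.page.ttlMs) {
      try {
        const page: Page<T> = await fetchPage(cursor);
        cached = { page, tReceived: now() };
      } catch (err) {
        if (cursor === undefined || restartsLeft === 0) throw err;
        // Assumption: the error means the cursor is no longer valid.
        pages.clear();
        return listAll(pages, fetchPage, now, restartsLeft - 1);
      }
      pages.set(cursor, cached);
    }
    items.push(...cached.page.items);
    cursor = cached.page.nextCursor;
  } while (cursor !== undefined);
  return items;
}
```

A caller that wants to re-fetch from the beginning can clear `pages` before calling `listAll`.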

### Error handling

* For backward compatibility, if `ttlMs` is missing, clients SHOULD assume a default `ttlMs` of `0` (immediately stale) and rely on their own caching heuristics or notifications.
* If `ttlMs` is present but is a negative integer, the client SHOULD ignore it and behave as if it were 0 (immediately stale).
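Both rules can be applied in one normalization step. The name `effectiveTtlMs` is hypothetical, and extending the same fallback to non-numeric values is an assumption beyond the two cases listed.

```typescript
// Hypothetical helper: maps a raw ttlMs value to the TTL the client uses.
function effectiveTtlMs(raw: unknown): number {
  // Missing and negative values become 0 (immediately stale).
  // Assumption: non-numeric and non-finite values are handled the same way.
  return typeof raw === "number" && Number.isFinite(raw) && raw >= 0 ? raw : 0;
}
```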

## Rationale

### Why not replace `list_changed` notifications?

Notifications provide immediate invalidation, which is valuable for long-lived connections. TTL provides a complementary mechanism optimized for stateless transports and for reducing unnecessary polling. The two mechanisms serve different use cases and coexist naturally.

### Why integer milliseconds for TTL?

We chose integer milliseconds over seconds because we want a single TTL unit across MCP. Tasks has use cases for sub-second TTLs, and milliseconds can represent those as well as longer cache lifetimes.

Many existing systems use integer seconds for TTLs, but some (e.g., gRPC retry pushback) use milliseconds. The key is to choose a single, consistent unit for all TTLs in MCP. Integer milliseconds provide the necessary precision while remaining simple to implement and understand.

| Mechanism | Unit | Notes |
| - | - | - |
| HTTP `Cache-Control: max-age` | Integer seconds | The most widely deployed freshness hint in web infrastructure |
| DNS TTL | Integer seconds | Controls how long resolvers cache DNS records |
| GraphQL `@cacheControl` | Integer seconds (`maxAge`) | Per-field cache hints in GraphQL responses |
| gRPC `grpc-retry-pushback-ms` | Milliseconds | Server-provided retry hint (different use case, similar pattern) |

### Why not use HTTP caching directly?

MCP is transport-agnostic. While HTTP-based transports could theoretically use `Cache-Control` headers, MCP also operates over stdio and supports pluggable transports where HTTP headers may not be available. Embedding the TTL in the JSON response body ensures it works uniformly across all transports.

## Backward Compatibility

* Existing servers that do not provide `ttlMs` continue to work unchanged. If the field is missing, clients SHOULD assume a default `ttlMs` of 0 (immediately stale) and rely on their own caching heuristics or notifications, which is the current behavior.
* Existing clients that do not understand the new fields will ignore them, as MCP result objects permit additional properties via `[key: string]: unknown` on the `Result` base type.
* `cacheScope` is required because there is no safe default for older servers. The server must explicitly declare the intended cache scope to prevent unintended caching of user-specific data.
* No existing fields or behaviors are modified or removed.
* No capability negotiation is required.
* SDK maintainers can choose to add defaults for `ttlMs` and `cacheScope` in their SDKs to simplify adoption, but this is not required for compliance.
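As a sketch of such defaults, a server SDK could fill in conservative values whenever a handler omits the fields. The helper `withCacheDefaults` is hypothetical and not part of any existing SDK, and the chosen defaults (`0` and `"private"`) are assumptions.

```typescript
type CacheScope = "public" | "private";

// Hypothetical shape returned by a server's handler: both fields optional.
interface HandlerResult {
  [key: string]: unknown;
  ttlMs?: number;
  cacheScope?: CacheScope;
}

// Shape sent on the wire: both fields present.
interface CacheableResult {
  [key: string]: unknown;
  ttlMs: number;
  cacheScope: CacheScope;
}

function withCacheDefaults(result: HandlerResult): CacheableResult {
  return {
    ...result,
    ttlMs: result.ttlMs ?? 0, // assumption: immediately stale
    cacheScope: result.cacheScope ?? "private", // assumption: never shared
  };
}
```

With these values, a handler has to opt in explicitly before its results are reused or shared across users.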

## Reference Implementation

*No reference implementation yet.*

***

## Security Implications

A misconfigured or malicious server could set an excessively long TTL, causing clients to cache stale data for longer than desired. However, since the TTL is a hint and clients can choose to ignore it or re-fetch if they suspect changes, the security risk is minimal. Clients should be designed to handle unexpected TTL values gracefully.
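
One way a client might limit the effect of an excessively long TTL is to clamp it to a locally configured maximum. The function name and the one-hour ceiling below are assumptions, not requirements of this SEP.

```typescript
// Hypothetical client-side ceiling: one hour.
const MAX_TTL_MS = 60 * 60 * 1000;

// Restricts a server-provided TTL to the range [0, maxTtlMs].
function clampTtlMs(ttlMs: number, maxTtlMs: number = MAX_TTL_MS): number {
  return Math.min(Math.max(ttlMs, 0), maxTtlMs);
}
```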