# SEP-2567: Sessionless MCP via Explicit State Handles
Source: https://modelcontextprotocol.io/seps/2567-sessionless-mcp

Final

Standards Track

> [!NOTE]
>
> This SEP has reached Final status and is preserved as a historical record of
> the design as accepted. Changes made to the protocol after finalization are
> not reflected here. Refer to the [current
> specification](/specification/latest) and its changelog for authoritative
> requirements.

| Field | Value |
| - | - |
| **SEP** | 2567 |
| **Title** | Sessionless MCP via Explicit State Handles |
| **Status** | Final |
| **Type** | Standards Track |
| **Created** | 2026-03-11 |
| **Author(s)** | Peter Alexander ([@pja-ant](https://github.com/pja-ant)) |
| **Sponsor** | Peter Alexander ([@pja-ant](https://github.com/pja-ant)) |
| **PR** | [#2567](https://github.com/modelcontextprotocol/modelcontextprotocol/pull/2567) |

***

## Abstract

This proposal removes the protocol-level session concept from MCP, replacing implicit session-scoped state with explicit, server-minted state handles that the model carries and threads through subsequent calls. [SEP-2575] removes the `initialize` handshake and carries protocol version and capabilities per-request; this proposal is the complementary change that removes sessions and the `Mcp-Session-Id` header. Together they make MCP stateless at the protocol layer.

After more than a year in the spec, sessions have not converged on a consistent meaning across clients: some scope them per tool call, some per application launch, some per page load, and almost none resume them. A server author cannot predict what scope or lifetime a session will have when their server is connected to an arbitrary client, which has made the session unreliable as a container for application state. This proposal holds that application state can be served by explicit identifiers, and that the session abstraction adds constraints (fixed cardinality, undefined lifetime, uncacheable list endpoints across session boundaries) without corresponding benefit.

Under this proposal, a server that currently scopes a shopping cart (for example) to the session instead exposes a tool `create_basket()` that returns a `basket_id`, and the model threads that ID through subsequent tool calls, e.g. `add_item(basket_id, ...)`. The model decides what is shared and what is isolated; list endpoints become cacheable across what used to be session boundaries; and agent orchestrators can share or isolate application state as needed. Explicit state handles are not a new protocol construct: there is no schema or wire format for them. They are a tool-design pattern; the protocol change is the removal of sessions, which leaves handles as the way to express cross-call state.

[SEP-2575]: https://github.com/modelcontextprotocol/modelcontextprotocol/pull/2575

[SEP-2322]: https://github.com/modelcontextprotocol/modelcontextprotocol/pull/2322

[SEP-2549]: https://github.com/modelcontextprotocol/modelcontextprotocol/pull/2549

## Motivation

### What sessions scope today

The current spec is imprecise about which behaviors are session-bound, but in practice five categories of state and behavior attach to a session's lifetime:

1. **Negotiated capabilities and protocol version.** The result of `initialize` — which protocol version is in use and which optional capabilities each side supports — is established once per session and assumed for its duration. [SEP-2575] resolves this by removing `initialize` and carrying version/capability information per-request, so this proposal treats it as already addressed.

2. **Elicitation and sampling intermediate state.** When a tool call triggers an `elicitation/create` or `sampling/createMessage` round-trip, the server has to correlate the eventual response with the original in-flight tool call — state that today lives implicitly in the session. [SEP-2322] (Multi Round-Trip Requests) resolves this by carrying the correlation state explicitly through the request/response cycle, so this proposal treats it as already addressed.

3. **Application state.** The canonical example is a shopping cart: `add_item()`, `add_item()`, `checkout()`, with the cart existing implicitly per-session. This generalizes to any stateful workflow — a Playwright browser instance, a database transaction, an open file descriptor.

4. **Mutable list endpoints.** `tools/list` (and `resources/list`, `prompts/list`) can legally return different results over a session's lifetime. For example, a database server could expose a `connect_database` tool that, once called, makes `query` and `list_tables` appear in subsequent `tools/list` results.

5. **Resource subscriptions.** Subscription lifetime is tied to session lifetime. ([SEP-2575] introduces `messages/listen` as the delivery channel for server-to-client notifications; subscription lifetime under that model is not re-examined here.)

With (1) and (2) resolved by other SEPs and (5) deferred to [SEP-2575], this proposal addresses (3) and (4).

### Problems with session scoping

The issues below apply whether sessions are mandatory (the current spec) or made optional.

#### Session lifetime is undefined, and servers can't design around it

The spec does not say when a session begins or ends, because it depends on the host application. In practice, deployed clients vary widely and few scope sessions to a conversation: ChatGPT creates a fresh session for every individual tool call, and Claude.ai did the same until recently;[^per-call] most desktop and IDE clients create one at application launch and keep it for the process lifetime; web clients typically create one per page load. Almost no clients resume a prior session after a disconnect or restart, and on the server side the reference TypeScript SDK provides no public API for reconstructing a session on a different node, so multi-node deployments cannot honor resumption even when a client attempts it.[^ts-sdk-resume] A subagent might share its parent's session or get its own — there is no convention.

[^per-call]: [microsoft/playwright-mcp#1045](https://github.com/microsoft/playwright-mcp/issues/1045), Sep 2025 — server author reports both ChatGPT and Claude.ai closing the session after each tool call, dropping browser state; ["Connector tool calls generating fresh MCP session each invocation"](https://community.openai.com/t/connector-tool-calls-generating-fresh-mcp-session-each-invocation/1364975), OpenAI Developer Community, Nov 2025.

[^ts-sdk-resume]: [modelcontextprotocol/typescript-sdk#1658](https://github.com/modelcontextprotocol/typescript-sdk/issues/1658), Mar 2026 — `StreamableHTTPServerTransport` stores session state in private instance fields with no API to rehydrate from external storage.

This matters because server authors decide what to scope to the session, and they cannot do so correctly without knowing what a session corresponds to. A Playwright server that ties a browser instance to the session needs to know whether that means one user turn, one agent process, or one long-lived chat. The spec does not say, and different hosts give different answers, so the server is designed against an abstraction whose semantics it does not control.

The practical consequence is that session-scoped application state often does not survive. Against a per-tool-call client it is destroyed before the next call; against a per-app-launch client it is shared across every conversation in the window and then lost on restart; against any client that does not resume, it is gone when the app restarts. Servers that appear to be using session state successfully are usually stdio servers relying on process lifetime, which is a property of the transport rather than the protocol.

#### List endpoints cannot be cached across sessions

Because `tools/list` may be session-dependent, a client cannot assume a result fetched in one session is valid in the next. Every new session must re-fetch, even when the server's tool set is fixed at build time and never changes, which is the common case.

The Python SDK's own design issue for client-side list caching lists "what is the cache key — per-session or per-server-URL?" as an open question,[^py-sdk-cache] and gateway implementers have shipped per-session caching specifically because they could not assume cross-session validity from the spec.[^agentgateway-cache] Every list endpoint must be treated as potentially session-scoped, so each must be re-fetched per session to be safe.

[^py-sdk-cache]: [modelcontextprotocol/python-sdk#2108](https://github.com/modelcontextprotocol/python-sdk/issues/2108), Feb 2026.

[^agentgateway-cache]: [agentgateway/agentgateway#1510](https://github.com/agentgateway/agentgateway/issues/1510), Apr 2026.

For hosts that regularly spawn subagents, this cost multiplies on the hot path. The possibility that a server's lists are session-scoped forces `O(subagents × servers)` calls to `tools/list`: every subagent, for every server, every time, even if the underlying tool set has not changed since the orchestrator first connected. The client cannot skip the call because it cannot know in advance which servers vary their lists per session. For an orchestrator spawning many short-lived subagents, this overhead can exceed the protocol traffic of the actual tool calls. Under this proposal the same workload is `O(servers)`: the orchestrator fetches each list once and every subagent reuses the cached result.
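
The difference comes down to the cache key, as the following minimal sketch suggests. It assumes each subagent gets its own session and that no list changes during the run; `count_list_calls` and the agent and server counts are hypothetical.

```python
def count_list_calls(subagents: int, servers: int, shared_cache: bool) -> int:
    """Count tools/list requests for one orchestrator plus its subagents."""
    cache: set[tuple[int, ...]] = set()
    calls = 0
    # Assumption: agent 0 is the orchestrator and each agent has its own session.
    for agent in range(subagents + 1):
        for server in range(servers):
            # Session-scoped lists force the agent's session into the cache key.
            key = (server,) if shared_cache else (agent, server)
            if key not in cache:
                cache.add(key)
                calls += 1
    return calls


# Illustrative numbers only: 50 subagents, 8 servers.
print(count_list_calls(50, 8, shared_cache=False))  # 408
print(count_list_calls(50, 8, shared_cache=True))  # 8
```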

If list results depended only on the server deployment and the authenticated principal, clients could cache them and invalidate on an explicit signal. [SEP-2549] specifies such a signal (a server-advertised TTL plus `notifications/*/list_changed`), but its caching model is sound only if the list does not also vary per session. Removing sessions makes that model safe; a subagent can then inherit its parent's cached lists at zero cost.

#### Cardinality is fixed at one per session

Session state has a cardinality of exactly one per session. The model gets one cart, one browser, one of whatever the server scopes to the session; it cannot have two, and it cannot have zero.

This is a problem when different pieces of state need different scopes. Consider an orchestrator that spawns several subagents to independently research products to buy. The subagents should add to the same shopping cart (they are collaborating on one order) but each needs its own browser state (they are browsing different sites in parallel).

No session boundary satisfies both:

| Session model | Cart (want: shared) | Browser (want: isolated) |
| - | :-: | :-: |
| Subagents share parent's | ✓ shared | ✗ shared (clobbers) |
| Subagents get their own | ✗ isolated | ✓ isolated |

With explicit IDs the orchestrator calls `create_basket()` once, passes the resulting `basket_id` to each subagent, and each subagent separately calls `create_browser()` for its own `browser_id`. The model decides what is shared and what is isolated per piece of state, rather than having one scope imposed on everything.
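
A minimal sketch of that flow, assuming in-memory dictionaries stand in for server state and plain functions stand in for tool calls. The `run_subagent` helper, the `brw_` prefix, and the URLs are hypothetical.

```python
import secrets

# Assumption: in-memory stand-ins for server-side state.
baskets: dict[str, list[str]] = {}
browsers: dict[str, list[str]] = {}


def create_basket() -> str:
    basket_id = f"bsk_{secrets.token_urlsafe(16)}"
    baskets[basket_id] = []
    return basket_id


def create_browser() -> str:
    browser_id = f"brw_{secrets.token_urlsafe(16)}"  # hypothetical prefix
    browsers[browser_id] = []
    return browser_id


def run_subagent(basket_id: str, url: str, sku: str) -> str:
    """Hypothetical subagent: shared basket, private browser."""
    browser_id = create_browser()  # isolated: one browser per subagent
    browsers[browser_id].append(url)
    baskets[basket_id].append(sku)  # shared: handle supplied by the orchestrator
    return browser_id


basket_id = create_basket()
first = run_subagent(basket_id, "https://shoes.example", "shoes")
second = run_subagent(basket_id, "https://hats.example", "hat")
print(baskets[basket_id])  # ['shoes', 'hat']
print(browsers[first])  # ['https://shoes.example']
```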

Because session state has no identifier, it is also not addressable from outside the session that created it. A cart created in one chat is invisible to another chat; if a user wants to resume work in a new conversation, hand something off to a different agent, or share state with a colleague, the session model provides no name for that state. An explicit `basket_id` can be passed along in each of those cases.

## Specification

### Summary of changes

1. **Remove the session concept from the protocol.** The `Mcp-Session-Id` header is removed and the spec language describing session lifecycle and session-scoped behavior is deleted. The protocol is sessionless at every layer. ([SEP-2575] removes the `initialize` handshake but explicitly defers session removal to this proposal.)

2. **List endpoints are session-independent.** With no session, the results of `tools/list`, `resources/list`, and `prompts/list` have no per-session or per-connection scope to depend on. Lists can still change for other reasons (server deployment, auth changes); caching and invalidation mechanics for those are specified separately in [SEP-2549].

3. **Stateful workflows use explicit handles.** With sessions gone, servers that need to maintain state across tool calls do so by returning an identifier from a creation tool and accepting it as a parameter on subsequent calls.

That third point is **not a protocol change**. There is no `handles/*` method, no handle type in the schema, no wire-level concept of a handle at all. From the protocol's perspective a handle is a string in a tool result and a string in a tool argument, indistinguishable from any other tool data. "Explicit state handles" is a tool-design pattern that the spec documents and recommends — in the same way it might document pagination or error-message conventions — not something it implements. The normative content of this SEP is the removal in (1); (2) follows from it, and (3) is the guidance that fills the gap.

### Explicit state handles

#### Pattern

Where a server would previously have relied on implicit session-scoped state — `add_item` calls operating on a per-session cart — it instead exposes an explicit creation tool that returns a handle:

```jsonc
// → tools/call
{ "name": "create_basket", "arguments": {} }

// ← result
{ "content": [{ "type": "text", "text": "Created basket bsk_a1b2c3" }],
  "structuredContent": { "basket_id": "bsk_a1b2c3" } }
```

The model then threads that handle through subsequent calls as an ordinary argument:

```jsonc
// → tools/call
{ "name": "add_item",
  "arguments": { "basket_id": "bsk_a1b2c3", "sku": "shoes" } }

// ← result
{ "content": [{ "type": "text", "text": "Added shoes to bsk_a1b2c3 (1 item)" }] }

// → tools/call
{ "name": "checkout",
  "arguments": { "basket_id": "bsk_a1b2c3" } }
```

Nothing here is a protocol extension: `basket_id` is an ordinary string field in `structuredContent` and an ordinary string argument to subsequent tools. This pattern is already the norm in widely deployed remote MCP servers that manage durable resources:

| Server (official, remote) | Create tool → returned ID | Operate tools taking that ID |
| - | - | - |
| [Linear](https://linear.app/docs/mcp) | `create_issue` → issue id | `get_issue`, `update_issue`, `create_comment` |
| [Notion](https://developers.notion.com/docs/mcp) | `notion-create-pages` → page id | `notion-update-page`, `notion-move-pages` |
| [GitHub](https://github.com/github/github-mcp-server#tools) | `create_pull_request` → PR number | `pull_request_read`, `update_pull_request`, `merge_pull_request` |
| [Stripe](https://docs.stripe.com/mcp) | `create_customer` → customer id | `create_invoice`, `list_subscriptions` |

The approach extends to shorter-lived objects (a browser context, an in-progress cart) by giving the created object a limited lifetime, limiting its discoverability to the principal that created it, or both. The server owns the state, the client holds a name for it, and authorization is checked on every call.
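
The server side of the basket exchange might look like the following minimal sketch. The `call_tool` dispatcher and the in-memory `BASKETS` map are hypothetical stand-ins rather than an SDK API, the checkout message is invented, and authorization and expiry are omitted for brevity.

```python
import secrets
from typing import Any

# Assumption: a real deployment would use storage shared across replicas.
BASKETS: dict[str, list[str]] = {}


def text(message: str) -> dict[str, Any]:
    """Wrap a message in the tool-result content shape."""
    return {"content": [{"type": "text", "text": message}]}


def call_tool(name: str, arguments: dict[str, Any]) -> dict[str, Any]:
    """Hypothetical tools/call handler; it reads no connection state."""
    if name == "create_basket":
        basket_id = f"bsk_{secrets.token_urlsafe(16)}"
        BASKETS[basket_id] = []
        return {**text(f"Created basket {basket_id}"),
                "structuredContent": {"basket_id": basket_id}}
    if name not in ("add_item", "checkout"):
        raise ValueError(f"unknown tool: {name}")

    # The handle arrives as an ordinary argument and selects the state.
    basket_id = arguments["basket_id"]
    items = BASKETS.get(basket_id)
    if items is None:
        return {**text(f"Unknown basket {basket_id}"), "isError": True}

    if name == "add_item":
        items.append(arguments["sku"])
        noun = "item" if len(items) == 1 else "items"
        return text(f"Added {arguments['sku']} to {basket_id} ({len(items)} {noun})")

    del BASKETS[basket_id]  # checkout consumes the basket
    return text(f"Checked out {basket_id}")


handle = call_tool("create_basket", {})["structuredContent"]["basket_id"]
call_tool("add_item", {"basket_id": handle, "sku": "shoes"})
call_tool("checkout", {"basket_id": handle})
```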

#### Guidance for servers

None of the following is normative. Handles are a tool-design pattern, not a protocol feature, and servers are free to shape them to fit their domain. The pattern works best when:

* **Handles are opaque.** A handle that encodes internal structure (`cart_user42_2026-03-11`) invites clients to parse it or models to guess it; an opaque handle such as `bsk_a1b2c3` does not.
* **Possession is not authorization (where auth exists).** For authenticated servers, validate `(handle, auth_context)` on every call; handles will end up in chat logs, copy-paste buffers, and subagent prompts. For unauthenticated servers, where the handle is necessarily a bearer token, generate it with at least 128 bits of cryptographically secure entropy and bound its lifetime. See [Security Implications](#security-implications).
* **Durability is documented in the tool description.** Handles outlive connections by design, so "the state lasts until the connection closes" no longer applies. Put the policy in the `create_*` tool's description ("returns a basket_id; baskets expire after 24h idle") so the model sees it when deciding to create state. A policy stated only in server documentation never reaches the model.
* **Expired handles return useful errors.** When a tool receives a handle for state that has expired or been destroyed, the error should say so — "basket `bsk_a1b2c3` has expired" rather than "invalid argument". A clear expiry error lets the model recover by calling `create_*` again; an opaque error typically leads to retries or failure.
* **Creation takes parameters.** `create_context(cluster="staging")` is preferable to `create_context()` followed by `set_cluster(ctx, "staging")`: one round-trip instead of two, and the state cannot exist half-configured.
* **Cleanup is available.** A `destroy_*(handle)` tool lets models release resources. A `list_*()` tool lets a model recover after losing track of what it created. Neither is required.
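
Most of these guidelines can live in one small store that the tools share. The sketch below assumes an authenticated server where the auth context reduces to a `principal` string; `BasketStore`, `HandleError`, and the method names are hypothetical.

```python
import secrets
import time
from dataclasses import dataclass, field
from typing import Callable, Iterable


class HandleError(Exception):
    """Hypothetical error whose message is returned to the model."""


@dataclass
class Basket:
    owner: str
    last_used: float
    items: list[str] = field(default_factory=list)


class BasketStore:
    def __init__(self, idle_ttl: float = 24 * 3600,
                 clock: Callable[[], float] = time.monotonic) -> None:
        self._baskets: dict[str, Basket] = {}
        self._idle_ttl = idle_ttl
        self._clock = clock

    def create(self, principal: str, items: Iterable[str] = ()) -> str:
        # Opaque handle; initial contents are supplied at creation time.
        handle = f"bsk_{secrets.token_urlsafe(16)}"
        self._baskets[handle] = Basket(principal, self._clock(), list(items))
        return handle

    def get(self, handle: str, principal: str) -> Basket:
        basket = self._baskets.get(handle)
        # Assumption: one message covers missing and foreign handles, so a
        # caller cannot probe for baskets owned by someone else.
        if basket is None or basket.owner != principal:
            raise HandleError(f"basket {handle} does not exist or was destroyed")
        now = self._clock()
        if now - basket.last_used > self._idle_ttl:
            basket.items.clear()  # drop contents, keep the record for this error
            raise HandleError(f"basket {handle} has expired; call create_basket")
        basket.last_used = now  # any successful use resets the idle timer
        return basket

    def destroy(self, handle: str, principal: str) -> None:
        self.get(handle, principal)  # same ownership and expiry checks
        del self._baskets[handle]

    def list_handles(self, principal: str) -> list[str]:
        now = self._clock()
        return [h for h, b in self._baskets.items()
                if b.owner == principal and now - b.last_used <= self._idle_ttl]


store = BasketStore()
handle = store.create("alice", items=["shoes"])
print(store.get(handle, "alice").items)  # ['shoes']
```

Expired records are kept here so the owner gets a specific error; a production store would presumably also sweep them periodically.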

#### Guidance for clients

From the client's perspective, a handle is an ordinary string in a tool result. The main client responsibility is ensuring that string survives context compaction; if the conversation is summarized and the handle is in the discarded portion, the state is orphaned. Clients that track tool-call results across compaction boundaries handle this already.
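
One possible approach is to copy identifier-like fields from discarded tool results into the summary. Since the protocol does not mark handles, this sketch relies on an assumed heuristic (string fields in `structuredContent` whose names end in `_id`); `compact` and the history shape are hypothetical.

```python
from typing import Any


def compact(history: list[dict[str, Any]], summary: str,
            keep_last: int) -> list[dict[str, Any]]:
    """Replace old entries with a summary that retains likely handles."""
    cut = max(len(history) - keep_last, 0)
    dropped, kept = history[:cut], history[cut:]
    # Assumption: handle fields follow a *_id naming convention.
    handles = [
        f"{key}={value}"
        for entry in dropped
        for key, value in entry.get("structuredContent", {}).items()
        if key.endswith("_id") and isinstance(value, str)
    ]
    if handles:
        summary += "\nIdentifiers from earlier results: " + ", ".join(handles)
    return [{"summary": summary}, *kept]


history = [
    {"structuredContent": {"basket_id": "bsk_a1b2c3"}},
    {"text": "Added shoes to the basket"},
]
compacted = compact(history, "User is shopping.", keep_last=1)
```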

### Session-independent list endpoints

With sessions removed, the results of `tools/list`, `resources/list`, and `prompts/list` have no per-session or per-connection scope to depend on. This is the only constraint this SEP places on list endpoints. It does not preclude varying the list by the authorization presented on the request: credentials are carried on each request, so a server returning different tool sets to different principals or scopes is relying on per-request input, not connection state. Lists can also still change over time for other reasons (a server deploys a new version, a user's plan or granted scopes change), and this SEP does not enumerate or restrict those.
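
For illustration, a list handler that varies by authorization can be written as a pure function of the scopes on the request. The scope names and the tool names other than `add_item` are hypothetical in this sketch.

```python
from typing import Optional

# Hypothetical tools mapped to the scope each requires (None means public).
TOOL_SCOPES: dict[str, Optional[str]] = {
    "search_products": None,
    "add_item": "cart:write",
    "issue_refund": "orders:admin",
}


def list_tools(granted_scopes: frozenset[str]) -> list[str]:
    """Depends only on per-request credentials, never on connection state."""
    return sorted(name for name, required in TOOL_SCOPES.items()
                  if required is None or required in granted_scopes)


print(list_tools(frozenset({"cart:write"})))  # ['add_item', 'search_products']
```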

How clients learn that a cached list has gone stale is the subject of [SEP-2549], which defines a server-advertised TTL on list responses and the interaction with `notifications/*/list_changed`. The two SEPs are complementary: this one removes the session as a source of variation, so there is a stable thing to cache; [SEP-2549] specifies how long to cache it and when to invalidate.
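
A client cache built on both SEPs could look roughly like this sketch. It uses a `fetch` callable that returns the list together with its `ttlMs` value (a TTL in milliseconds), and an `auth_key` string that identifies the principal and its granted scopes; `fetch` and `auth_key` are hypothetical names and do not reflect the wire format of [SEP-2549].

```python
import time
from typing import Callable

# fetch(server, auth_key) returns (tool names, ttlMs).
Fetch = Callable[[str, str], tuple[list[str], int]]


class ListCache:
    def __init__(self, fetch: Fetch,
                 clock: Callable[[], float] = time.monotonic) -> None:
        self._fetch = fetch
        self._clock = clock
        # No session in the key, so subagents can share one instance.
        self._entries: dict[tuple[str, str], tuple[float, list[str]]] = {}

    def get(self, server: str, auth_key: str) -> list[str]:
        key = (server, auth_key)
        now = self._clock()
        entry = self._entries.get(key)
        if entry is not None and now < entry[0]:
            return entry[1]  # still within the advertised TTL
        tools, ttl_ms = self._fetch(server, auth_key)
        self._entries[key] = (now + ttl_ms / 1000, tools)
        return tools

    def on_list_changed(self, server: str) -> None:
        """Drop every entry for a server after a list_changed notification."""
        self._entries = {k: v for k, v in self._entries.items() if k[0] != server}
```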

One consequence of the session-independence constraint is that servers can no longer mutate list results as a side effect of other requests. This rules out the pattern from the Motivation in which calling `connect_database()` makes `query` and `list_tables` appear in subsequent `tools/list` results. For the same effect, the server exposes `query` and `list_tables` unconditionally at list time and has them take a `connection_id` argument returned by `connect_database()`. A `query` call without a valid `connection_id` fails with an error directing the model to call `connect_database()` first; the dependency is expressed in the tool's input schema and description rather than in the list result.
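
A minimal sketch of the replacement, assuming an in-memory SQLite database stands in for the real backend and plain functions stand in for tools. The `conn_` prefix and the error wording are hypothetical, and authorization is omitted.

```python
import secrets
import sqlite3

TOOLS = ("connect_database", "list_tables", "query")
_connections: dict[str, sqlite3.Connection] = {}


def list_tools() -> list[str]:
    return list(TOOLS)  # identical before and after connect_database()


def connect_database() -> str:
    connection_id = f"conn_{secrets.token_urlsafe(16)}"  # hypothetical prefix
    _connections[connection_id] = sqlite3.connect(":memory:")  # assumed backend
    return connection_id


def _lookup(connection_id: str) -> sqlite3.Connection:
    try:
        return _connections[connection_id]
    except KeyError:
        raise ValueError(
            "invalid connection_id; call connect_database first") from None


def list_tables(connection_id: str) -> list[str]:
    rows = _lookup(connection_id).execute(
        "SELECT name FROM sqlite_master WHERE type = 'table' ORDER BY name")
    return [name for (name,) in rows]


def query(connection_id: str, sql: str) -> list[tuple]:
    return _lookup(connection_id).execute(sql).fetchall()


print(query(connect_database(), "SELECT 1 + 1"))  # [(2,)]
```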

### Consequential spec edits

Beyond the removal of §Session Management itself, several other places in the current spec define behavior in terms of session scope and need re-scoping:

* **JSON-RPC request ID uniqueness.** The spec currently requires that a request `id` "MUST NOT have been previously used by the requestor within the same session." The purpose of `id` is for the sender to correlate an incoming response with the request that produced it; the receiver only echoes it. With sessions removed, the constraint is re-scoped accordingly: a sender MUST NOT issue a request whose `id` matches that of another request it has sent and not yet received a response for. This rule is transport-agnostic, sufficient for correlation under every transport, and already satisfied by the TypeScript and Python SDKs, which use a monotonically increasing counter per client object. ([JSON-RPC 2.0 §4](https://www.jsonrpc.org/specification#request_object) itself imposes no uniqueness requirement and only requires the receiver to echo the `id`, so this remains an MCP-level constraint.)
* **SSE event ID uniqueness.** The spec currently scopes SSE event IDs as "globally unique across all streams within that session." With sessions removed, the constraint is simply that the ID is globally unique across all streams the server manages, so that a `Last-Event-ID` resolves to a single stream. The existing guidance that event IDs encode the originating stream already implies this.
* **Pagination cursor validity.** The spec currently advises clients not to "persist cursors across sessions." With sessions removed, this advice disappears. Cursor stability and snapshot consistency are outside the scope of this proposal.
* **List-endpoint variability.** The `tools/list`, `resources/list`, and `prompts/list` pages each say results "MAY change over the lifetime of the connection." These are re-scoped per [§Session-independent list endpoints](#session-independent-list-endpoints): results MAY change over time but MUST NOT vary per-connection or as a side effect of other requests on the connection.
* **Wording.** A handful of phrases that use "session" descriptively — "stateful session protocol" in the architecture overview, "available during the session" in capability negotiation, "same logical session" in authorization, the elicitation prohibition on associating state "with session IDs alone," and similar — are reworded or removed. These carry no semantic change beyond the session removal itself.
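
The two ID rules above can be sketched as follows. `InFlightRequests` and the `stream:sequence` event ID layout are assumptions for illustration, not SDK code or a format the spec mandates.

```python
import itertools
import uuid
from typing import Union

RequestId = Union[int, str]


class InFlightRequests:
    """Enforces uniqueness only among requests still awaiting a response."""

    def __init__(self) -> None:
        self._pending: set[RequestId] = set()

    def sent(self, request_id: RequestId) -> None:
        if request_id in self._pending:
            raise ValueError(f"id {request_id!r} is already in flight")
        self._pending.add(request_id)

    def answered(self, request_id: RequestId) -> None:
        self._pending.remove(request_id)  # the id may now be reused


def make_event_id(stream_id: str, sequence: int) -> str:
    # Hypothetical layout; unique server-wide as long as stream_id is.
    return f"{stream_id}:{sequence}"


def parse_event_id(last_event_id: str) -> tuple[str, int]:
    """Resolve a Last-Event-ID value to a single stream and position."""
    stream_id, _, sequence = last_event_id.rpartition(":")
    return stream_id, int(sequence)


tracker = InFlightRequests()
counter = itertools.count(1)  # a counter never repeats, so it meets the rule
tracker.sent(next(counter))
tracker.sent(next(counter))

event_id = make_event_id(uuid.uuid4().hex, 7)
```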

## Rationale

### Why remove sessions rather than just default them off?

By removing the `initialize` handshake, [SEP-2575] already addresses running MCP behind load balancers without sticky routing. The reasons for also removing sessions, rather than retaining them as an opt-in capability, are:

* **Opt-in sessions still prevent list caching.** A client cannot cache `tools/list` across session boundaries unless it knows the server does not opt into session-scoped mutation, and it cannot know that in advance. The client therefore re-fetches per session per server even though few servers opt in. The `O(subagents × servers)` cost from the Motivation section is caused by sessions being possible, not by sessions being used, so making them optional does not remove it.
* **The primitive influences server design.** Offering session-scoped state in the spec leads server authors to use it for workflows that would be better served by explicit IDs.
* **Fewer primitives reduce implementation surface.** Every protocol concept must be implemented by SDK authors, documented, and learned by new users.

### Expressiveness

A session provides exactly one scope per connection. Explicit IDs provide as many scopes as the model creates, and each can be shared or isolated independently. Anything expressible with a session is expressible with a single ID the model creates at the start of the conversation; the converse does not hold.

### Resumption

Because handles appear in tool results, they are part of the chat transcript. Any client that persists its chats (most do) therefore persists the handles automatically. Reopening a conversation after an app restart, after a page reload, or on a different device puts the handle back in front of the model with no additional resumption machinery, and this behavior is consistent across clients. Session-based state, by contrast, requires the client to persist and resend `Mcp-Session-Id` out of band, which (as covered in the Motivation) almost no clients do.

### Anticipated objections

#### Garbage collection

Sessions provide a lifecycle signal: when the session ends, state is freed. Without that signal, the model might forget to call `destroy_basket()`, and state leaks.

However, sessions do not deliver this reliably in practice. As covered in the Motivation, real clients either never end the session (per-app-launch), end it constantly (per-tool-call), or end it at moments uncorrelated with the conversation (page reload, network blip). Stateless HTTP servers behind load balancers never see a connection-close. Servers already rely on TTL-based expiry today; the session boundary is not what performs cleanup.

Explicit IDs with a documented durability policy ("baskets expire after 24h idle") use the same mechanism and make it visible.

#### Models have to carry the IDs forward

With implicit session state, the server tracks the identifier; with explicit IDs, the model is responsible for threading `basket_abc123` through every relevant call. The failure modes are hallucinating a slightly-wrong ID, or the ID falling out of context when the conversation is compacted.

Models already carry opaque identifiers through conversations routinely — file paths, URLs, commit hashes, PR numbers, UUIDs returned from prior tool calls — and current models do this reliably. Compaction is the harder case, but it affects any long-horizon state: if the compactor drops live tool-call results, the model loses track of what is in the session-scoped cart as well, not just the cart's ID.

#### IDs in chat history

A `basket_id` that can be pasted anywhere could become an unauthenticated capability in the user's chat log.

For authenticated servers, the ID should be a name, with the server checking `(id, auth_context)` on every call. Google Doc IDs sit in URLs and browser history; access is controlled by ACL, not ID secrecy. The same applies here.

For servers without authentication, the ID is necessarily a bearer token — possession is the only thing the server can check. In that case the handle should follow standard practice for unguessable capability tokens: generated from a cryptographically secure random source with at least 128 bits of entropy (e.g. UUIDv4, or 22+ characters of URL-safe base64), never derived from predictable inputs, and given a bounded lifetime. This is the same posture as other ephemeral public IDs in common use — "anyone with the link" share URLs, password-reset tokens, Stripe Checkout session IDs — and carries the same tradeoff: convenient, but anyone who obtains the token has access for its lifetime.
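
A minimal sketch of minting such a token with the standard `secrets` module, which also shows where the 22-character figure comes from. The `mint_capability` helper and the one-hour lifetime are assumptions.

```python
import math
import secrets
import time

ENTROPY_BITS = 128
LIFETIME_SECONDS = 3600  # assumption: size this to the exposure risk


def mint_capability(prefix: str = "bsk") -> tuple[str, float]:
    """Return an unguessable handle and its absolute expiry time."""
    token = secrets.token_urlsafe(ENTROPY_BITS // 8)  # 16 random bytes
    return f"{prefix}_{token}", time.time() + LIFETIME_SECONDS


handle, expires_at = mint_capability()
# Each base64 character encodes 6 bits, so 128 bits need ceil(128 / 6) characters.
print(math.ceil(ENTROPY_BITS / 6))  # 22
print(len(handle.removeprefix("bsk_")))  # 22
```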

#### Breaking change

Sessions are in the spec today; removing them breaks anyone relying on them.

An automated survey of a random sample of 1,000 open-source MCP server repositories (classified by per-repo LLM analysis) found:

| Category | Share | Migration |
| - | -: | - |
| No application-level reference to MCP session ID | 90.0% | None |
| `Map<sessionId, Transport>` routing (TS SDK boilerplate) | 3.5% | Removed by a sessionless SDK transport |
| Transport setup only (`sessionIdGenerator`, never read) | 2.8% | Delete one constructor option |
| **Session-keyed application state** | 2.5% | Migrate to explicit handles or auth principal |
| **Proxy / gateway sticky routing** | 0.7% | Needs designed replacement |
| **Auth binding** (JWT claims, PKCE verifier keyed on session) | 0.5% | Replace with server-generated nonce or token subject |

The bolded rows (3.7% in total) are the repos that use the session ID for application semantics. The hardest-hit category, gateways that spawn one upstream per session, needs a designed replacement rather than a mechanical edit; see [Backward Compatibility](#backward-compatibility).

## Backward Compatibility

This is a **breaking change** for servers that rely on protocol-level session state. The migration path depends on server category:

**Stdio servers using process-lifetime state.** These are the most common stateful servers today. Mechanically they are not broken by this proposal in their default deployment — the process lifetime still exists, and a server that keeps a single in-memory browser instance per process continues to function with a stdio client that spawns one process. However, such servers SHOULD NOT rely on process-lifetime state and SHOULD migrate to explicit handles. Process lifetime has the same undefined-scope problem this SEP removes for HTTP (whether the process corresponds to one conversation, one application launch, or something else is up to the host), and a server that depends on it cannot offer equivalent behavior over HTTP, where there is no process per client. Stdio servers never had `Mcp-Session-Id`, so the header removal itself does not affect them.

**HTTP servers using `Mcp-Session-Id`.** These are less common and must migrate to explicit handles. The migration is mechanical: replace the session-scoped state map with a handle-keyed state map, add a `create_*` tool, add the handle as a parameter to stateful tools.
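
A before-and-after sketch of those three steps, assuming plain functions stand in for tool handlers. The map names and the `_before` suffix are hypothetical.

```python
import secrets

# Before: state keyed on a transport header and created implicitly.
carts_by_session: dict[str, list[str]] = {}


def add_item_before(headers: dict[str, str], sku: str) -> int:
    cart = carts_by_session.setdefault(headers["Mcp-Session-Id"], [])
    cart.append(sku)
    return len(cart)


# After, step 1: the map is keyed on a handle.
carts_by_handle: dict[str, list[str]] = {}


def create_basket() -> str:  # step 2: an explicit creation tool
    basket_id = f"bsk_{secrets.token_urlsafe(16)}"
    carts_by_handle[basket_id] = []
    return basket_id


def add_item(basket_id: str, sku: str) -> int:  # step 3: handle as a parameter
    if basket_id not in carts_by_handle:
        raise ValueError(f"unknown basket {basket_id}; call create_basket")
    carts_by_handle[basket_id].append(sku)
    return len(carts_by_handle[basket_id])
```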

**Servers using session ID as a telemetry key.** Some servers tag traces, logs, or rate-limit buckets with the session ID to correlate activity within a session. This already works inconsistently across clients: against per-tool-call clients every event lands in its own bucket, and against clients that do not resume, the correlation breaks at every restart. These use cases need to move to a different scoping mechanism, typically the authenticated principal (bearer token subject, API key) or a request-level correlation ID.
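
One way to derive both keys per request is sketched below, assuming the credentials have already been validated. The `telemetry_keys` helper, the key prefixes, and the choice to hash API keys are hypothetical.

```python
import hashlib
import uuid
from typing import Optional


def telemetry_keys(subject: Optional[str], api_key: Optional[str]) -> dict[str, str]:
    """Hypothetical helper: a stable bucket key plus a per-request trace key."""
    if subject is not None:
        principal = f"sub:{subject}"
    elif api_key is not None:
        # Assumption: log a digest so the raw key never reaches telemetry.
        principal = "key:" + hashlib.sha256(api_key.encode()).hexdigest()[:16]
    else:
        principal = "anonymous"
    return {"principal": principal, "correlation_id": uuid.uuid4().hex}


first = telemetry_keys("alice", None)
second = telemetry_keys("alice", None)
print(first["principal"] == second["principal"])  # True
```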

**Proxies and gateways using session ID for sticky routing.** Gateways that route by `Mcp-Session-Id` lose their routing key, but they needed one only because their upstreams were stateful. If the upstream is stateless (or migrates to explicit handles, where the state key is in the tool arguments and any replica can serve it from shared storage), the gateway needs no sticky routing at all. The residual case is gateways that bridge HTTP to stdio by spawning one subprocess per session; those need a different correlation key (the authenticated principal, a cookie, or a gateway-issued header), which is a transport-layer concern rather than something this SEP defines.
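
As a rough sketch of routing by principal in the residual case, the bridge below keeps one upstream per authenticated principal. `StdioBridge` and the `spawn` callable (which would start the stdio subprocess) are hypothetical.

```python
from typing import Callable, Generic, TypeVar

Upstream = TypeVar("Upstream")


class StdioBridge(Generic[Upstream]):
    """Hypothetical HTTP-to-stdio bridge keyed on the principal."""

    def __init__(self, spawn: Callable[[], Upstream]) -> None:
        self._spawn = spawn  # assumption: starts one stdio server process
        self._upstreams: dict[str, Upstream] = {}

    def upstream_for(self, principal: str) -> Upstream:
        if principal not in self._upstreams:
            self._upstreams[principal] = self._spawn()
        return self._upstreams[principal]


bridge = StdioBridge(object)  # object() stands in for a subprocess
print(bridge.upstream_for("alice") is bridge.upstream_for("alice"))  # True
print(bridge.upstream_for("alice") is bridge.upstream_for("bob"))  # False
```

With this key, all of a principal's conversations share one subprocess; idle eviction is left out.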

**Servers binding auth artifacts to session ID.** A small number of servers store OAuth PKCE verifiers, session→user pinning maps, or JWT claims keyed on the session ID. In the PKCE case the server is already passing a correlation value through the OAuth `state` parameter (the browser callback is not an MCP request and never carried `Mcp-Session-Id`), so the change is to put a server-generated nonce in `state` instead of the session ID. Session→user pinning was a defense against the session-routing/auth decoupling described in [Security Implications](#security-implications) and is not needed once every request is independently authenticated. The migration is mostly mechanical, though worth a review since auth code is involved.
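
A minimal sketch of the PKCE change, using the standard `S256` challenge method. The function names and the in-memory `_pending` map are hypothetical, and expiry of pending entries is omitted.

```python
import base64
import hashlib
import secrets

# Assumption: nonce -> verifier; use shared storage with a TTL in production.
_pending: dict[str, str] = {}


def begin_authorization() -> dict[str, str]:
    """Return the state and PKCE parameters for the authorization request."""
    verifier = secrets.token_urlsafe(32)  # 43 characters, the PKCE minimum
    digest = hashlib.sha256(verifier.encode("ascii")).digest()
    challenge = base64.urlsafe_b64encode(digest).rstrip(b"=").decode("ascii")
    state = secrets.token_urlsafe(16)  # nonce replaces the session ID
    _pending[state] = verifier
    return {"state": state, "code_challenge": challenge,
            "code_challenge_method": "S256"}


def finish_authorization(state: str) -> str:
    """Look up the verifier for a browser callback; each nonce works once."""
    verifier = _pending.pop(state, None)
    if verifier is None:
        raise ValueError("unknown or already used state")
    return verifier
```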

**Clients.** Clients become simpler: they no longer track or resend session identifiers, nor do they need to determine whether a given server is stateful. List-endpoint caching becomes safe.

Rollout is a clean break: sessions are removed in the next spec version, with no deprecation window. Servers that currently rely on session-scoped state stay on the current protocol version until they have migrated to explicit handles. Protocol version negotiation already handles mixed-version deployments — a client that supports both versions speaks the old protocol to an unmigrated server and the new one to everyone else. This avoids shipping a version where clients support both modes simultaneously, which would prevent the caching benefit (a client cannot cache list endpoints if any connected server might be session-scoped).

## Security Implications

### Handle exposure

The main security consideration introduced by this SEP is that handles will end up in places session IDs did not — chat logs, subagent prompts, copy-paste buffers, potentially other users' screens.

This is a change in exposure surface, not a new class of vulnerability. Session IDs are already capability-bearing in practice: the Python SDK's stateful session manager, for example, routes by `Mcp-Session-Id` alone without verifying that the authenticated identity on the request matches the one that created the session, so a leaked session ID allows hijack by any other authenticated principal.[^py-sdk-hijack] The "validate `(id, auth_context)` on every call" guidance below applies equally to today's session IDs and to explicit handles; this SEP makes the requirement more visible because handles are more visible.

[^py-sdk-hijack]: [modelcontextprotocol/python-sdk#2100](https://github.com/modelcontextprotocol/python-sdk/issues/2100).

For authenticated servers, the recommended posture is the same one Google Doc IDs and GitHub PR numbers take: the ID identifies the resource, and the auth context on the request determines access. Servers that validate `(handle, auth_context)` on every call are unaffected by handle exposure.

For unauthenticated servers there is no auth context to check, so the handle is a capability token. Such handles should be generated with at least 128 bits of cryptographically secure entropy, never derived from predictable inputs, and given a bounded lifetime, following the same practice as "anyone with the link" share URLs or password-reset tokens. Exposure of such a handle grants access for its lifetime; servers should size that lifetime accordingly.

This is guidance, not a protocol requirement, since the protocol has no handle concept to enforce against.

## Reference Implementation

All official SDKs except PHP already provide a stateless mode, implemented by not generating a session ID (e.g. `sessionIdGenerator: undefined` in the TypeScript SDK, `stateless_http=True` in the Python SDK). This SEP makes that mode the only option for servers speaking the new protocol version. SDKs that support multiple protocol versions retain the session-ID-generating code path for older versions, but it is unreachable when the negotiated protocol version is the one this SEP introduces.
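
The version gate amounts to a single condition, sketched here under assumptions: `session_headers` is not an SDK function, and `"vNEXT"` and `"vOLD"` are placeholders rather than real protocol version identifiers.

```python
import uuid
from typing import Callable, Optional

SESSIONLESS_VERSIONS = {"vNEXT"}  # placeholder for the new version identifier


def session_headers(protocol_version: str,
                    generate_id: Optional[Callable[[], str]]) -> dict[str, str]:
    """Hypothetical helper: session headers to attach to a response."""
    if protocol_version in SESSIONLESS_VERSIONS or generate_id is None:
        return {}  # new version, or stateless mode on an older version
    return {"Mcp-Session-Id": generate_id()}  # legacy path, older versions only


print(session_headers("vNEXT", lambda: uuid.uuid4().hex))  # {}
print(session_headers("vOLD", None))  # {}
```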

## Future Work

This SEP deliberately does not introduce a protocol-level concept of a handle: from the wire's perspective `basket_id` is an ordinary string. A consequence is that nothing marks `basket_id` as a state handle to the client or model — the relationship between `create_basket`'s output and `add_item`'s input is inferred from naming and tool descriptions, not declared.

A follow-up proposal could make that relationship explicit, for example via shared JSON Schema `$defs` referenced across a server's tool input and output schemas, or via a tool annotation that marks a result field as a handle. That would let orchestrators identify which values are live state (for compaction, hand-off, or cleanup purposes) without parsing tool descriptions. It is left out of scope here to keep this SEP to the minimum needed to remove sessions.
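
Purely as an illustration of the `$defs` option, the sketch below assumes each tool schema embeds the same definition and that a matching `$ref` signals a link. The `BasketId` name, that convention, and `linked_fields` are hypothetical and not part of any accepted proposal.

```python
from typing import Any

DEFS = {"BasketId": {"type": "string"}}  # hypothetical shared definition

CREATE_BASKET_OUTPUT = {
    "type": "object",
    "$defs": DEFS,
    "properties": {"basket_id": {"$ref": "#/$defs/BasketId"}},
}
ADD_ITEM_INPUT = {
    "type": "object",
    "$defs": DEFS,
    "properties": {
        "basket_id": {"$ref": "#/$defs/BasketId"},
        "sku": {"type": "string"},
    },
}


def refs(schema: dict[str, Any]) -> dict[str, str]:
    """Map each top-level property that uses $ref to its reference."""
    return {name: prop["$ref"] for name, prop in schema["properties"].items()
            if "$ref" in prop}


def linked_fields(output_schema: dict[str, Any],
                  input_schema: dict[str, Any]) -> list[tuple[str, str]]:
    """Pair output and input fields that reference the same definition."""
    consumed = refs(input_schema)
    return [(out_name, in_name)
            for out_name, out_ref in refs(output_schema).items()
            for in_name, in_ref in consumed.items() if out_ref == in_ref]


print(linked_fields(CREATE_BASKET_OUTPUT, ADD_ITEM_INPUT))
# [('basket_id', 'basket_id')]
```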