# SEP-2575: Make MCP Stateless
Source: https://modelcontextprotocol.io/seps/2575-stateless-mcp

> [!NOTE]
>
> This SEP has reached Final status and is preserved as a historical record of
> the design as accepted. Changes made to the protocol after finalization are
> not reflected here. Refer to the [current
> specification](/specification/latest) and its changelog for authoritative
> requirements.

| Field | Value |
| - | - |
| **SEP** | 2575 |
| **Title** | Make MCP Stateless |
| **Status** | Final |
| **Type** | Standards Track |
| **Created** | 2025-06-18 |
| **Author(s)** | Jonathan Hefner ([@jonathanhefner](https://github.com/jonathanhefner)), Mark Roth ([@markdroth](https://github.com/markdroth)), Shaun Smith ([@evalstate](https://github.com/evalstate)), Harvey Tuch ([@htuch](https://github.com/htuch)), Kurtis Van Gent ([@kurtisvg](https://github.com/kurtisvg)) |
| **Sponsor** | Kurtis Van Gent ([@kurtisvg](https://github.com/kurtisvg)) |
| **PR** | [#2575](https://github.com/modelcontextprotocol/modelcontextprotocol/pull/2575) |

***

## Abstract

A truly stateless protocol, where every request is self-contained and can be
understood in isolation, is highly desirable for its inherent simplicity,
scalability, and reliability. The current Model Context Protocol (MCP) is not
stateless by default: the specification requires an initialization handshake
that establishes session state between the client and server, and that state
persists for the duration of the connection.

This inherent statefulness makes it difficult to run MCP at scale. Placing an
MCP server behind a standard load balancer, for example, is challenging because
a client's session is coupled to the specific server instance holding its state.

This proposal outlines a series of changes to **enable stateless MCP as the
default**, embracing a "pay as you go" model for protocol complexity and state.
Under this model, we provide simple, stateless features by default and only
introduce the overhead of stateful, long-lived connections for cases where that
functionality is actually required.

Specifically, this SEP proposes removing the state-establishing initialization
handshake and replacing it with discrete, stateless alternatives. This initial
step allows each request to be processed independently, simplifying server-side
logic and paving the way for robust, scalable deployments.

## Motivation

The Model Context Protocol (MCP) specification currently mandates a stateful
initialization handshake. This design choice creates significant challenges for
scalability, reliability, and implementation simplicity. This SEP is motivated
by the need to address these shortcomings.

### The Problem with Statefulness

The core issue is that a server must retain session state from previous requests
to understand subsequent ones. This runs counter to the design of modern,
cloud-native systems, which favor stateless services for their resilience and
scalability.

1. **Impediment to Scalability:** The most critical issue is the difficulty of
   load balancing stateful MCP. A simple stateless load balancer (e.g., L4/L7
   round-robin) cannot be used, as it would route a client's requests to
   different backend servers, none of which would have the correct session
   state. Operators are forced to implement complex and fragile solutions like
   sticky sessions, which bind a client to a specific server. This complicates
   infrastructure, can lead to uneven load distribution, and makes horizontally
   scaling the service non-trivial.
2. **Poor Resilience and Fault Tolerance:** In a stateful model, if the specific
   server instance handling a client session fails, that session state is lost.
   The client must detect the connection failure, re-establish a connection
   (likely to a new server instance via the load balancer), and perform the
   entire initialization handshake again. This process is disruptive and
   inefficient, adding complexity around "resumability".
3. **Increased Implementation Complexity:** The current model imposes a
   significant burden on developers.
   * **Server-side:** Developers must implement logic to create, manage, and
     eventually garbage-collect per-client session state. This is a common
     source of bugs and memory leaks.
   * **Client-side:** Developers must write complex code to manage a persistent
     connection and handle the inevitable network failures and reconnections,
     including the logic to resynchronize state after a disconnect.

## Design Principles

This proposal establishes a "pay as you go" model for protocol complexity,
guided by the following principles in order of preference:

1. **Prioritize Statelessness:** Whenever possible, a request must be
   self-contained, providing all information the server needs to process it
   without relying on state from previous requests.
2. **Prefer State References:** If a fully stateless exchange is not practical,
   references to state should be passed in every request.
3. **Treat Statefulness as a Last Resort:** The complexity of stateful logic and
   long-lived streaming connections should only be accepted when no simpler
   alternative exists to solve a critical use case.

### Transport Consistency

It is critical that these stateless principles are applied consistently across
all transports. Keeping the `stdio` and `http` implementations in sync ensures a
**unified developer experience**, allowing the core protocol semantics to be
learned once and applied everywhere. This consistency simplifies the creation of
transport-agnostic libraries and tooling, and prevents protocol fragmentation
where different transports behave in fundamentally different ways. A single,
coherent protocol model is essential for a healthy ecosystem.

## Specification

### Overview

This specification fundamentally refactors the MCP interaction model to be
**stateless-first**. Currently, MCP requires a three-way initialization
handshake before normal operation can begin. This handshake negotiates and
establishes several key pieces of information:

1. MCP Protocol Version
2. Server Capabilities and `serverInfo`
3. Client Capabilities and `clientInfo`

Requiring this handshake **forces the establishment of state** that is expected
to persist across all subsequent communication between client and server.
Furthermore, bundling these negotiations into a single initialization phase
creates an implied link between them, particularly between the exchange of
capabilities and a mandatory connection lifecycle.

This proposal **removes the initialization handshake** and "unbundles" its
functions into discrete, stateless components. It provides new, more clearly
defined mechanisms for clients and servers to exchange this information without
a mandatory state-creating exchange.

> **Note:** Session management (both transport-level and application-level) is
> addressed separately by [SEP-2322][SEP-2322] and [SEP-2567][SEP-2567]. This
> SEP focuses exclusively on removing the initialization handshake and providing
> stateless alternatives for version negotiation, discovery, and capabilities.

### Protocol Version

To make requests self-contained, metadata previously negotiated during the
handshake must now be included with **every request**.

#### HTTP

For HTTP, the protocol version MUST be passed as an **HTTP header**.
The header value MUST match the value provided in the request payload's `_meta`
field; otherwise the server MUST return a `400 Bad Request` (see
[SEP-2243][SEP-2243]).

* `MCP-Protocol-Version: 2025-06-18`
  * **Purpose**: To inform the server which version of the MCP specification the
    client is using for this specific request.
  * **Requirement**: This header is **MANDATORY**. Servers should reject
    requests with a missing or unsupported version.
  * This header MUST match the value in the request's `_meta`, as specified
    below.

#### Per-request Version

The `protocol-version` MUST be embedded directly within the `_meta` field of the
request payload. For HTTP, this \_meta MUST match the associated HTTP header, or
else the server should return a 400 Bad Request.

The following diff illustrates the required changes to `RequestMetaObject`:

```diff theme={null}
 export interface RequestMetaObject extends MetaObject {
   progressToken?: ProgressToken;
+  /**
+   * The MCP Protocol Version being used for this request.
+   */
+  "io.modelcontextprotocol/protocolVersion": string;
   // Additional per-request fields (clientInfo, clientCapabilities, logLevel)
   // are introduced in the Per-Request Client Capabilities section below.
 }
```
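
A minimal, non-normative sketch of how an HTTP server might check the header
against `_meta`. The `IncomingRequest` shape, the function name, and the
`reason` strings are hypothetical, and header names are assumed to be
lowercased already.

```typescript
const VERSION_KEY = "io.modelcontextprotocol/protocolVersion";

// Hypothetical, simplified view of an HTTP request with a parsed JSON body.
// Assumption: header names have already been lowercased.
interface IncomingRequest {
  headers: Record<string, string | undefined>;
  body: { params?: { _meta?: Record<string, unknown> } };
}

type VersionCheck =
  | { ok: true; version: string }
  | { ok: false; httpStatus: 400; reason: string };

function checkVersionHeader(req: IncomingRequest): VersionCheck {
  const header = req.headers["mcp-protocol-version"];
  const metaVersion = req.body.params?._meta?.[VERSION_KEY];

  // The header is mandatory on HTTP.
  if (header === undefined) {
    return { ok: false, httpStatus: 400, reason: "missing version header" };
  }
  // An absent _meta value also fails this comparison.
  if (header !== metaVersion) {
    return { ok: false, httpStatus: 400, reason: "header does not match _meta" };
  }
  return { ok: true, version: header };
}
```

The check reads only the current request, so any server instance can run it.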

#### Unsupported Protocol Versions

If a server receives a request with a protocol version it does not implement
(whether the version is unknown to the server or is a known version the server
has chosen not to support, such as an experimental or draft version), it MUST
return a JSON-RPC error response. For HTTP, the response status code MUST be
`400 Bad Request`. The error MUST conform to the following structure:

```ts theme={null}
export const UNSUPPORTED_PROTOCOL_VERSION = -32022;

export interface UnsupportedProtocolVersionError extends Omit<
  JSONRPCErrorResponse,
  "error"
> {
  error: Error & {
    code: typeof UNSUPPORTED_PROTOCOL_VERSION;
    data: {
      /**
       * An array of protocol version strings that the server supports.
       */
      supported: string[];
      /**
       * The protocol version that was requested by the client.
       */
      requested: string;
    };
  };
}
```
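
One way a server might produce this error, as a sketch. The function name, the
`httpStatus`/`body` wrapper, and the exact `message` text are assumptions; only
the error code and the `data` fields come from the structure above.

```typescript
const UNSUPPORTED_PROTOCOL_VERSION = -32022;

type RequestId = string | number;

// Hypothetical helper: returns null when the requested version is supported,
// otherwise the HTTP status and JSON-RPC error body to send.
function rejectIfUnsupported(
  id: RequestId,
  requested: string,
  supported: string[],
) {
  if (supported.includes(requested)) return null;
  return {
    httpStatus: 400, // Ignored on STDIO, which has no status codes.
    body: {
      jsonrpc: "2.0",
      id,
      error: {
        code: UNSUPPORTED_PROTOCOL_VERSION,
        message: "Unsupported protocol version", // Assumed wording.
        data: { supported, requested },
      },
    },
  };
}
```

Unknown versions and known-but-declined versions take the same path, since
neither appears in `supported`.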

#### Version Negotiation Flow

Without an initialization handshake, version negotiation happens inline:

1. The client sends a request with its preferred protocol version in the
   `MCP-Protocol-Version` header and `io.modelcontextprotocol/protocolVersion`
   `_meta` field.
2. If the server supports that version, it processes the request normally.
3. If the server does not support the requested version, it returns an
   `UnsupportedProtocolVersionError` containing its list of `supported`
   versions.
4. The client selects a mutually supported version from the list and retries.

Alternatively, a client **MAY** call `server/discover` first to learn the
server's supported versions before sending any other requests.
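
The inline flow can be sketched from the client's side as a single retry. The
`Send` callback and `requestWithNegotiation` are hypothetical, `Send` is
synchronous only to keep the example self-contained, and `clientVersions` is
assumed to be non-empty and ordered by preference.

```typescript
const UNSUPPORTED_PROTOCOL_VERSION = -32022;

type Reply =
  | { result: unknown }
  | {
      error: {
        code: number;
        message: string;
        data?: { supported: string[]; requested: string };
      };
    };

// Hypothetical transport hook: sends the request stamped with `version`.
type Send = (version: string) => Reply;

function requestWithNegotiation(
  send: Send,
  clientVersions: string[], // Assumed non-empty, most preferred first.
): { version: string; reply: Reply } {
  // Steps 1 and 2: try the preferred version.
  const preferred = clientVersions[0];
  const first = send(preferred);
  if (!("error" in first) || first.error.code !== UNSUPPORTED_PROTOCOL_VERSION) {
    return { version: preferred, reply: first };
  }

  // Steps 3 and 4: pick a mutually supported version and retry once.
  const supported = first.error.data?.supported ?? [];
  const mutual = clientVersions.find((v) => supported.includes(v));
  if (mutual === undefined) {
    throw new Error("no mutually supported protocol version");
  }
  return { version: mutual, reply: send(mutual) };
}
```

When the preferred version is accepted, negotiation costs no extra round trip.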

### Discovery for Server Capabilities

To allow clients to adapt to different server implementations, this
specification introduces a **discovery RPC**. This provides a standard mechanism
for a server to advertise its supported protocol versions and capabilities.

Servers **MUST** implement `server/discover`. Clients **MAY** call it but are
not required to — a client is free to invoke any RPC without first calling the
discovery endpoint. If a client calls an unsupported RPC, the server **MUST**
return a `Method not found` JSON-RPC error (`-32601`). For HTTP, the response
status code MUST be `404 Not Found`.
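
A sketch of a dispatcher that follows these rules. The handler table, its stub
results, and the `dispatch` function are hypothetical placeholders.

```typescript
const METHOD_NOT_FOUND = -32601;

type Handler = (params: unknown) => unknown;

interface HttpReply {
  httpStatus: number;
  body: {
    jsonrpc: "2.0";
    id: string | number;
    result?: unknown;
    error?: { code: number; message: string };
  };
}

// Hypothetical handler table with stub results.
const handlers = new Map<string, Handler>();
handlers.set("server/discover", () => ({
  supportedVersions: ["example-version"],
  capabilities: { tools: {} },
  serverInfo: { name: "example-server", version: "0.0.1" },
}));
handlers.set("tools/list", () => ({ tools: [] }));

function dispatch(
  id: string | number,
  method: string,
  params: unknown,
): HttpReply {
  // No record of earlier calls is kept, so discovery is never a precondition.
  const handler = handlers.get(method);
  if (handler === undefined) {
    const error = { code: METHOD_NOT_FOUND, message: "Method not found" };
    return { httpStatus: 404, body: { jsonrpc: "2.0", id, error } };
  }
  const result = handler(params);
  return { httpStatus: 200, body: { jsonrpc: "2.0", id, result } };
}
```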

#### `server/discover` RPC

* **Purpose**: To allow a client to query the server for its supported protocol
  versions, capabilities, and other metadata.

**Request Schema:**

```ts theme={null}
export interface DiscoverRequest extends Request {
  method: "server/discover";
  params?: {};
}
```

**Response Schema:**

```ts theme={null}
export interface DiscoverResult extends Result {
  /**
   * A list of MCP Protocol Version strings that this server supports.
   * The client should choose a version from this list for use in
   * subsequent requests.
   */
  supportedVersions: string[];

  /**
   * An object detailing the capabilities of the server.
   */
  capabilities: ServerCapabilities;

  /**
   * Information about the server software implementation.
   */
  serverInfo: Implementation;

  /**
   * Natural language instructions describing how to use the server and
   * its features. This can be used by clients to improve an LLM's
   * understanding of available tools (e.g., by including it in a system prompt).
   */
  instructions?: string;
}
```
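
A sketch of how a client might use each field of the result. The `ClientPlan`
type and `planFromDiscovery` are hypothetical, `ServerCapabilities` is
simplified to a plain record, and the presence of a `tools` key is assumed to
signal tool support.

```typescript
// Simplified copy of the schema above.
interface DiscoverResult {
  supportedVersions: string[];
  capabilities: Record<string, unknown>;
  serverInfo: { name: string; version: string };
  instructions?: string;
}

// Hypothetical summary of what the client decides after discovery.
interface ClientPlan {
  version: string;
  toolsAvailable: boolean;
  systemPrompt: string;
}

function planFromDiscovery(
  result: DiscoverResult,
  clientVersions: string[], // Most preferred first.
  basePrompt: string,
): ClientPlan {
  const version = clientVersions.find((v) =>
    result.supportedVersions.includes(v),
  );
  if (version === undefined) {
    throw new Error(`no shared version with ${result.serverInfo.name}`);
  }
  return {
    version,
    // Assumption: a `tools` key means the server offers tools.
    toolsAvailable: "tools" in result.capabilities,
    // Append the optional instructions to the system prompt when present.
    systemPrompt: result.instructions
      ? `${basePrompt}\n\n${result.instructions}`
      : basePrompt,
  };
}
```

The resulting plan lives only on the client; the server does not need to
remember that discovery happened.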

### Per-Request Client Capabilities

To complete the decoupling from the initial handshake, client capabilities are
no longer negotiated once at initialization. Instead, a client **MUST** specify
its capabilities on every request. This ensures the server is always fully
informed about what optional features the client can handle for that specific
transaction. An empty capabilities object means the client supports no optional
capabilities — servers **MUST NOT** infer capabilities from prior requests.

#### Per-Request Metadata Schema

Every request's `_meta` carries a small set of fields that previously lived in
the initialization handshake. The full `RequestMetaObject` shape is:

```ts theme={null}
export interface RequestMetaObject extends MetaObject {
  progressToken?: ProgressToken;
  /**
   * The MCP Protocol Version being used for this request.
   */
  "io.modelcontextprotocol/protocolVersion": string;
  /**
   * Identifies the client software.
   */
  "io.modelcontextprotocol/clientInfo": Implementation;
  /**
   * Capabilities of the client for this specific request.
   */
  "io.modelcontextprotocol/clientCapabilities": ClientCapabilities;
  /**
   * The desired log level for this request.
   */
  "io.modelcontextprotocol/logLevel"?: LoggingLevel;
}
```

Field semantics:

* `"io.modelcontextprotocol/protocolVersion"`: `string` — the MCP Protocol
  Version. **Required.** See the Protocol Version section above for negotiation
  details.
* `"io.modelcontextprotocol/clientInfo"`: `Implementation` — identifies the
  client software. **Required.** The `Implementation` schema requires `name` and
  `version`; other fields are optional.
* `"io.modelcontextprotocol/clientCapabilities"`: `ClientCapabilities` — the
  client's capabilities for this request. **Required.**
* `"io.modelcontextprotocol/logLevel"`: `LoggingLevel` — the desired log level
  for this request. **Optional.** If absent, the server **MUST NOT** send any
  log notifications for this request. The client opts in to log messages by
  explicitly setting a level. Replaces the `logging/setLevel` RPC.
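
The `logLevel` rule can be sketched as a small filter. The level names and the
"this severity or higher" semantics are assumed to carry over from
`logging/setLevel`, and `shouldSendLog` is a hypothetical name.

```typescript
// Assumed severity order (syslog-style), least severe first.
const LEVELS = [
  "debug",
  "info",
  "notice",
  "warning",
  "error",
  "critical",
  "alert",
  "emergency",
] as const;

type LoggingLevel = (typeof LEVELS)[number];

function shouldSendLog(
  requested: LoggingLevel | undefined, // Value from this request's _meta.
  messageLevel: LoggingLevel,
): boolean {
  // No level in _meta means the client did not opt in to any log messages.
  if (requested === undefined) return false;
  // Assumption: send messages at the requested severity or higher.
  return LEVELS.indexOf(messageLevel) >= LEVELS.indexOf(requested);
}
```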

Roots are intentionally not included as a per-request `_meta` field. Servers
that need the client's roots **MUST** request them via the MRTR
`ListRootsRequest` mechanism (see [SEP-2322][SEP-2322]), which avoids putting
potentially large root lists on every request and follows the "pay as you go"
principle.

A request missing any required field is malformed; the server **MUST** reject it
with `INVALID_PARAMS` (and `400 Bad Request` for HTTP).
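
A minimal sketch of that validation. `INVALID_PARAMS` uses the standard JSON-RPC
code `-32602`; the function names, return shape, and message text are
hypothetical, and treating a wrongly typed field like a missing one is an
assumption.

```typescript
const INVALID_PARAMS = -32602;
const NS = "io.modelcontextprotocol/";

function isObject(value: unknown): value is Record<string, unknown> {
  return typeof value === "object" && value !== null && !Array.isArray(value);
}

// Hypothetical validator: returns null for well-formed _meta, else the error.
// Assumption: a field with the wrong type counts as missing.
function validateMeta(
  meta: unknown,
): { httpStatus: number; code: number; message: string } | null {
  const fields: Record<string, unknown> = isObject(meta) ? meta : {};
  const bad: string[] = [];

  if (typeof fields[`${NS}protocolVersion`] !== "string") {
    bad.push("protocolVersion");
  }
  // Implementation requires both `name` and `version`.
  const info = fields[`${NS}clientInfo`];
  if (
    !isObject(info) ||
    typeof info.name !== "string" ||
    typeof info.version !== "string"
  ) {
    bad.push("clientInfo");
  }
  // An empty object is valid here: it declares no optional capabilities.
  if (!isObject(fields[`${NS}clientCapabilities`])) {
    bad.push("clientCapabilities");
  }

  if (bad.length === 0) return null;
  return {
    httpStatus: 400,
    code: INVALID_PARAMS,
    message: `Missing or invalid _meta fields: ${bad.join(", ")}`,
  };
}
```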

#### Response Streaming

These declared capabilities govern what the server may include in the response
stream. [SEP-2322][SEP-2322] (MRTR) defines how server-to-client interactions
are embedded inline within responses via `IncompleteResult`; this SEP specifies
that those interactions are governed by the per-request `clientCapabilities`
declared in `RequestMetaObject`.

For HTTP, any request's response **MAY** be delivered as an SSE stream
(`Content-Type: text/event-stream`) instead of a single JSON object. Only
notifications (e.g., `notifications/progress`, `notifications/message`) flow as
independent messages on this stream, followed by the final result.
Server-to-client interactions (sampling, elicitation, listRoots) are **not**
sent as independent requests — they are embedded as input requests inside an
`IncompleteResult` returned from specific request paths (e.g., `CallTool`,
`GetPrompt`, `ListResources`). The client satisfies the input requests and
retries the original request.
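
A sketch of how a client might read such a stream, assuming the SSE events have
already been parsed into JSON-RPC messages. `readResponseStream` is
hypothetical, and rejecting a stray server request by throwing is an
illustrative choice.

```typescript
interface JsonRpcMessage {
  jsonrpc: "2.0";
  id?: string | number;
  method?: string;
  params?: unknown;
  result?: unknown;
  error?: unknown;
}

// Assumption: `messages` holds the already-parsed SSE events, in order.
function readResponseStream(
  messages: JsonRpcMessage[],
  onNotification: (msg: JsonRpcMessage) => void,
): JsonRpcMessage {
  for (const msg of messages) {
    // No method: this is the final response (a result or an error).
    if (msg.method === undefined) return msg;
    // Method plus id: an independent request, which this stream never carries.
    if (msg.id !== undefined) {
      throw new Error(`unexpected server request: ${msg.method}`);
    }
    // Method without id: a notification such as notifications/progress.
    onNotification(msg);
  }
  throw new Error("stream ended before the final response");
}
```

An `IncompleteResult` would arrive as the final response, and the caller would
then gather the requested inputs and retry as SEP-2322 describes.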

#### Request Cancellation

How a client cancels an in-flight request depends on the transport:

* **HTTP.** Closing the SSE response stream **MUST** be treated by the server
  as cancellation of that request. Because each request has its own response
  stream, the transport-level disconnect is unambiguous.
* **STDIO.** The client **MUST** send a `notifications/cancelled`
  notification referencing the request ID. STDIO has a single shared channel,
  so there is no per-request stream to close.

Servers **SHOULD** stop work on a cancelled request as soon as practical and
**MUST NOT** send any further messages for it.
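
Both transports can feed one cancellation path on the server, as in this
sketch. `RequestContext` and the two event hooks are hypothetical, and the
`requestId` parameter of `notifications/cancelled` is assumed to keep its
existing name.

```typescript
type RequestId = string | number;

// Hypothetical per-request state, discarded when the request ends.
class RequestContext {
  private readonly controller = new AbortController();
  private readonly write: (message: object) => void;

  constructor(write: (message: object) => void) {
    this.write = write;
  }

  // Long-running work can watch this signal and stop early.
  get signal(): AbortSignal {
    return this.controller.signal;
  }

  cancel(): void {
    this.controller.abort();
  }

  // Drops the message and returns false once the request is cancelled.
  send(message: object): boolean {
    if (this.controller.signal.aborted) return false;
    this.write(message);
    return true;
  }
}

// HTTP: each request owns its stream, so no ID lookup is needed.
function onSseStreamClosed(ctx: RequestContext): void {
  ctx.cancel();
}

// STDIO: one shared channel, so the request is looked up by ID.
function onStdioNotification(
  inFlight: Map<RequestId, RequestContext>,
  msg: { method: string; params?: { requestId?: RequestId } },
): void {
  const id = msg.params?.requestId; // Assumed parameter name.
  if (msg.method !== "notifications/cancelled" || id === undefined) return;
  inFlight.get(id)?.cancel();
  inFlight.delete(id);
}
```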

##### Resumable Streams Are Removed

Because connection drops now implicitly cancel a request, resumable SSE streams
(via `Last-Event-ID` reconnection) are removed. They contradict the
stateless-by-default paradigm: resuming would require the server to retain
per-request state across connection failures.

Workloads that need durability or resumability **MUST** use the tasks
primitive instead, which provides explicit mechanisms for fetching results
after a connection drop.

#### Missing Required Capabilities

A server **MUST NOT** rely on capabilities the client has not declared. If
processing a request requires a capability the client did not declare in its
`clientCapabilities`, the server **MUST** return a JSON-RPC error specifying
the missing capabilities. For HTTP, the response status code MUST be
`400 Bad Request`.

```ts theme={null}
export const MISSING_REQUIRED_CLIENT_CAPABILITY = -32021;

export interface MissingRequiredClientCapabilityError extends Omit<
  JSONRPCErrorResponse,
  "error"
> {
  error: Error & {
    code: typeof MISSING_REQUIRED_CLIENT_CAPABILITY;
    data: {
      /**
       * The capabilities the server requires from the client
       * to process this request.
       */
      requiredCapabilities: ClientCapabilities;
    };
  };
}
```
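
A sketch of the check a server might run before doing any work. It compares
top-level capability keys only (nested sub-capabilities are ignored) and reports
just the missing ones; both simplifications, the function name, and the
`message` text are assumptions.

```typescript
const MISSING_REQUIRED_CLIENT_CAPABILITY = -32021;

// Simplified: top-level keys such as "sampling" or "elicitation".
type ClientCapabilities = Record<string, object>;

// Hypothetical helper: returns null when every required key was declared.
function checkCapabilities(
  id: string | number,
  declared: ClientCapabilities, // From this request's _meta only.
  required: string[],
) {
  const missing = required.filter((key) => !(key in declared));
  if (missing.length === 0) return null;

  // Assumption: report only the capabilities that were not declared.
  const requiredCapabilities: ClientCapabilities = {};
  for (const key of missing) requiredCapabilities[key] = {};

  return {
    httpStatus: 400,
    body: {
      jsonrpc: "2.0",
      id,
      error: {
        code: MISSING_REQUIRED_CLIENT_CAPABILITY,
        message: "Missing required client capability", // Assumed wording.
        data: { requiredCapabilities },
      },
    },
  };
}
```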

### `subscriptions/listen` RPC

This SEP introduces a new `subscriptions/listen` RPC that replaces the previous
HTTP GET endpoint and ensures consistent behavior between HTTP and STDIO. A
client uses it to open a long-lived channel for receiving notifications outside
the context of a specific request.

The HTTP GET endpoint used by Streamable HTTP for server-to-client messages is
**removed** in this version of the protocol. All communication uses POST.

Per [SEP-2260][SEP-2260], only notifications (not requests) flow on this
channel; server-initiated requests use MRTR (see Response Streaming above) and
are scoped to a specific client request.

#### Request Schema

```ts theme={null}
export interface SubscriptionsListenRequest extends Request {
  method: "subscriptions/listen";
  params: {
    _meta: {
      "io.modelcontextprotocol/protocolVersion": string;
      "io.modelcontextprotocol/clientInfo": Implementation;
      "io.modelcontextprotocol/clientCapabilities": ClientCapabilities;
      // ... other meta fields
    };

    /**
     * The notifications the client wants to receive on this stream.
     * Each notification type is opt-in; the server **MUST NOT** send
     * notification types the client has not explicitly requested here.
     */
    notifications: {
      /**
       * If true, receive notifications/tools/list_changed.
       */
      toolsListChanged?: boolean;

      /**
       * If true, receive notifications/prompts/list_changed.
       */
      promptsListChanged?: boolean;

      /**
       * If true, receive notifications/resources/list_changed.
       */
      resourcesListChanged?: boolean;

      /**
       * Subscribe to notifications/resources/updated for specific
       * resource URIs. Replaces the resources/subscribe RPC.
       */
      resourceSubscriptions?: string[];
    };
  };
}
```

The `notifications` field is **required** and the client **MUST** explicitly
opt in to each notification type it wants to receive. If a field within
`notifications` is omitted (or set to `false`), the server **MUST NOT** send
notifications of that type.
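
The opt-in rule can be sketched as a default-deny filter on the server.
`NotificationFilter` and `shouldDeliver` are hypothetical names, and exact
string matching of resource URIs is an assumption.

```typescript
// Mirrors the `notifications` field of SubscriptionsListenRequest.
interface NotificationFilter {
  toolsListChanged?: boolean;
  promptsListChanged?: boolean;
  resourcesListChanged?: boolean;
  resourceSubscriptions?: string[];
}

function shouldDeliver(
  filter: NotificationFilter,
  method: string,
  uri?: string, // Only relevant to notifications/resources/updated.
): boolean {
  switch (method) {
    case "notifications/tools/list_changed":
      return filter.toolsListChanged === true;
    case "notifications/prompts/list_changed":
      return filter.promptsListChanged === true;
    case "notifications/resources/list_changed":
      return filter.resourcesListChanged === true;
    case "notifications/resources/updated":
      // Assumption: URIs are compared as exact strings.
      return (
        uri !== undefined && (filter.resourceSubscriptions ?? []).includes(uri)
      );
    default:
      // Anything the client could not have opted in to is withheld.
      return false;
  }
}
```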

#### Acknowledgment Notification

The server first sends a `SubscriptionsAcknowledgedNotification` to confirm that
the subscription has been established. The subscription is long-lived and has
no natural
"completion result"; it ends when:

* the client explicitly cancels it (closing the SSE stream on HTTP, or sending
  `notifications/cancelled` on STDIO);
* the underlying connection is closed (HTTP timeout, TCP disconnect, STDIO
  process exit); or
* the server tears it down (e.g., shutdown), in which case it **MUST** close
  the SSE stream (HTTP) or send `notifications/cancelled` referencing the
  subscription's request ID (STDIO).

```ts theme={null}
export interface SubscriptionsAcknowledgedNotification extends Notification {
  method: "notifications/subscriptions/acknowledged";
  params: {
    /**
     * The notification subscriptions the server has agreed to honor.
     * Only includes notification types the server actually supports.
     * If the client requested an unsupported notification type
     * (e.g., promptsListChanged when the server has no prompts),
     * it is omitted from this set.
     */
    notifications: {
      toolsListChanged?: boolean;
      promptsListChanged?: boolean;
      resourcesListChanged?: boolean;
      resourceSubscriptions?: string[];
    };
  };
}
```
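
The acknowledged set is the intersection of what the client requested and what
the server supports, as this sketch shows. `ServerSupport` and
`buildAcknowledgment` are hypothetical, and tagging the acknowledgment itself
with the subscription ID is an assumption based on the rule in Multiple
Concurrent Subscriptions.

```typescript
interface NotificationFilter {
  toolsListChanged?: boolean;
  promptsListChanged?: boolean;
  resourcesListChanged?: boolean;
  resourceSubscriptions?: string[];
}

// Hypothetical: which notification types this server can emit.
type ServerSupport = Record<keyof NotificationFilter, boolean>;

function buildAcknowledgment(
  listenRequestId: string | number,
  requested: NotificationFilter,
  support: ServerSupport,
) {
  // Unsupported or unrequested types are omitted rather than set to false.
  const granted: NotificationFilter = {};
  if (requested.toolsListChanged && support.toolsListChanged) {
    granted.toolsListChanged = true;
  }
  if (requested.promptsListChanged && support.promptsListChanged) {
    granted.promptsListChanged = true;
  }
  if (requested.resourcesListChanged && support.resourcesListChanged) {
    granted.resourcesListChanged = true;
  }
  if (requested.resourceSubscriptions && support.resourceSubscriptions) {
    granted.resourceSubscriptions = [...requested.resourceSubscriptions];
  }

  return {
    jsonrpc: "2.0",
    method: "notifications/subscriptions/acknowledged",
    params: {
      // Assumption: the acknowledgment carries the subscription ID too.
      _meta: { "io.modelcontextprotocol/subscriptionId": listenRequestId },
      notifications: granted,
    },
  };
}
```

Comparing the acknowledged set with its own request tells the client which
notification types it will not receive.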

#### Multiple Concurrent Subscriptions

A client **MAY** have multiple active subscriptions concurrently (e.g., one
listening for tools-list changes, another for resource updates). Each
subscription is identified by the JSON-RPC request ID of its
`SubscriptionsListenRequest`.

To allow STDIO clients to demultiplex notifications belonging to different
subscriptions on the single shared channel, every notification delivered as
part of an active subscription **MUST** include the subscription's request ID
in `_meta`:

```json theme={null}
{
  "jsonrpc": "2.0",
  "method": "notifications/tools/list_changed",
  "params": {
    "_meta": {
      "io.modelcontextprotocol/subscriptionId": "<original listen request id>"
    }
  }
}
```

This same correlation pattern applies to other server-to-client notifications
that need to be associated with a specific request, such as
`notifications/progress` (which uses the originating request's ID).
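
A sketch of the demultiplexing step in a STDIO client. The `SubscriptionRouter`
class and its methods are hypothetical; only the `_meta` key comes from this
SEP.

```typescript
const SUBSCRIPTION_ID = "io.modelcontextprotocol/subscriptionId";

type RequestId = string | number;

interface JsonRpcNotification {
  method: string;
  params?: { _meta?: Record<string, unknown> };
}

type Listener = (msg: JsonRpcNotification) => void;

// Hypothetical router keyed by the listen request's JSON-RPC ID.
class SubscriptionRouter {
  private readonly listeners = new Map<RequestId, Listener>();

  register(listenRequestId: RequestId, listener: Listener): void {
    this.listeners.set(listenRequestId, listener);
  }

  // Returns false for untagged messages and for unknown subscription IDs.
  route(msg: JsonRpcNotification): boolean {
    const id = msg.params?._meta?.[SUBSCRIPTION_ID];
    if (typeof id !== "string" && typeof id !== "number") return false;
    const listener = this.listeners.get(id);
    if (listener === undefined) return false;
    listener(msg);
    return true;
  }
}
```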

#### Stopping a Subscription

* **HTTP.** Closing the SSE response stream stops the subscription.
* **STDIO.** The client sends `notifications/cancelled` referencing the listen
  request's ID. The server **MUST** stop sending notifications for that
  subscription.

#### Transport Behavior

**HTTP.** The client sends `SubscriptionsListenRequest` via `POST`. The server's
response is an open SSE stream (`Content-Type: text/event-stream`), and the
first JSON-RPC message on this stream **MUST** be a
`SubscriptionsAcknowledgedNotification`.

**STDIO.** The client sends `SubscriptionsListenRequest` at any time. The server
**MUST** acknowledge it by sending a `SubscriptionsAcknowledgedNotification`.
Subsequent notifications flow on the bidirectional STDIO channel, each tagged
with the subscription's request ID as described above. If the connection is
terminated (e.g., the server crashes and restarts), the client **MUST** re-send
`SubscriptionsListenRequest` to re-establish its subscriptions.
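
Because a restarted server remembers nothing, the client keeps the list of
subscriptions it wants and replays it. In this sketch, `StdioSubscriptions`, the
`listen-N` ID scheme, and the use of fresh IDs after a reconnect are
assumptions.

```typescript
interface NotificationFilter {
  toolsListChanged?: boolean;
  promptsListChanged?: boolean;
  resourcesListChanged?: boolean;
  resourceSubscriptions?: string[];
}

type Write = (message: object) => void;

// Hypothetical client-side record of desired subscriptions.
class StdioSubscriptions {
  private nextId = 1;
  private readonly wanted: NotificationFilter[] = [];
  private readonly meta: Record<string, unknown>;
  private write: Write;

  // `meta` holds the required per-request _meta fields.
  constructor(meta: Record<string, unknown>, write: Write) {
    this.meta = meta;
    this.write = write;
  }

  // Sends a listen request and returns its ID (the subscription ID).
  listen(filter: NotificationFilter): string {
    this.wanted.push(filter);
    return this.send(filter);
  }

  // Replays every subscription on the new connection; returns the new IDs.
  reconnect(write: Write): string[] {
    this.write = write;
    return this.wanted.map((filter) => this.send(filter));
  }

  private send(notifications: NotificationFilter): string {
    const id = `listen-${this.nextId++}`; // Assumed ID scheme.
    this.write({
      jsonrpc: "2.0",
      id,
      method: "subscriptions/listen",
      params: { _meta: this.meta, notifications },
    });
    return id;
  }
}
```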

### Deprecated and Removed RPCs

To simplify the protocol and align with the move to per-request capabilities,
the following RPC methods and notifications are removed:

* `initialize` / `notifications/initialized`: The initialization handshake is
  removed. Version negotiation is handled per-request via `MCP-Protocol-Version`
  headers and `_meta` fields. Capability discovery is handled by
  `server/discover`.
* `logging/setLevel`: Removed. The log level is now specified per-request via
  the `io.modelcontextprotocol/logLevel` `_meta` field. There is no
  replacement RPC.
* `roots/list`: Removed as a top-level server-to-client RPC. Servers that need
  the client's roots **MUST** request them via the MRTR `ListRootsRequest`
  mechanism (see [SEP-2322][SEP-2322]).
* `notifications/roots/list_changed`: Removed. Roots are fetched on demand via
  MRTR, so there is no need for a change notification.
* `resources/subscribe` / `resources/unsubscribe`: These methods are removed.
  Resource subscriptions are inherently stateful — the server must remember
  which resources each client has subscribed to. Instead, clients declare the
  resources they want updates for in the `notifications` param of the
  `subscriptions/listen` request. The server sends
  `notifications/resources/updated` on the listen stream for matching resources.
* `ping`: Removed in **both directions**. Server-to-client ping is removed
  because servers can no longer independently send requests. Client-to-server
  ping is also removed because any normal RPC call already proves server
  liveness, and transport-layer mechanisms (HTTP keep-alives, SSE comments,
  STDIO process status) handle connection-health checks more appropriately.

## Rationale

### Stateless-First by Default

The primary design decision of this SEP is to remove the mandatory
initialization handshake, making stateless interaction the default model for the
protocol. This choice is rooted in the "pay as you go" principle and the desire
to align MCP with modern, cloud-native architecture. By making the simplest
interaction model the default, we lower the barrier to entry and reduce
implementation complexity for the most common use cases. This immediately
enables straightforward horizontal scaling and improves resilience, as any
request can be handled by any server instance.

#### Alternative Considered: Optional Handshake

An alternative we considered was to keep the existing stateful handshake but
make it optional. In this model, a client could choose to either perform the
handshake to establish a persistent session or skip it and send self-contained
requests.

#### Why It Was Rejected

Supporting two parallel interaction models would have dramatically increased the
complexity of the protocol and every implementation. Servers and clients would
need to build, test, and maintain two separate logic paths, leading to a larger
surface area for bugs. It also violates the design principle of having one
clear, obvious way to perform a core function. By making a clean break, we
ensure the entire ecosystem can move forward and benefit from a simpler, more
scalable, and more robust foundation.

### Explicit Session Management

This proposal originally included dedicated `sessions/create` and
`sessions/delete` RPCs to manage the lifecycle of a logical session.

Session management is now addressed separately by [SEP-2567][SEP-2567], which
proposes removing sessions entirely and replacing them with explicit state
handles. This aligns with the [sessions-vs-sessionless
decision][sessions-decision] made by the Core Maintainers.

### Separation of Concerns

A core principle of this proposal is the "unbundling" of the monolithic
initialization handshake into a suite of discrete, single-purpose RPCs. The
original handshake mixed the concerns of protocol negotiation and capability
discovery into a single, complex interaction. The new design explicitly
separates these:

* **Discovery**: Handled exclusively by `server/discover`.
* **Capabilities**: Handled on a per-request basis via the `_meta` field or the
  `subscriptions/listen` RPC.

The goal is a more modular, flexible, and understandable
protocol. Each component now has a single, well-defined responsibility. This
allows clients to use only the parts of the protocol they need, adhering to our
"pay as you go" principle.

#### Alternative Considered: A Monolithic Handshake

We could have kept a single, monolithic handshake RPC and simply added more
parameters and complex logic to it to support the stateless-first model.

#### Why It Was Rejected

A single, do-it-all RPC is difficult to implement, test, and evolve. It forces
all clients, even the simplest ones, to be aware of the protocol's most complex
features. By separating these concerns, we've made the protocol easier to learn
and implement correctly, while also making it more flexible and extensible for
the future.

## Backward Compatibility

While this proposal attempts to preserve existing functionality and use cases,
it introduces a **fundamental, backward-incompatible change** and therefore
requires a new version of the protocol.

### Supporting Multiple Versions

While this SEP removes the `initialize` handshake, a server that wishes to
support both old and new clients **MAY** do so. Such a server can continue to
implement the old `initialize` RPC to handle legacy clients, while also exposing
the new stateless RPCs (`server/discover`, etc.) for updated clients.

Both servers and clients should be able to handle version differences
appropriately. Two example scenarios are outlined below, where vPrev denotes the
version prior to this SEP and vPost denotes a version after it.

#### Client (supporting vPrev) → Server (vPrev, vPost)

1. Client sends `initialize`.
2. Server supports vPrev, so it returns the initialization result per the vPrev
   specification.
3. Client and server communicate per vPrev.

#### Client (supporting vPrev, vPost) → Server (vPrev)

For HTTP, the client may attempt any vPost request (e.g., `tools/list` with the
MCP Protocol Version header). The server returns `400 Bad Request` (or
`Unsupported protocol version`); the client falls back to vPrev (and performs
initialization) for future requests.

For STDIO, the client cannot rely on a per-request error to detect the server's
version. A client that supports both a vPost (which does not require
initialization) **and** a legacy version that does require `initialize`
**SHOULD** probe with `server/discover` first to determine which to use:

1. Client sends `server/discover` with the MCP Protocol Version `_meta` field
   set to its preferred vPost.
2. If the server supports vPost (or any vPost-style version the client also
   supports), the client uses the discovered version for subsequent requests.
3. If the server returns `Unsupported protocol version` or `Method not found`,
   the client falls back to its supported legacy version and performs the
   `initialize` handshake.

A client that supports only vPost-style versions has no need to probe — it
simply uses its preferred version and handles `Unsupported protocol version`
errors normally.
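
The STDIO probe can be sketched as a function of the `server/discover` reply.
`ProbeReply` and `chooseMode` are hypothetical.

```typescript
const METHOD_NOT_FOUND = -32601;
const UNSUPPORTED_PROTOCOL_VERSION = -32022;

// Hypothetical, simplified reply to the server/discover probe.
type ProbeReply =
  | { result: { supportedVersions: string[] } }
  | { error: { code: number } };

type Mode =
  | { kind: "stateless"; version: string }
  | { kind: "legacy"; version: string }; // Requires `initialize`.

function chooseMode(
  reply: ProbeReply,
  postVersions: string[], // vPost-style versions, most preferred first.
  legacyVersion: string,
): Mode {
  if ("result" in reply) {
    const offered = reply.result.supportedVersions;
    const shared = postVersions.find((v) => offered.includes(v));
    if (shared === undefined) {
      throw new Error("no mutually supported protocol version");
    }
    return { kind: "stateless", version: shared };
  }

  if (
    reply.error.code === UNSUPPORTED_PROTOCOL_VERSION ||
    reply.error.code === METHOD_NOT_FOUND
  ) {
    return { kind: "legacy", version: legacyVersion };
  }

  throw new Error(`probe failed with code ${reply.error.code}`);
}
```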

## Security Implications

Without a session handshake, every request must be independently authenticated
and authorized. Implementations **MUST** ensure that authentication is not
bypassed by the removal of the initialization phase.
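
One way to meet this requirement on HTTP is to wrap every handler in the same
check, as sketched here. Bearer-token authentication, lowercased header names,
and the `verify` and `isAllowed` callbacks are assumptions; this SEP does not
prescribe an authentication scheme.

```typescript
// Hypothetical hooks supplied by the deployment.
type Verify = (token: string) => string | null; // Principal, or null.
type IsAllowed = (principal: string, method: string) => boolean;

interface AuthedRequest {
  headers: Record<string, string | undefined>; // Assumed lowercased names.
  method: string;
}

function withAuth<T>(
  verify: Verify,
  isAllowed: IsAllowed,
  handle: (principal: string, method: string) => T,
) {
  return (req: AuthedRequest): { httpStatus: number; body?: T } => {
    // Authenticate this request alone; earlier successes are not remembered.
    const match = /^Bearer (.+)$/i.exec(req.headers["authorization"] ?? "");
    const principal = match ? verify(match[1]) : null;
    if (principal === null) return { httpStatus: 401 };

    // Authorize the specific method being called.
    if (!isAllowed(principal, req.method)) return { httpStatus: 403 };
    return { httpStatus: 200, body: handle(principal, req.method) };
  };
}
```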

Beyond per-request authentication, this proposal does not introduce additional
security concerns.

## Reference Implementation

// TODO

## FAQ

### What is protocol-level statelessness?

[Wikipedia](https://en.wikipedia.org/wiki/Stateless_protocol) defines a
stateless protocol as:

> A stateless protocol is a communication protocol in which the receiver must
> not retain session state from previous requests. The sender transfers relevant
> session state to the receiver in such a way that every request can be
> understood in isolation, that is without reference to session state from
> previous requests retained by the receiver.

This does NOT mean that you can't build stateful applications on top of a
stateless protocol. HTTP is a stateless protocol, and most of the web is built
on it today. However, it does mean that the state cannot exist *in the protocol
itself*. Each request should instead carry the state it depends on (or, failing
that, a reference to state that the server or client tracks).
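
A toy sketch of the reference approach. The shopping-cart scenario, `cartId`,
and `makeInstance` are hypothetical, and an in-memory `Map` stands in for an
external store shared by all server instances.

```typescript
// Stand-in for an external store (for example, a database).
type SharedStore = Map<string, string[]>;

// Hypothetical request: `cartId` is the state reference sent every time.
interface AddItemRequest {
  cartId: string;
  item: string;
}

// Each instance keeps no per-client state of its own.
function makeInstance(store: SharedStore) {
  return (req: AddItemRequest): number => {
    const items = [...(store.get(req.cartId) ?? []), req.item];
    store.set(req.cartId, items);
    return items.length; // Cart size after this request.
  };
}

const store: SharedStore = new Map();
const instanceA = makeInstance(store);
const instanceB = makeInstance(store);

// A round-robin balancer may send these two requests to different instances.
const firstSize = instanceA({ cartId: "cart-1", item: "apple" }); // 1
const secondSize = instanceB({ cartId: "cart-1", item: "pear" }); // 2
```

The application is stateful, yet each request names the state it needs, so any
instance can handle it.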

### Does this make MCP a fully stateless protocol?

Not entirely (hence 'by default'). Depending on your interpretation of
"requests", the SSE streams mentioned (both client-initiated and
server-initiated) tend to have multiple requests within a context of a stream.
However, these streams are constrained to a single HTTP request and optional to
use, meaning that the complexity is both constrained and optional to use when
the situation requires it.

### Why is it important for STDIO to be stateless as well?

The transport MCP runs over should be only an implementation detail. If the
protocol supports functionality over one transport that doesn't map cleanly onto
another, the two are really different protocols.

Keeping every transport stateless lets developers move their services from one
transport to another without significant changes to application behavior, and
makes it easier to proxy between transports correctly. Otherwise, feature gaps
and division between implementations will persist, leading to both confusion
and incompatibility.
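
A minimal sketch of this separation, assuming hypothetical `dispatch`,
`viaStdio`, and `viaHttp` helpers and leaving out real I/O, HTTP headers, status
codes, and input validation:

```typescript
interface RpcRequest {
  jsonrpc: "2.0";
  id: number;
  method: string;
}

type RpcResponse =
  | { jsonrpc: "2.0"; id: number; result: unknown }
  | { jsonrpc: "2.0"; id: number; error: { code: number; message: string } };

// Hypothetical transport-independent core: depends only on the request.
function dispatch(req: RpcRequest): RpcResponse {
  if (req.method === "tools/list") {
    return { jsonrpc: "2.0", id: req.id, result: { tools: [] } };
  }
  // -32601 is the JSON-RPC 2.0 "Method not found" code.
  const error = { code: -32601, message: "Method not found" };
  return { jsonrpc: "2.0", id: req.id, error };
}

// STDIO framing: one JSON message per line.
function viaStdio(input: string): string {
  return input
    .split("\n")
    .filter((line) => line.trim() !== "")
    .map((line) => JSON.stringify(dispatch(JSON.parse(line))) + "\n")
    .join("");
}

// HTTP framing: one JSON message per request body.
function viaHttp(body: string): string {
  return JSON.stringify(dispatch(JSON.parse(body)));
}
```

Only the framing differs between the two adapters, so for simple
request/response exchanges a proxy would mostly need to re-frame messages rather
than track a session.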

### How does `server/discover` relate to the MCP Server Card?

The `server/discover` RPC overlaps with the [MCP Server Card][SEP-2127]
proposal, which defines a `.well-known/mcp.json` document for HTTP-based
discovery. Both mechanisms are intentionally retained: the Server Card is
well suited to HTTP (no auth required, cacheable, indexable), while
`server/discover` provides a unified RPC interface that works consistently
across HTTP and STDIO transports. The two should be aligned on content where
applicable.

## Open Questions

### What belongs in `_meta` vs. as a top-level protocol field?

This SEP moves several values previously negotiated during the handshake
(`protocolVersion`, `clientInfo`, `roots`, `logLevel`, `clientCapabilities`)
into per-request `_meta` fields under the `io.modelcontextprotocol/` namespace.
This follows the spec's allowance for "purpose-specific metadata" reserved by
definitions in the schema.
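
For illustration, a client might attach these values as sketched here. The
`withRequestMeta` helper, the simplified `RpcRequest` type, the client name, and
the version strings are assumptions made for the example.

```typescript
type Meta = Record<string, unknown>;

// Simplified request type for this sketch.
interface RpcRequest {
  jsonrpc: "2.0";
  id: number;
  method: string;
  params: { _meta?: Meta; [key: string]: unknown };
}

const NAMESPACE = "io.modelcontextprotocol/";

// Hypothetical helper: returns a copy with namespaced values added to `_meta`,
// keeping any other `_meta` entries already present.
function withRequestMeta(req: RpcRequest, values: Meta): RpcRequest {
  const meta: Meta = { ...req.params._meta };
  for (const [key, value] of Object.entries(values)) {
    meta[NAMESPACE + key] = value;
  }
  return { ...req, params: { ...req.params, _meta: meta } };
}

const listRequest = withRequestMeta(
  { jsonrpc: "2.0", id: 1, method: "tools/list", params: {} },
  {
    protocolVersion: "YYYY-MM-DD", // placeholder protocol version
    clientInfo: { name: "example-client", version: "1.0.0" },
    clientCapabilities: {},
  },
);
```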

However, this risks overloading `_meta` over time. At what point do we add
top-level fields again? One possible distinction: required protocol-level fields
(e.g., `protocolVersion`) might fit better at the top level, while optional
or extension-provided values stay in `_meta`. This question deserves broader
discussion before this SEP is finalized.

### Should `clientInfo` be part of `ClientCapabilities`?

Currently, `clientInfo` (`Implementation` type) and `clientCapabilities`
(`ClientCapabilities` type) are separate fields. In a per-request model, a
single field for all client metadata would reduce overhead. However,
`clientInfo` (identity/UI) serves a different purpose from capabilities (feature
negotiation). Should `clientInfo` be folded into `ClientCapabilities`, remain a
separate per-request `_meta` field, or be handled through a different mechanism
entirely (e.g., sent only via `subscriptions/listen`)?

## Changes since SEP became Final

This SEP is preserved as a historical record of what was accepted. The list
below tracks changes made to the specification after this SEP reached Final
status. Refer to the current
[specification](https://modelcontextprotocol.io/specification) for the
authoritative, up-to-date requirements.

* **Client identity became optional request metadata.**
  [#3002](https://github.com/modelcontextprotocol/modelcontextprotocol/pull/3002)
  made `io.modelcontextprotocol/clientInfo` optional. Clients **SHOULD** include
  it on every request unless specifically configured not to do so.
* **Server identity moved to optional result metadata.**
  [#3002](https://github.com/modelcontextprotocol/modelcontextprotocol/pull/3002)
  introduced `io.modelcontextprotocol/serverInfo` in result `_meta` and removed
  the top-level `DiscoverResult.serverInfo` field to avoid duplicate
  representations. Servers **SHOULD** include this metadata on every result
  unless specifically configured not to do so.
* **Subscriptions gained a graceful completion result.**
  [#2953](https://github.com/modelcontextprotocol/modelcontextprotocol/pull/2953)
  defined a `subscriptions/listen` result for server-initiated graceful
  closure, replacing the SEP's statement that a subscription has no natural
  completion result. Servers **SHOULD** send this result before closing the
  stream.
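
The two identity changes can be sketched from the server's side as follows. The
`clientLabel` and `withServerInfo` helpers, the `"unknown client"` fallback, and
the trimmed-down types are assumptions for illustration only.

```typescript
// Trimmed-down types for this sketch.
interface Implementation {
  name: string;
  version: string;
}
type Meta = Record<string, unknown>;
interface RpcResult {
  _meta?: Meta;
  [key: string]: unknown;
}

const CLIENT_INFO = "io.modelcontextprotocol/clientInfo";
const SERVER_INFO = "io.modelcontextprotocol/serverInfo";

// Hypothetical helper: `clientInfo` is optional, so its absence is tolerated.
function clientLabel(requestMeta: Meta = {}): string {
  const info = requestMeta[CLIENT_INFO] as Implementation | undefined;
  return info ? `${info.name}/${info.version}` : "unknown client";
}

// Hypothetical helper: omitting `info` models a server configured not to send
// its identity.
function withServerInfo(result: RpcResult, info?: Implementation): RpcResult {
  if (!info) return result;
  return { ...result, _meta: { ...result._meta, [SERVER_INFO]: info } };
}
```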

[SEP-2127]: https://github.com/modelcontextprotocol/modelcontextprotocol/pull/2127

[SEP-2243]: https://github.com/modelcontextprotocol/modelcontextprotocol/pull/2243

[SEP-2260]: https://github.com/modelcontextprotocol/modelcontextprotocol/pull/2260

[SEP-2322]: https://github.com/modelcontextprotocol/modelcontextprotocol/pull/2322

[SEP-2567]: https://github.com/modelcontextprotocol/modelcontextprotocol/pull/2567

[sessions-decision]: https://github.com/modelcontextprotocol/transports-wg/blob/main/proposals/stateless/session-removal-decision.md