# SEP-2577: Deprecate Roots, Sampling, and Logging
Source: https://modelcontextprotocol.io/seps/2577-deprecate-roots-sampling-and-logging

> [!NOTE]
>
> This SEP has reached Final status and is preserved as a historical record of
> the design as accepted. Changes made to the protocol after finalization are
> not reflected here. Refer to the [current
> specification](/specification/latest) and its changelog for authoritative
> requirements.

| Field | Value |
| - | - |
| **SEP** | 2577 |
| **Title** | Deprecate Roots, Sampling, and Logging |
| **Status** | Final |
| **Type** | Standards Track |
| **Created** | 2026-04-14 |
| **Author(s)** | Kurtis Van Gent ([@kurtisvg](https://github.com/kurtisvg)) |
| **Sponsor** | [@kurtisvg](https://github.com/kurtisvg) |
| **PR** | [#2577](https://github.com/modelcontextprotocol/modelcontextprotocol/pull/2577) |

***

## Abstract

This SEP deprecates the following core protocol features:

* **Roots** (`roots/list`, `notifications/roots/list_changed`)
* **Sampling** (`sampling/createMessage`,
  `ClientCapabilities.tasks.requests.sampling`)
* **Logging** (`logging/setLevel`, `notifications/message`)

These features are deprecated starting in the specification version that
includes this SEP (expected June 2026). They will continue to be fully
functional in all specification versions released within one year of that
version's release.

Each of those subsequent versions will in turn support the features for one year
after its own release, assuming the one-year-per-version support policy proposed
in a separate SEP. This provides implementations with an extended migration
window before the features are fully removed.

During the deprecation period, wire-level behavior is unchanged: no types are
removed, capability negotiation does not change, and existing implementations
do not break. The deprecation signals to the ecosystem that it should stop
building on these features and plan for their eventual removal.

## Motivation

The MCP specification aims to remain minimal and focused. Features that see low
adoption, overlap with existing alternatives, or impose disproportionate
implementation burden relative to their value are candidates for removal.
Keeping such features in the core specification increases the burden for every
client and server, slows protocol evolution, and makes the specification harder
to learn. The following three features meet these criteria.

Deprecating these features was proposed during a recent core contributor
meeting. This SEP formalizes that proposal with a concrete implementation plan.
See [discussion #2536][discussion-2536].

### Roots

The Roots feature provides "informational guidance" about which directories or
files a server should operate on. In practice:

* **Low adoption**: Few clients implement roots support, and few servers rely on
  it. The [feature support matrix][feature-matrix] shows limited client
  coverage.
* **Vague semantics**: The specification describes roots as informational.
  Servers are not required to respect them, which reduces their utility.
* **Overlapping alternatives**: Working directory context can be provided
  through tool parameters, resource URIs, server configuration, or environment
  variables, all of which are more explicit.
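
As a minimal sketch of these alternatives, a server could take the directory as
a tool argument and fall back to its own configuration or environment. The tool
name `search_files`, the `defaultDirectory` setting, the `WORKSPACE_DIR`
variable, and the precedence order are all hypothetical choices made for
illustration.

```typescript
// Hypothetical tool: the directory is an explicit, schema-described argument.
const searchFilesTool = {
  name: "search_files",
  description: "Search for text in files under a directory",
  inputSchema: {
    type: "object",
    properties: {
      query: { type: "string" },
      directory: { type: "string", description: "Directory to search" },
    },
    required: ["query"],
  },
};

// Hypothetical server configuration shape.
interface ServerConfig {
  defaultDirectory?: string;
}

// Assumed precedence: tool argument, then server config, then environment.
function resolveDirectory(
  args: { directory?: string },
  config: ServerConfig,
  env: Record<string, string | undefined>,
): string {
  const directory =
    args.directory ?? config.defaultDirectory ?? env["WORKSPACE_DIR"];
  if (directory === undefined) {
    throw new Error(`${searchFilesTool.name}: no directory was provided`);
  }
  return directory;
}
```

Failing when no source supplies a directory keeps the scope of each call
explicit instead of leaving it to an advisory hint.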

### Sampling

Sampling allows servers to request LLM completions from the client. While
conceptually powerful, it has struggled with adoption:

* **Complex to implement**: A correct sampling implementation requires
  human-in-the-loop approval, model selection logic, security safeguards,
  and (since SEP-1577) tool loop support. This complexity has contributed to low
  client adoption.
* **Low adoption**: The [feature support matrix][feature-matrix] shows that few
  clients support sampling, despite the feature being available since the
  November 2024 specification.
* **Direct alternatives**: Servers that need LLM capabilities can integrate
  directly with LLM provider APIs, giving them full control over model
  selection, parameters, and streaming.
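
A server migrating in this direction might translate the parameters it used to
send via `sampling/createMessage` into a request for its own provider. In this
sketch, `TextSamplingParams` is an assumed text-only simplification of
`CreateMessageRequestParams`, and `ProviderRequest` is a hypothetical shape that
does not correspond to any real provider's API.

```typescript
type Role = "user" | "assistant";

// Assumed text-only subset of the sampling request parameters.
interface TextSamplingParams {
  messages: { role: Role; content: { type: "text"; text: string } }[];
  systemPrompt?: string;
  maxTokens: number;
}

// Hypothetical provider request; real provider APIs use their own field names.
interface ProviderRequest {
  model: string;
  system?: string;
  messages: { role: Role; text: string }[];
  maxOutputTokens: number;
  stream: boolean;
}

// The server picks the exact model and streaming mode itself.
function toProviderRequest(
  params: TextSamplingParams,
  model: string,
  stream = false,
): ProviderRequest {
  return {
    model,
    system: params.systemPrompt,
    messages: params.messages.map((m) => ({
      role: m.role,
      text: m.content.text,
    })),
    maxOutputTokens: params.maxTokens,
    stream,
  };
}
```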

### Logging

Logging allows servers to send structured log messages to clients via the
protocol:

* **Overlapping infrastructure**: Standard logging mechanisms (stderr for stdio
  transports, OpenTelemetry for structured observability) are mature, widely
  adopted, and better suited to logging than an application-protocol channel.
* **Low value relative to complexity**: Keeping log message types, severity
  levels, and the `logging/setLevel` request in the core specification increases
  the implementation surface for all clients and servers.
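
For a stdio server, one possible replacement is a small logger that writes to
stderr and takes its threshold from local configuration rather than from
`logging/setLevel`. This is a minimal sketch: `createLogger` and the
one-JSON-object-per-line format are hypothetical, and the level names follow
the syslog severities.

```typescript
// Syslog severities, ordered from least to most severe.
const LEVELS = [
  "debug",
  "info",
  "notice",
  "warning",
  "error",
  "critical",
  "alert",
  "emergency",
] as const;
type Level = (typeof LEVELS)[number];

// Hypothetical helper. In Node.js, console.error writes to stderr, so stdout
// stays reserved for protocol messages.
function createLogger(
  minLevel: Level,
  write: (line: string) => void = (line) => console.error(line),
) {
  const threshold = LEVELS.indexOf(minLevel);
  return (level: Level, message: string): void => {
    // Drop anything less severe than the configured threshold.
    if (LEVELS.indexOf(level) >= threshold) {
      write(JSON.stringify({ level, message }));
    }
  };
}
```

A logger created with `createLogger("warning")` discards `info` messages and
emits `warning` and more severe ones.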

[discussion-2536]: https://github.com/modelcontextprotocol/modelcontextprotocol/discussions/2536

[feature-matrix]: https://modelcontextprotocol.io/clients#feature-support-matrix

## Specification

### Overview of changes

1. Mark deprecated features with `@deprecated` annotations in the schema
2. Add deprecation notices to feature documentation pages
3. Make no wire-level protocol changes during the deprecation period

### Schema changes

Add `@deprecated` JSDoc annotations to the following items in
`schema/draft/schema.ts`. No types, interfaces, or union members are removed.

#### Deprecated capabilities

| Capability | Description |
| - | - |
| `ClientCapabilities.roots` | Client capability for listing roots |
| `ClientCapabilities.sampling` | Client capability for LLM sampling |
| `ClientCapabilities.tasks.requests.sampling` | Task-augmented sampling sub-capability |
| `ServerCapabilities.logging` | Server capability for log messages |

#### Deprecated types — Roots

| Type | Description |
| - | - |
| `Root` | Represents a root directory or file |
| `ListRootsRequest` | Server-to-client request for `roots/list` |
| `ListRootsResult` | Result containing roots array |
| `ListRootsResultResponse` | JSON-RPC response wrapper |
| `RootsListChangedNotification` | Client notification when roots change |

#### Deprecated types — Sampling

| Type | Description |
| - | - |
| `CreateMessageRequestParams` | Parameters for `sampling/createMessage` |
| `CreateMessageRequest` | Server-to-client request for sampling |
| `CreateMessageResult` | Result from a sampling request |
| `CreateMessageResultResponse` | JSON-RPC response wrapper |
| `SamplingMessage` | A message in a sampling conversation |
| `SamplingMessageContentBlock` | Content block union for sampling messages |
| `ToolChoice` | Controls model tool selection during sampling |
| `ToolUseContent` | Tool use content block in sampling messages |
| `ToolResultContent` | Tool result content block in sampling messages |
| `ModelPreferences` | Server preferences for model selection |
| `ModelHint` | Hints for model selection |

#### Deprecated types — Logging

| Type | Description |
| - | - |
| `LoggingLevel` | Syslog severity level enum |
| `SetLevelRequestParams` | Parameters for `logging/setLevel` |
| `SetLevelRequest` | Client-to-server request to set level |
| `SetLevelResultResponse` | JSON-RPC response wrapper |
| `LoggingMessageNotificationParams` | Parameters for log message notification |
| `LoggingMessageNotification` | Server-to-client log message |

#### Annotation format

Each deprecated item SHOULD receive a JSDoc `@deprecated` tag with a brief
explanation:

```typescript
export interface ClientCapabilities {
  /**
   * Present if the client supports listing roots.
   *
   * @deprecated Deprecated as of this specification version. Will be included
   * in all versions released within one year, then may be removed.
   */
  roots?: {
    listChanged?: boolean;
  };
  // Other capability fields omitted.
}
```
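
To confirm that every type in the tables carries the tag, a rough text-based
check could look like the sketch below. The helper `isMarkedDeprecated` and the
sample source are hypothetical, and the check assumes each type is declared as
`export interface` or `export type` directly after its JSDoc comment.

```typescript
// Hypothetical helper: finds the JSDoc block immediately preceding the
// exported declaration and checks it for an @deprecated tag.
function isMarkedDeprecated(source: string, typeName: string): boolean {
  const pattern = new RegExp(
    String.raw`/\*\*((?:(?!\*/)[\s\S])*)\*/\s*export\s+(?:interface|type)\s+${typeName}\b`,
  );
  return pattern.exec(source)?.[1]?.includes("@deprecated") ?? false;
}

// Illustrative schema excerpt; the fields are simplified assumptions.
const sample = `
/**
 * Represents a root directory or file.
 *
 * @deprecated Deprecated as of this specification version.
 */
export interface Root { uri: string; }

/** Hints for model selection. */
export interface ModelHint { name?: string; }
`;

const missing = ["Root", "ModelHint"].filter(
  (typeName) => !isMarkedDeprecated(sample, typeName),
);
console.log(missing.join(", ")); // ModelHint
```

Capability properties such as `roots` are nested fields rather than exported
declarations, so this pattern does not cover them.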

#### Union types

The following union types reference deprecated types but MUST NOT be modified
during the deprecation period. They will be updated when the deprecated types
are removed:

* `ClientNotification` (includes `RootsListChangedNotification`)
* `ClientResult` (includes `CreateMessageResult`, `ListRootsResult`)
* `ServerRequest` (includes `CreateMessageRequest`, `ListRootsRequest`)
* `ServerNotification` (includes `LoggingMessageNotification`)
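
The sketch below shows why leaving the unions intact matters for existing code.
It uses a deliberately reduced `ServerRequest` (only the `method` discriminant),
and `describeRequest` is a hypothetical function.

```typescript
/** @deprecated Still part of the union during the deprecation period. */
interface ListRootsRequest {
  method: "roots/list";
}

/** @deprecated Still part of the union during the deprecation period. */
interface CreateMessageRequest {
  method: "sampling/createMessage";
}

// Simplified stand-in for the schema's union type.
type ServerRequest = ListRootsRequest | CreateMessageRequest;

// Hypothetical dispatcher that switches over every union member.
function describeRequest(request: ServerRequest): string {
  switch (request.method) {
    case "roots/list":
      return "list roots (deprecated)";
    case "sampling/createMessage":
      return "sample from an LLM (deprecated)";
  }
}
```

The `@deprecated` tag does not cause compile errors, so this switch keeps
compiling. Dropping a member from the union would turn its `case` label into a
type error.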

### Documentation changes

Add a deprecation warning block at the top of each feature's documentation page,
after the title:

**`docs/specification/draft/client/roots.mdx`:**

```mdx
<Warning>
**Deprecated**: The Roots feature is deprecated as of this specification
version. It will remain fully functional in all specification versions released
within one year of the <YYYY-MM-DD> release. Each of those versions will
continue to support it for one year after its own release.
</Warning>
```

**`docs/specification/draft/client/sampling.mdx`:**

```mdx
<Warning>
**Deprecated**: The Sampling feature is deprecated as of this specification
version. It will remain fully functional in all specification versions released
within one year of the <YYYY-MM-DD> release. Each of those versions will
continue to support it for one year after its own release.
</Warning>
```

**`docs/specification/draft/server/utilities/logging.mdx`:**

```mdx
<Warning>
**Deprecated**: The Logging feature is deprecated as of this specification
version. It will remain fully functional in all specification versions released
within one year of the <YYYY-MM-DD> release. Each of those versions will
continue to support it for one year after its own release.
</Warning>
```

### Capability negotiation

During the deprecation period, capability negotiation is **unchanged**:

* Clients and servers that support deprecated features SHOULD continue to
  declare the corresponding capabilities.
* Implementations that encounter deprecated capabilities MUST still handle them
  correctly.
* Implementations SHOULD emit a warning (e.g., in logs or developer tooling)
  when deprecated capabilities are negotiated.
* New implementations SHOULD NOT add support for deprecated features unless
  needed for backward compatibility with existing counterparts.
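
One way to combine the "MUST still handle" and "SHOULD emit a warning" rules is
to report deprecated capabilities without altering them. This is a minimal
sketch: the capability paths come from the table of deprecated capabilities,
while the trimmed interfaces, the function names, and the warning text are
hypothetical.

```typescript
// Trimmed to the deprecated fields; the real interfaces contain more.
interface ClientCaps {
  roots?: object;
  sampling?: object;
  tasks?: { requests?: { sampling?: object } };
}
interface ServerCaps {
  logging?: object;
}

// Hypothetical helper: lists the deprecated capabilities that were declared.
function findDeprecated(client: ClientCaps, server: ServerCaps): string[] {
  const found: string[] = [];
  if (client.roots) found.push("ClientCapabilities.roots");
  if (client.sampling) found.push("ClientCapabilities.sampling");
  if (client.tasks?.requests?.sampling) {
    found.push("ClientCapabilities.tasks.requests.sampling");
  }
  if (server.logging) found.push("ServerCapabilities.logging");
  return found;
}

// Hypothetical hook: warns locally and returns the capabilities unmodified.
function onNegotiated(
  client: ClientCaps,
  server: ServerCaps,
  warn: (message: string) => void,
): { client: ClientCaps; server: ServerCaps } {
  for (const capability of findDeprecated(client, server)) {
    warn(`${capability} is deprecated (SEP-2577)`);
  }
  return { client, server };
}
```

Passing `warn` in as a callback lets the host route the message to its logs or
developer tooling, so nothing extra is sent over the wire.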

### Timeline

* **Deprecated**: In the next specification release (currently planned for June
  2026).
* **Included in subsequent releases**: All specification versions released
  within one year of this version's release MUST continue to include these
  features as deprecated.
* **Per-version support**: Each version that includes these features will
  support them for one year after that version's release, per the
  one-year-per-version support policy proposed in a separate SEP.
* **Removal**: Specification versions released more than one year after this
  version's release MAY remove these features entirely.
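
The two one-year windows can be sketched as date arithmetic. The release dates
below are hypothetical placeholders, the helper names are illustrative, and the
sketch assumes "within one year" includes the anniversary date itself.

```typescript
// Adds one calendar year to a YYYY-MM-DD date, computed in UTC.
function addOneYear(date: string): string {
  const d = new Date(`${date}T00:00:00Z`);
  d.setUTCFullYear(d.getUTCFullYear() + 1);
  return d.toISOString().slice(0, 10);
}

// Assumption: the boundary is inclusive. YYYY-MM-DD strings compare
// chronologically, so plain string comparison is sufficient.
function mustInclude(deprecatedIn: string, release: string): boolean {
  return release <= addOneYear(deprecatedIn);
}

// Per-version support lasts one year after that version's own release.
function supportedUntil(release: string): string {
  return addOneYear(release);
}

const deprecatedIn = "2026-06-30"; // hypothetical release date
console.log(mustInclude(deprecatedIn, "2027-06-30")); // true
console.log(mustInclude(deprecatedIn, "2027-07-01")); // false
console.log(supportedUntil("2027-06-30")); // 2028-06-30
```

Under these assumptions, a version released on the last day of the inclusion
window would keep the features supported until two years after the deprecating
release.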

## Rationale

### Why deprecate rather than move to extensions?

These features are already implemented in many clients and servers. The
extensions mechanism (SEP-2133) specifies that unless an extension is provided,
implementations must behave as if the extension is not present. Retrofitting
this logic into existing SDKs, especially across multiple protocol versions,
would be complex and error-prone. Deprecation followed by removal is less
disruptive: implementations can continue using the features as-is during the
transition period, then stop using them once they are removed.

### Why deprecate rather than remove immediately?

While adoption of these features is low, they are still in use. Removing them
immediately would cause unnecessary churn and disruption for users, client and
server owners, and SDK builders. A deprecation window minimizes this impact by
giving the ecosystem time to migrate at its own pace.

### Why these three features specifically?

These were identified during a core contributor meeting as the features with the
weakest adoption-to-complexity ratio. Each has viable alternatives outside the
protocol, and none are critical to the core resource/tool/prompt interaction
model that defines MCP. See [discussion #2536][discussion-2536].

## Backward Compatibility

During the deprecation period, there are **no backward compatibility issues**.
All deprecated features continue to work identically. No wire-level changes are
introduced.

After removal (permitted only in specification versions released more than one
year after this version):

* Implementations negotiating an older protocol version that includes these
  features will still have access to them through that version's schema.
* Implementations negotiating a version that has removed these features will no
  longer have access to them.
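
An implementation that supports versions on both sides of the removal could
gate the affected methods on the negotiated version. In this sketch, the method
names come from the Abstract, while `isMethodAvailable`, the example version
strings, and the assumption that all three features are removed in the same
version are hypothetical.

```typescript
// Methods belonging to Roots, Sampling, and Logging.
const DEPRECATED_METHODS = new Set<string>([
  "roots/list",
  "notifications/roots/list_changed",
  "sampling/createMessage",
  "logging/setLevel",
  "notifications/message",
]);

// Hypothetical gate. Assumes YYYY-MM-DD version strings and a single removal
// version; `removedIn` is undefined while no version has removed the features.
function isMethodAvailable(
  method: string,
  negotiatedVersion: string,
  removedIn?: string,
): boolean {
  if (!DEPRECATED_METHODS.has(method)) return true; // not affected by this SEP
  if (removedIn === undefined) return true; // still in the deprecation period
  return negotiatedVersion < removedIn; // only older versions retain access
}

// Hypothetical version strings, for illustration only.
console.log(isMethodAvailable("roots/list", "2027-01-15", "2027-09-01")); // true
console.log(isMethodAvailable("roots/list", "2027-09-01", "2027-09-01")); // false
```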

## Security Implications

Deprecating and eventually removing these features has a **net positive** effect
on security:

* **Sampling** is the most security-sensitive of the three. It allows servers to
  request LLM completions through the client, which creates an attack surface
  for prompt injection and data exfiltration. Removing it reduces this risk.
* **Roots** exposes information about the client's filesystem to servers.
  Removing it reduces the risk of servers using root information to attempt
  directory traversal or access files outside intended boundaries.
* **Logging** has minimal security implications, but removing it simplifies the
  protocol surface area.

No new security concerns are introduced by deprecation.

## Reference Implementation

No reference implementation is required. This SEP only marks existing
functionality as deprecated and introduces no new protocol behavior.