# SEP-2596: Specification Feature Lifecycle and Deprecation Policy
Source: https://modelcontextprotocol.io/seps/2596-spec-feature-lifecycle-and-deprecation

> [!NOTE]
>
> This SEP has reached Final status and is preserved as a historical record of
> the design as accepted. Changes made to the protocol after finalization are
> not reflected here. Refer to the [current
> specification](/specification/latest) and its changelog for authoritative
> requirements.

| Field | Value |
| - | - |
| **SEP** | 2596 |
| **Title** | Specification Feature Lifecycle and Deprecation Policy |
| **Status** | Final |
| **Type** | Process |
| **Created** | 2026-04-17 |
| **Author(s)** | Den Delimarsky ([@localden](https://github.com/localden)) |
| **Sponsor** | [@localden](https://github.com/localden) |
| **PR** | [#2596](https://github.com/modelcontextprotocol/modelcontextprotocol/pull/2596) |

***

## Abstract

This SEP defines a lifecycle for individual features within the Model Context Protocol
specification, separate from the revision lifecycle of the specification document itself. It
introduces three feature states (Active, Deprecated, Removed), the criteria and procedure for
moving between them, a minimum window between deprecation and removal, and the documentation
required at each transition. The goal is a predictable timeline that SDK authors and implementers
can plan migrations against when protocol surface area is retired.

## Motivation

The specification has already retired or signaled retirement of several features, but each case
has been handled ad hoc:

* The HTTP+SSE transport is described as "deprecated" in the
  [Streamable HTTP backwards-compatibility guidance][transports-compat], with no stated removal
  date.
* The `includeContext` values `"thisServer"` and `"allServers"` are labeled "soft-deprecated" in
  [`sampling/createMessage`][sampling-includecontext] and in `schema.ts`, with the note that they
  "may be removed in future spec releases."
* JSON-RPC batching was added in revision `2025-03-26` and removed in `2025-06-18`, a single
  release later, with no deprecation period.
* Open proposals such as consolidating `Resource` and `ResourceTemplate` ([#1540][issue-1540]) and
  deprecating roots, sampling, and logging ([SEP-2577][sep-2577]) would each retire existing
  surface area but have no process to follow.

This inconsistency has costs. Implementers cannot tell whether "deprecated" and "soft-deprecated"
mean different things, or how long either state lasts before removal. Community questions such as
[discussion #2177][disc-2177] (asking when the SSE transport will actually be removed) have no
policy to point to. At the [NYC maintainer meeting][nyc-2026-03-31], large implementers described
indefinite support for past protocol versions as "corrosive tech debt." The [Stability over
velocity][design-principles] design principle observes that "removing from \[the spec] is nearly
impossible" but offers no path for the cases where removal is warranted.

The Core Maintainers agreed at the [April 1, 2026 meeting][cm-2026-04-01] that MCP needs "a formal
versioning status and a defined deprecation cycle" with "direction agreed, mechanics TBD." This SEP
proposes those mechanics.

## Specification

### Scope

This policy governs **features** of the MCP core specification: protocol messages, capabilities,
transports, schema types, and normative behavioral requirements. It does not govern the
independent lifecycle of SDK-specific APIs, registry policies, or the revision lifecycle of the
specification document itself (Draft, Current, Final), which is defined in the [versioning
guide][versioning].

This document uses "Final" in two senses: a specification *revision* is Final when superseded by a
later one (per the versioning guide), and a *SEP* reaches Final when its status advances per the
[SEP guidelines][sep-guidelines]. Context usually disambiguates; where it does not, this document
writes "the SEP reaches Final" or "Final revision" explicitly.

### Feature states

A specification feature is in exactly one of three states:

| State | Meaning | Implementer expectation |
| - | - | - |
| **Active** | The feature is part of the Current specification revision with no planned removal. | Implement per the feature's normative requirements. |
| **Deprecated** | The feature remains in the specification but is scheduled for removal. A migration path is documented (see below). | New implementations SHOULD NOT adopt the feature. Existing implementations SHOULD migrate before the feature's earliest removal. |
| **Removed** | The feature has been deleted from `draft` and will be absent from the next Current revision. It remains documented in the Final revision it last appeared in. | Implementations targeting that next Current revision MUST NOT depend on the feature. |

The term "soft-deprecated" is retired. Existing uses in the specification are reclassified as
Deprecated under this policy (see [Transition](#transition)).

Removal from the specification does not oblige an SDK to drop the feature from releases that
continue to support an earlier revision in which it was Active or Deprecated; that timeline is
governed by the SDK's own revision-support policy (see [Open Questions](#open-questions)).

A Deprecated feature MAY be restored to Active by a SEP that supersedes the deprecation SEP and
documents the changed circumstances. Restoration follows the same approval path as deprecation. If
the feature is later deprecated again, the minimum deprecation window in [Deprecating a
feature](#deprecating-a-feature) is measured afresh from the revision in which the new deprecation
takes effect.
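
The states and their permitted transitions can be summarized as a small lookup table. This is an
informative sketch, not part of the policy: the type and function names are hypothetical, and the
empty row for Removed is an assumption based on this policy describing no transition out of that
state.

```typescript
// Hypothetical names; an informative model of the lifecycle, not a normative artifact.
type FeatureState = "Active" | "Deprecated" | "Removed";

// What authorizes a given transition.
type Approval = "SEP" | "Core Maintainer decision";

// Permitted transitions, keyed by the current state.
const TRANSITIONS: Record<FeatureState, Partial<Record<FeatureState, Approval>>> = {
  Active: { Deprecated: "SEP" },
  Deprecated: { Active: "SEP", Removed: "Core Maintainer decision" },
  Removed: {}, // Assumption: the policy describes no path out of Removed.
};

// Returns the required approval, or undefined when the transition is not defined.
function approvalFor(from: FeatureState, to: FeatureState): Approval | undefined {
  return TRANSITIONS[from][to];
}
```

In this model `approvalFor("Active", "Removed")` is `undefined`: a feature passes through
Deprecated before it can be removed.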

### Deprecating a feature

A feature MAY be proposed for deprecation when at least one of the following holds:

* It has been superseded by another feature that covers the same use cases.
* It presents a security, privacy, or interoperability risk that cannot be mitigated in place.
* Ecosystem telemetry or SDK maintainer consensus indicates negligible adoption relative to its
  maintenance cost.

Deprecation is a specification change and therefore requires a SEP per the [SEP
guidelines][sep-guidelines]. The deprecation SEP MUST:

1. Identify the feature by name and link to its definition in `schema.ts` (where applicable) and
   the specification prose.
2. State the rationale against the criteria above.
3. Document the migration path, or state explicitly that none is required. If the migration path
   names a replacement feature, that feature MUST be Active in the revision in which the
   deprecation takes effect; the replacement and the deprecation MAY land in the same revision. A
   feature is not deprecated under this policy while its documented replacement is still only in
   `draft`.
4. Specify the **minimum deprecation window**: the number of months, at least twelve, that the
   feature MUST remain Deprecated before it is eligible for removal. The window is measured from
   the release of the specification revision in which the feature is first marked Deprecated, not
   from the date the SEP reaches Final. The feature becomes eligible for removal in the first
   specification revision released as Current on or after the window elapses; that point is the
   feature's **earliest removal**.
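
The earliest-removal rule in item 4 can be sketched as follows. The names, revision identifiers,
and release dates are hypothetical, and counting the window in UTC calendar months is an
assumption, since the policy does not specify month arithmetic.

```typescript
// Hypothetical model of a revision; `id` is treated as an opaque label.
interface Revision {
  id: string;
  releasedAsCurrent: Date;
}

// Assumption: UTC calendar months. A day missing from the target month rolls into the next month.
function addMonths(date: Date, months: number): Date {
  const result = new Date(date.getTime());
  result.setUTCMonth(result.getUTCMonth() + months);
  return result;
}

// First revision released as Current on or after the window elapses, if one is known yet.
function earliestRemoval(
  deprecatedIn: Revision,
  windowMonths: number,
  revisions: Revision[],
): Revision | undefined {
  if (windowMonths < 12) {
    throw new RangeError("the minimum deprecation window is at least twelve months");
  }
  // The clock starts at the revision release, not at the date the SEP reaches Final.
  const elapsed = addMonths(deprecatedIn.releasedAsCurrent, windowMonths).getTime();
  return revisions
    .filter((r) => r.releasedAsCurrent.getTime() >= elapsed)
    .sort((a, b) => a.releasedAsCurrent.getTime() - b.releasedAsCurrent.getTime())[0];
}

// Hypothetical releases on a six-month cadence.
const sampleRevisions: Revision[] = [
  { id: "rev-A", releasedAsCurrent: new Date("2030-01-15") },
  { id: "rev-B", releasedAsCurrent: new Date("2030-07-15") },
  { id: "rev-C", releasedAsCurrent: new Date("2031-01-15") },
  { id: "rev-D", releasedAsCurrent: new Date("2031-07-15") },
];
```

With these sample dates, a feature deprecated in `rev-A` has its earliest removal at `rev-C` under
a twelve-month window and at `rev-D` under a thirteen-month window, because eligibility rounds up
to the next release.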

When the deprecation SEP reaches Final the deprecation is scheduled: the following changes land in
the draft specification (`schema/draft/` and `docs/specification/draft/`). The feature becomes
Deprecated when the revision carrying these changes is released as Current under the [versioning
guide][versioning], and the minimum deprecation window is counted from that release. Anchoring the
clock to the revision release means every feature deprecated in the same revision shares one
earliest removal rather than each carrying a date derived from when its own SEP happened to land.

* The feature's entry in `schema.ts` gains a `@deprecated` JSDoc tag referencing the deprecation
  SEP and the revision in which the deprecation takes effect.
* The specification prose for the feature gains a deprecation notice with the same information.
* The `changelog.mdx` for that revision gains an entry under a "Deprecated" heading. This SEP
  introduces "Deprecated" and "Removed" as standing changelog headings alongside the existing
  Major/Minor/Other groupings.
* The feature is added to the [deprecated registry](#the-deprecated-registry) with its deprecation
  SEP, the revision in which it became Deprecated, its migration path, and its earliest removal.
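
As an illustration of the schema annotation, the sketch below marks a field deprecated while
leaving it in the type. The interface, both fields, and the wording of the tag are hypothetical;
`SEP-XXXX` and `YYYY-MM-DD` are placeholders.

```typescript
// Hypothetical schema entry; not part of the MCP schema.
interface ExampleParams {
  /** Replacement field, Active in the revision in which the deprecation takes effect. */
  mode?: "fast" | "thorough";

  /**
   * @deprecated Deprecated by SEP-XXXX as of revision YYYY-MM-DD. Use `mode` instead.
   */
  legacyFast?: boolean;
}

// A Deprecated field remains in the schema, so existing usage still type-checks.
const existingUsage: ExampleParams = { legacyFast: true };

// The documented migration path: set the replacement and drop the old field.
const migratedUsage: ExampleParams = { mode: "fast" };
```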

### The deprecated registry

`docs/specification/draft/deprecated.mdx` is a single page listing every feature currently in the
Deprecated state. It is the canonical answer to "what is on its way out, and by when," so that an
implementer does not have to reconstruct that picture from deprecation entries spread across
revision changelogs. Each row records the feature, its deprecation SEP, the revision in which it
became Deprecated, the documented migration path, and its earliest removal. A deprecation adds a
row; a removal moves the row to a Removed section of the same page with a link to the changelog
entry, so the page also serves as the historical record. The registry carries no normative force
of its own; it is a derived view kept consistent with the per-feature notices and changelog
entries, which are the normative records.
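
A minimal sketch of the registry's contents and its two updates, assuming hypothetical type, field,
and function names (the registry itself is an MDX page, not a data structure):

```typescript
// Hypothetical model of one row in deprecated.mdx.
interface RegistryRow {
  feature: string;
  deprecationSep: string;
  deprecatedIn: string; // revision in which the feature became Deprecated
  migrationPath: string | null; // null when the SEP states that none is required
  earliestRemoval: string;
}

// A removed row keeps its history and gains a link to the changelog entry.
interface RemovedRow extends RegistryRow {
  changelogLink: string;
}

interface FeatureRegistry {
  deprecated: RegistryRow[];
  removed: RemovedRow[];
}

// A deprecation adds a row.
function recordDeprecation(registry: FeatureRegistry, row: RegistryRow): FeatureRegistry {
  return { deprecated: [...registry.deprecated, row], removed: registry.removed };
}

// A removal moves the row to the Removed section instead of deleting it.
function recordRemoval(
  registry: FeatureRegistry,
  feature: string,
  changelogLink: string,
): FeatureRegistry {
  const row = registry.deprecated.find((r) => r.feature === feature);
  if (row === undefined) {
    throw new Error(`${feature} is not listed as Deprecated`);
  }
  return {
    deprecated: registry.deprecated.filter((r) => r !== row),
    removed: [...registry.removed, { ...row, changelogLink }],
  };
}
```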

### Tier 1 SDK obligations

A feature lifecycle is only as effective as the implementations that surface it to consumers. The
specification artifacts above record that a feature is Deprecated; Tier 1 SDKs (per
[SEP-1730][sep-1730]) deliver that record to the implementers who would otherwise discover the
removal by breakage. Once the revision in which a feature becomes Deprecated is released as
Current, Tier 1 SDKs:

* MUST mark the corresponding API surface deprecated using the language's native mechanism (for
  example `@Deprecated` in Java, `[Obsolete]` in .NET, `@deprecated` JSDoc in TypeScript, the
  `Deprecated:` doc convention in Go) in their next release, referencing the deprecation SEP and
  the earliest removal where the mechanism permits. The marker applies to the SDK API surface
  and is not conditioned on the specification revision a consumer targets; surfacing it to
  consumers still on an earlier revision is an intentional early signal.
* SHOULD emit a runtime warning when a deprecated feature is exercised, using the language's
  idiomatic mechanism (for example Python's `DeprecationWarning`, Node.js's
  `process.emitWarning`, or a configurable logger). A runtime warning reaches developers who never
  read API documentation and is an observable signal a conformance test can assert against.

These obligations are conformance criteria for Tier 1 status. A Tier 1 SDK that persistently fails
to surface a Deprecated feature is subject to the [Tier Relegation Process][sep-1730-relegation]
in [SEP-1730][sep-1730].
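
One way an SDK might meet both obligations is a `@deprecated` JSDoc tag paired with the
configurable-logger form of the runtime warning. Every name below is hypothetical and is not an API
of any MCP SDK, `SEP-XXXX` and `YYYY-MM-DD` are placeholders, and warning once per feature is an
assumption rather than a requirement of this policy.

```typescript
// Hypothetical SDK internals; none of these names come from an MCP SDK.
type WarnFn = (message: string) => void;

// Builds a warner that reports each feature once (assumption) through a configurable sink.
function createDeprecationWarner(warn: WarnFn): (feature: string, detail: string) => void {
  const seen = new Set<string>();
  return (feature, detail) => {
    if (seen.has(feature)) return;
    seen.add(feature);
    warn(`${feature} is deprecated: ${detail}`);
  };
}

// Collecting messages in an array makes the signal observable to a test.
const capturedWarnings: string[] = [];
const warnDeprecated = createDeprecationWarner((message) => {
  capturedWarnings.push(message);
});

// Stand-in for the replacement API.
function openSession(endpoint: string): string {
  return `session:${endpoint}`;
}

/**
 * @deprecated See SEP-XXXX; earliest removal YYYY-MM-DD. Use `openSession` instead.
 */
function openLegacySession(endpoint: string): string {
  warnDeprecated("openLegacySession", "see SEP-XXXX, use openSession");
  return openSession(endpoint);
}

// Two calls produce a single captured warning.
openLegacySession("a");
openLegacySession("b");
```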

### Removing a feature

1. Once a feature is scheduled for removal, the Core Maintainers carry out the removal at their
   discretion, during release preparation and after the minimum deprecation window has elapsed,
   under the [governance decision process][governance-decisions]. Removal does not require its
   own SEP. Before removing a feature, the Core Maintainers MUST confirm that the migration target
   named in the deprecation SEP, if any, is still Active.
2. A SEP is required for any other change to a deprecation or removal, for example extending or
   shortening the timeline ([Expedited removal](#expedited-removal)) or restoring the feature to
   Active ([Feature states](#feature-states)).

Note that features may remain Deprecated, without removal, for much longer than the minimum
deprecation window.
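
The preconditions for a removal decision can be sketched as a checklist. The names are
hypothetical, and an empty result means only that the Core Maintainers may decide to remove the
feature, not that removal happens.

```typescript
// Hypothetical names; an informative checklist for release preparation.
type FeatureState = "Active" | "Deprecated" | "Removed";

interface RemovalCandidate {
  state: FeatureState;
  windowEnds: Date; // when the minimum deprecation window elapses
  migrationTargetState?: FeatureState; // omitted when the SEP names no migration target
}

// Lists what blocks a removal decision as of the given date.
function removalBlockers(candidate: RemovalCandidate, asOf: Date): string[] {
  const blockers: string[] = [];
  if (candidate.state !== "Deprecated") {
    blockers.push("feature is not Deprecated");
  }
  if (asOf.getTime() < candidate.windowEnds.getTime()) {
    blockers.push("minimum deprecation window has not elapsed");
  }
  const target = candidate.migrationTargetState;
  if (target !== undefined && target !== "Active") {
    blockers.push("migration target is no longer Active");
  }
  return blockers;
}
```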

SDKs implement deprecation as part of the [SDK Tiering System][sep-1730] (see [Tier 1 SDK
obligations](#tier-1-sdk-obligations)); removal imposes no additional requirements on SDK
maintainers.

When a removal decision is taken, the feature is deleted from `schema/draft/schema.ts` (where
present) and the draft specification prose; `changelog.mdx` for that revision gains an entry under
the "Removed" heading that links to the deprecation SEP and the last Final revision in which the
feature was present; and the feature's [registry](#the-deprecated-registry) row moves to the
Removed section with a link to that changelog entry.

### Expedited removal

The twelve-month floor MAY be shortened when the feature presents an active security risk, meaning
a vulnerability with a published security advisory or documented in-the-wild exploitation for which
no in-place mitigation exists. Shortening the window requires Core Maintainer approval under the
[governance decision process][governance-decisions], recorded in the deprecation SEP or, where the
risk surfaces after that SEP is already Final, in a short expedited-removal SEP that references it.
The shortened window MUST still provide at least ninety days between the feature becoming
Deprecated and its earliest removal.
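
The conditions for a shortened window can be sketched as a single predicate. The names and dates
are hypothetical, and reading "no in-place mitigation exists" as applying to both the advisory case
and the exploitation case is an assumption about the clause above.

```typescript
// Hypothetical names; an informative check of the expedited-removal conditions.
const MS_PER_DAY = 24 * 60 * 60 * 1000;
const EXPEDITED_FLOOR_DAYS = 90;

interface ExpeditedProposal {
  hasPublishedAdvisory: boolean;
  exploitedInTheWild: boolean;
  mitigableInPlace: boolean;
  coreMaintainerApproved: boolean;
  deprecatedOn: Date;
  earliestRemovalOn: Date;
}

function isExpeditedWindowAllowed(p: ExpeditedProposal): boolean {
  // Assumption: the "no in-place mitigation" condition applies to both kinds of evidence.
  const activeRisk = (p.hasPublishedAdvisory || p.exploitedInTheWild) && !p.mitigableInPlace;
  const days = (p.earliestRemovalOn.getTime() - p.deprecatedOn.getTime()) / MS_PER_DAY;
  return activeRisk && p.coreMaintainerApproved && days >= EXPEDITED_FLOOR_DAYS;
}

// Hypothetical proposal with exactly ninety days between the two dates.
const sampleProposal: ExpeditedProposal = {
  hasPublishedAdvisory: true,
  exploitedInTheWild: false,
  mitigableInPlace: false,
  coreMaintainerApproved: true,
  deprecatedOn: new Date("2030-01-01"),
  earliestRemovalOn: new Date("2030-04-01"),
};
```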

### Roles

| Action | Who |
| - | - |
| Propose deprecation, extension, or restoration | Any contributor, per the SEP process |
| Sponsor | A Maintainer or Core Maintainer, per the SEP process |
| Approve a deprecation SEP | Core Maintainers, per the [governance decision process][governance-decisions] |
| Decide a removal during release preparation | Core Maintainers, per the [governance decision process][governance-decisions] |
| Approve an extension or restoration SEP | Core Maintainers, per the [governance decision process][governance-decisions] |
| Approve expedited removal | Core Maintainers, per the [governance decision process][governance-decisions] |

As with all Core Maintainer decisions, Lead Maintainers retain veto authority over each of the
approvals above, per the [governance roles][governance-roles] definition.

[governance-roles]: https://modelcontextprotocol.io/community/governance#roles

### Transition

Two features were already described as deprecated in the specification before this policy existed
(see [Motivation](#motivation)). When this SEP reaches Final, they are classified as Deprecated and
seeded into the [registry](#the-deprecated-registry); the deprecation-SEP requirements in
[Deprecating a feature](#deprecating-a-feature) are not applied retroactively. The deprecation
decision in each case predates this policy; this section records it under the new vocabulary so the
terms "deprecated" and "soft-deprecated" carry a single defined meaning going forward.

Both features were publicly deprecated well over twelve months before this SEP, so the minimum
deprecation window has in practice already been served; re-anchoring their clock to a future
revision release would restart a window the ecosystem has already had. Each is therefore given a
three-month grace period from the date this SEP reaches Final before it is eligible for removal,
matching the floor the [Expedited removal](#expedited-removal) clause sets for the shortest
permissible window. Removal still follows [Removing a feature](#removing-a-feature): a Core
Maintainer decision at release preparation, not an automatic event when the grace period ends.

| Feature | Migration target | Earliest removal |
| - | - | - |
| HTTP+SSE transport | [Streamable HTTP][transports-compat] | Three months after this SEP is Final |
| `includeContext: "thisServer"` / `"allServers"` | Omit the field or use `"none"` | Follows Sampling ([SEP-2577][sep-2577]) |

`includeContext` is a parameter of `sampling/createMessage`. [SEP-2577][sep-2577] deprecates the
Sampling feature as a whole; the two affected `includeContext` values follow that feature's
deprecation schedule rather than carrying an independent removal clock, and are removed no later
than Sampling itself.
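
A minimal sketch of the `includeContext` migration target from the table, taking the "omit the
field" option. `SamplingParamsSketch` is a hypothetical, reduced stand-in for the request
parameters, and the helper name is also hypothetical.

```typescript
type IncludeContext = "none" | "thisServer" | "allServers";

// Hypothetical stand-in; other request parameters are passed through untyped.
interface SamplingParamsSketch {
  includeContext?: IncludeContext;
  [key: string]: unknown;
}

// Drops the field when it holds a Deprecated value; otherwise returns the input unchanged.
function migrateIncludeContext(params: SamplingParamsSketch): SamplingParamsSketch {
  if (params.includeContext !== "thisServer" && params.includeContext !== "allServers") {
    return params;
  }
  const migrated = { ...params }; // copy so the caller's object is not mutated
  delete migrated.includeContext;
  return migrated;
}
```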

This grandfathering applies only to features the specification already described as deprecated on
the date this SEP reaches Final. Every subsequent deprecation follows [Deprecating a
feature](#deprecating-a-feature) in full, and removal of the grandfathered features follows
[Removing a feature](#removing-a-feature) without exception.

When this SEP reaches Final, the following land directly in `draft/`, with no separate
implementation gate: the [versioning guide][versioning] is updated to reference this policy;
`deprecated.mdx` is created and seeded with the two features above; the "Deprecated" heading is
added to `changelog.mdx` with both entries; and each feature gains the `@deprecated` schema
annotation and prose notice described in [Deprecating a feature](#deprecating-a-feature). For
`includeContext`, the annotation is on the property as a whole, since per-value `@deprecated` tags
are not expressible on a string-literal union; the HTTP+SSE transport has no `schema.ts` types and
is annotated in the transport prose only.
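
The property-level annotation looks like the excerpt below. The interface name and the wording
of the tag follow the `2026-07-28` schema reference.

```typescript
// Excerpt; the interface's other fields are omitted.
interface CreateMessageRequestParams {
  /**
   * @deprecated The `"thisServer"` and `"allServers"` values are deprecated as of protocol
   * version 2025-11-25 (SEP-2596) and will be removed no later than the Sampling feature itself
   * (SEP-2577). Omit this field or use `"none"`.
   */
  includeContext?: "none" | "thisServer" | "allServers";
}

// Both forms satisfy the migration target.
const withNone: Pick<CreateMessageRequestParams, "includeContext"> = { includeContext: "none" };
const withOmitted: Pick<CreateMessageRequestParams, "includeContext"> = {};
```

Because the tag covers the whole property, tooling that honors `@deprecated` may flag uses of
`includeContext` even when the value is `"none"`, so naming the affected values in the tag text
helps readers tell the cases apart.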

## Rationale

### Why a separate state model from specification revisions?

The [versioning guide][versioning] already defines Draft, Current, and Final for specification
*revisions*. Those states describe the editorial maturity of a whole document and say nothing about
whether a given message or field within a Current revision is on its way out. The [Kubernetes
deprecation policy][k8s-deprecation], the [Node.js deprecation cycle][nodejs-deprecation], and IETF
practice such as [RFC 8996][rfc-8996] (which deprecates TLS 1.0 and 1.1 within the TLS protocol
family) all maintain feature-level deprecation rules alongside their release versioning for this
reason.

### Why a SEP to deprecate but not to remove?

The deliberation that needs community review is the decision to retire a feature and the choice of
migration path; that is what the deprecation SEP carries. Once it reaches Final, the project has
committed to removal and fixed the earliest removal, so carrying out that decision on schedule adds
no new judgment, and a second SEP would be process for its own sake. A deliberate maintainer
decision still takes place: the removal decision at release preparation and its confirmations in
[Removing a feature](#removing-a-feature). This mirrors the tier advancement procedure in
[SEP-1730][sep-1730], where advancement is a maintainer decision rather than a timer expiring. A SEP
is reserved for the cases that do change the committed outcome: extending the window, restoring the
feature, or shortening the floor for a security risk. This keeps the process consistent with the
[SEP guidelines][sep-guidelines], which treat a change to protocol surface area as SEP-worthy,
without demanding a SEP to ratify a decision already made.

### Why twelve months?

The [NYC maintainer meeting][nyc-2026-03-31] floated a "one year supported plus one year
deprecation" model and recorded reluctance to commit to longer windows given how quickly the
agentic space is moving. The same discussion flagged even that model as a possible burden on SDK
maintainers; this SEP keeps the twelve-month floor because removal is permissive rather than
automatic ([Removing a feature](#removing-a-feature)), so a feature stays Deprecated as long as the
ecosystem needs and SDKs do not have to race the calendar. Measuring the window from the revision
release rather than from the SEP date keeps it observable: it is the same clock SDK authors and
implementers already track for the revision itself. Because the deprecation only takes effect when
its revision is released, a replacement introduced in that same revision is proven over the
twelve-month window itself; a separate prior revision is not required for that purpose. The window
spans at least two of the six-month release cycles discussed at the same meeting: one for SDK
maintainers to ship migration support and one for downstream adoption. Core Maintainers may leave
a feature Deprecated for longer; twelve months is the minimum.

### Relationship to SEP-1400 (Semantic Versioning)

[SEP-1400][sep-1400] proposes replacing date-based revision identifiers with semantic versioning.
The two proposals address different questions: SEP-1400 is about how revisions are numbered, and
this SEP is about how features within a revision are retired. This SEP measures the removal window
from a revision *release* rather than from a revision *identifier*, so it does not depend on the
identifier scheme; it applies unchanged whether revisions are dated or semantically versioned.

### Consensus

Direction was agreed at the [NYC maintainer meeting (March 31, 2026)][nyc-2026-03-31] and confirmed
at the [April 1, 2026 Core Maintainer meeting][cm-2026-04-01], which recorded "formal versioning
status and SDK deprecation cycle (direction agreed, mechanics TBD)." Community demand is visible in
[discussion #2177][disc-2177] (asking when SSE removal will happen) and [discussion
\#1980][disc-1980] (asking to sunset a backwards-compatibility requirement that has outlived its
purpose).

## Backward Compatibility

This SEP introduces a process and does not change protocol behavior. The
[Transition](#transition) section assigns a Deprecated state and an earliest removal to two
features that are already informally deprecated. Neither had a stated removal date, so making the
timeline explicit (a three-month grace period for features the ecosystem has already had more than
a year to migrate away from) does not shorten any commitment implementers were given.

## Security Implications

None identified. This is a governance change with no new protocol surface, transport,
authentication flow, or trust boundary. A defined deprecation path has an indirect security
benefit: it gives the project a predictable mechanism for retiring features that are later found to
be unsafe, which is what the [Expedited removal](#expedited-removal) clause is for.

## Reference Implementation

This SEP defines a process and has no reference implementation. The specification edits that apply
the policy to the two existing informal deprecations are described in [Transition](#transition) and
land directly in `draft/` when this SEP reaches Final.

***

## Open Questions

* **Specification revision support window.** The NYC meeting also discussed how long Tier 1 SDKs
  must support a given specification *revision* (as distinct from a feature within one). That
  policy belongs in an amendment to [SEP-1730][sep-1730], but it determines whether the deprecation
  window in this policy is observable in practice. If a Tier 1 SDK supports only the latest
  revision, a consumer that skips SDK releases can move directly from a release that predates the
  deprecation to one that postdates the removal, never seeing the Deprecated marker described
  in [Tier 1 SDK obligations](#tier-1-sdk-obligations). Requiring Tier 1 SDKs to support all
  revisions released as Current within a trailing window at least equal to the twelve-month
  deprecation floor closes that gap. The SEP-1730 amendment should be pursued alongside this SEP.
* **Telemetry source for the "negligible adoption" criterion.** The policy permits deprecation on
  adoption grounds, but the project has no shared telemetry today. Until one exists, this criterion
  relies on SDK maintainer attestation.
* **Feature maturity tiers.** This SEP applies a uniform twelve-month floor to every Active
  feature. The [Kubernetes deprecation policy][k8s-deprecation] uses alpha/beta/GA tiers with
  shorter windows for less mature features, which would have allowed the JSON-RPC batching reversal
  cited in [Motivation](#motivation) without a year-long deprecation. Whether MCP should adopt an
  Experimental tier with a shorter or zero window is left for a follow-up SEP.
* **Wire-level deprecation signal.** [Tier 1 SDK obligations](#tier-1-sdk-obligations) puts the
  deprecation warning into official SDKs; implementers that do not use one and do not read the
  changelog still receive no warning before removal. A wire-level signal (for example a `_meta`
  deprecation field on responses, comparable to the Kubernetes `Warning` header) would close that
  gap but is a Standards Track change outside the scope of this Process SEP.
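
The gap described under the revision support window question can be illustrated with a small
model. The names and the timeline are hypothetical, and it assumes an SDK release keeps the marked
API only while at least one revision it supports lists the feature as Deprecated.

```typescript
// Hypothetical model; months are counted from an arbitrary starting point.
interface RevisionSnapshot {
  month: number; // when the revision was released as Current
  featureState: "Active" | "Deprecated" | "Removed";
}

// True when an SDK release at `sdkMonth` supports a revision with the feature Deprecated.
// Assumption: such a release still ships the API together with its deprecation marker.
function markerVisible(
  revisions: RevisionSnapshot[],
  sdkMonth: number,
  trailingMonths: number,
): boolean {
  return revisions.some(
    (r) =>
      r.month <= sdkMonth &&
      r.month >= sdkMonth - trailingMonths &&
      r.featureState === "Deprecated",
  );
}

// Deprecated at month 6 and removed twelve months later, on a six-month cadence.
const sampleTimeline: RevisionSnapshot[] = [
  { month: 0, featureState: "Active" },
  { month: 6, featureState: "Deprecated" },
  { month: 12, featureState: "Deprecated" },
  { month: 18, featureState: "Removed" },
];
```

For a consumer jumping from the month-0 SDK release to the month-18 release, a trailing window of
zero (only the month-18 revision) yields `false`, while a twelve-month trailing window yields
`true`.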

[transports-compat]: https://modelcontextprotocol.io/specification/draft/basic/transports#backwards-compatibility

[sampling-includecontext]: https://modelcontextprotocol.io/specification/draft/client/sampling

[versioning]: https://modelcontextprotocol.io/docs/learn/versioning

[design-principles]: https://modelcontextprotocol.io/community/design-principles

[sep-guidelines]: https://modelcontextprotocol.io/community/sep-guidelines

[governance-decisions]: https://modelcontextprotocol.io/community/governance#decision-process

[sep-1730]: https://modelcontextprotocol.io/seps/1730-sdks-tiering-system

[sep-1730-relegation]: https://modelcontextprotocol.io/seps/1730-sdks-tiering-system#tier-relegation-process

[sep-1400]: https://github.com/modelcontextprotocol/modelcontextprotocol/issues/1400

[issue-1540]: https://github.com/modelcontextprotocol/modelcontextprotocol/issues/1540

[sep-2577]: https://modelcontextprotocol.io/seps/2577-deprecate-roots-sampling-and-logging

[nyc-2026-03-31]: https://github.com/modelcontextprotocol/modelcontextprotocol/discussions/2547

[cm-2026-04-01]: https://github.com/modelcontextprotocol/modelcontextprotocol/discussions/2536

[disc-2177]: https://github.com/modelcontextprotocol/modelcontextprotocol/discussions/2177

[disc-1980]: https://github.com/modelcontextprotocol/modelcontextprotocol/discussions/1980

[k8s-deprecation]: https://kubernetes.io/docs/reference/using-api/deprecation-policy/

[nodejs-deprecation]: https://nodejs.org/api/deprecations.html

[rfc-8996]: https://www.rfc-editor.org/rfc/rfc8996