# SEP-2640: Skills Extension
Source: https://modelcontextprotocol.io/seps/2640-skills-extension

> [!NOTE]
>
> This SEP has reached Final status and is preserved as a historical record of
> the design as accepted. Changes made to the protocol after finalization are
> not reflected here. Refer to the [current
> specification](/specification/latest) and its changelog for authoritative
> requirements.

| Field | Value |
| - | - |
| **SEP** | 2640 |
| **Title** | Skills Extension |
| **Status** | Final |
| **Type** | Extensions Track |
| **Created** | 2026-04-23 |
| **Author(s)** | Peter Alexander ([@pja-ant](https://github.com/pja-ant)), Ola Hungerford ([@olaservo](https://github.com/olaservo)), Sambhav Kothari ([@sambhav](https://github.com/sambhav)), Aditya Kumar ([@aditya-scio](https://github.com/aditya-scio)), on behalf of the Skills Over MCP Working Group |
| **Sponsor** | [@pja-ant](https://github.com/pja-ant) |
| **PR** | [#2640](https://github.com/modelcontextprotocol/modelcontextprotocol/pull/2640) |

***

## Abstract

This SEP defines a convention for serving [Agent Skills](https://agentskills.io/) over MCP using the existing Resources primitive. A *skill* is a directory of files (minimally a `SKILL.md`) that provides structured workflow instructions to an agent. This extension specifies that each file in a skill directory is exposed as an MCP resource, conventionally under the `skill://` URI scheme. Skills are addressed by URI and may be read directly; a `skills/list` method enumerates the skills a server serves (servers whose skill catalogs are large, generated, or otherwise unenumerable MAY return an empty or partial listing), and a `skills/get` method returns any single skill's entry by URI. The skill format itself (directory structure, YAML frontmatter, naming rules, and the [progressive disclosure](https://agentskills.io/specification#progressive-disclosure) model that governs how hosts stage content into context) is delegated entirely to the [Agent Skills specification](https://agentskills.io/specification); this SEP defines only the transport binding.

The extension defines three protocol methods. Every server declaring the extension implements `skills/list`, which enumerates the skills a server serves, and `skills/get`, which returns the entry for a single skill by URI, including skills absent from the listing. The optional `resources/directory/read` lists the direct children of a directory resource, giving agents scoped navigation of a skill's supporting files. Everything else rides on existing protocol surface, so hosts that already treat MCP resources as a virtual filesystem can consume MCP-served skills identically to local filesystem skills. The specification is accompanied by implementation guidelines for host-provided resource-reading tools and SDK-level convenience wrappers.

## Motivation

Native skills support in host applications demonstrates strong demand for rich, progressively disclosed workflow instructions. MCP does not currently offer a conventional way to ship this content alongside the tools it describes, which leads to:

* **Fragmented distribution.** A server and the skill that teaches an agent to use it are versioned, discovered, and installed separately. Users installing a server from a registry have no signal that a companion skill exists. ([problem statement](https://github.com/modelcontextprotocol/ext-skills/blob/main/docs/archive/problem-statement.md))
* **Instruction size limits.** Server instructions are delivered as the `instructions` field of the `server/discover` result and are practically bounded in size. Complex workflows, such as the 875-line [mcpGraph skill](https://github.com/TeamSparkAI/mcpGraph/blob/main/skills/mcpgraphtoolkit/SKILL.md), do not fit this model. ([experimental findings](https://github.com/modelcontextprotocol/ext-skills/blob/main/docs/archive/experimental-findings.md#mcpgraph-skills-in-mcp-server-repo))
* **Inconsistent ad-hoc solutions.** Absent a convention, several independent implementations have each invented their own `skill://` URI structure, with diverging semantics for authority, path, and sub-resource addressing.

## Specification

### Dependencies

This extension has no dependencies beyond the base MCP Resources primitive. In protocol versions 2026-07-28 and later, `skills/list` results additionally carry the base protocol's list-caching attributes ([SEP-2549]).

### Skill Format

A skill served over MCP MUST conform to the [Agent Skills specification](https://agentskills.io/specification). In particular:

* A skill is a directory. Its *skill name* is the value of the `name` field in its `SKILL.md` frontmatter.
* Every skill MUST contain a `SKILL.md` file at its root.
* `SKILL.md` MUST begin with YAML frontmatter containing at minimum the `name` and `description` fields as defined by the Agent Skills specification.
* A skill MAY contain additional files and subdirectories (references, scripts, examples, assets).

This extension does not redefine, constrain, or extend the skill format. Future revisions of the Agent Skills specification apply automatically. If the Agent Skills specification changes in a backwards-incompatible way, clients MUST honor any backwards-compatibility mechanisms it provides and SHOULD continue to support the specification as it existed before the incompatible change.

### Resource Mapping

Each file within a skill directory is exposed as an MCP resource. Servers SHOULD use the `skill://` URI scheme, under which the resource URI has the form:

```
skill://<skill-path>/<file-path>
```

where:

* `<skill-path>` is a `/`-separated path of one or more segments locating the skill directory within the server's skill namespace. It MAY be a single segment (`git-workflow`) or nested to arbitrary depth (`acme/billing/refunds`).
* `<file-path>` is the file's path relative to the skill directory root, using `/` as the separator.

The resource for the skill's required `SKILL.md` is therefore always addressable as `skill://<skill-path>/SKILL.md`, and the skill's root directory is `skill://<skill-path>` (the `/SKILL.md` suffix removed, no trailing slash), matching [Directory Listing](#directory-listing).

The final segment of `<skill-path>` MUST equal the skill's `name` as declared in its `SKILL.md` frontmatter, so the skill name is always recoverable from the URI alone, without reading frontmatter. This mirrors the Agent Skills specification's requirement that `name` [match the parent directory name](https://agentskills.io/specification#name-field). Preceding segments, if any, are a server-chosen organizational prefix. Servers MAY organize skills hierarchically by domain, team, version, or any other axis. In `skill://acme/billing/refunds/SKILL.md`, the prefix is `acme/billing` and the skill's `name` is `refunds`; in `skill://git-workflow/SKILL.md` there is no prefix and the `name` is `git-workflow`.

Further constraints:

* A `SKILL.md` MAY appear in a descendant directory of a skill, so skills can nest. See [Nested skills](#nested-skills).
* The final `<skill-path>` segment, being the skill `name`, MUST satisfy the Agent Skills specification's naming rules. The first `<skill-path>` segment occupies the authority component and SHOULD be a valid `reg-name` per [RFC 3986](https://datatracker.ietf.org/doc/html/rfc3986); any other prefix segments SHOULD be valid URI path segments; no further constraints are imposed on them.

Per RFC 3986, the first segment of `<skill-path>` occupies the authority component. This carries no special semantics under this convention and clients MUST NOT attempt DNS or network resolution of it.

A server MAY serve skills under another scheme native to its domain (e.g., `github://owner/repo/skills/refunds/SKILL.md`). No scheme is privileged: the structural constraints above (`<skill-path>` ending in the skill name, `SKILL.md` explicit in the URI) apply regardless of scheme, and [`skills/list`](#enumeration-via-skills%2Flist) enumerates a server's skills whatever scheme they use.
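
As a non-normative illustration, the structural rules above can be sketched as a small parser that recovers the root, prefix, and name from a `SKILL.md` URI under any scheme. `SkillUri` and `parse_skill_uri` are hypothetical names, and the sketch assumes a URI with no query, fragment, or percent-encoded segments.

```python
from typing import NamedTuple


class SkillUri(NamedTuple):  # hypothetical helper type
    root: str    # directory URI, no trailing slash
    prefix: str  # organizational prefix, "" when absent
    name: str    # final <skill-path> segment


def parse_skill_uri(uri: str) -> SkillUri:
    """Split a SKILL.md URI (assumes no query, fragment, or percent-encoding)."""
    scheme, sep, rest = uri.partition("://")
    suffix = "/SKILL.md"
    if not sep or not rest.endswith(suffix):
        raise ValueError(f"not a SKILL.md URI: {uri}")
    skill_path = rest[: -len(suffix)]
    segments = skill_path.split("/")
    if not all(segments):  # reject empty segments
        raise ValueError(f"malformed skill path: {uri}")
    # The authority is treated as just the first segment; it is never resolved.
    return SkillUri(f"{scheme}://{skill_path}", "/".join(segments[:-1]), segments[-1])


print(parse_skill_uri("skill://acme/billing/refunds/SKILL.md").name)  # refunds
```

A successful parse shows only that the URI has the right shape, not that the resource is a skill.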

Skill identity does not depend on the scheme. A host learns that a resource is a skill in one of two ways: from a [`skills/list`](#enumeration-via-skills%2Flist) entry, the authoritative record of the skills a server publishes; or from an explicit reference (the server's `instructions` field, another skill, or the user), which [`skills/get`](#retrieval-via-skills%2Fget) confirms by returning an entry for a skill the server serves and an error otherwise. This holds for every scheme, `skill://` included. A host MUST NOT conclude that a resource is a skill merely because its URI carries a particular scheme.
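
A minimal, non-normative sketch of the two routes follows. `call` stands in for a hypothetical JSON-RPC client that returns the `result` object and raises the hypothetical `RpcError` on an error response; `-32602` is the code `skills/get` returns for a URI that is not a served skill.

```python
from typing import Callable, Optional

INVALID_PARAMS = -32602


class RpcError(Exception):  # hypothetical client error type
    def __init__(self, code: int, message: str = ""):
        super().__init__(message)
        self.code = code


def resolve_skill(
    uri: str,
    listed: dict,                       # uri -> entry, from skills/list
    call: Callable[[str, dict], dict],  # hypothetical JSON-RPC call
) -> Optional[dict]:
    """Return the skill entry for uri, or None if the server says it is not a skill."""
    if uri in listed:
        return listed[uri]
    try:
        # The scheme is never inspected; only the server's answer counts.
        return call("skills/get", {"uri": uri})["skill"]
    except RpcError as err:
        if err.code == INVALID_PARAMS:
            return None
        raise  # other failures say nothing about whether uri is a skill
```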

#### Examples

| Skill path | File | Resource URI |
| - | - | - |
| `git-workflow` | `SKILL.md` | `skill://git-workflow/SKILL.md` |
| `pdf-processing` | `references/FORMS.md` | `skill://pdf-processing/references/FORMS.md` |
| `pdf-processing` | `scripts/extract.py` | `skill://pdf-processing/scripts/extract.py` |
| `acme/billing/refunds` | `SKILL.md` | `skill://acme/billing/refunds/SKILL.md` |
| `acme/billing/refunds` | `examples/email.md` | `skill://acme/billing/refunds/examples/email.md` |

#### Resource Metadata

For each `skill://<skill-path>/SKILL.md` resource:

* `mimeType` SHOULD be `text/markdown`.
* `name` SHOULD be set from the `name` field of the `SKILL.md` YAML frontmatter. By the path constraint above, this will equal the final segment of `<skill-path>`.
* `description` SHOULD be set from the `description` field of the `SKILL.md` YAML frontmatter.

Servers MAY expose additional frontmatter fields via the resource's `_meta` object. When `_meta` keys are used for skill resources, implementations SHOULD use the `io.modelcontextprotocol.skills/` reverse-domain prefix. Other files in the skill use the `mimeType` appropriate to their content.
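
One way a server might derive resource metadata from these rules is sketched below (non-normative). The function name is hypothetical, and one choice is an assumption of the sketch: guessing the `mimeType` of supporting files from the extension.

```python
import mimetypes


def resource_metadata(skill_path: str, file_path: str, frontmatter: dict) -> dict:
    """Build the resource descriptor for one file of a skill (hypothetical helper)."""
    uri = f"skill://{skill_path}/{file_path}"
    if file_path != "SKILL.md":
        if file_path.endswith(".md"):
            mime = "text/markdown"
        else:
            # Assumption: extension-based guess with a generic fallback.
            mime = mimetypes.guess_type(file_path)[0] or "application/octet-stream"
        return {"uri": uri, "name": file_path.rsplit("/", 1)[-1], "mimeType": mime}

    resource = {
        "uri": uri,
        "name": frontmatter["name"],
        "description": frontmatter["description"],
        "mimeType": "text/markdown",
    }
    return resource
```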

#### Nested skills

A skill directory MAY contain further skills in descendant directories. A nested skill is subject to the same rules as any other skill (its directory name is its `name`, and the enclosing skill's path becomes part of its organizational prefix), with the following semantics:

* **Nested content is supporting content.** From the enclosing skill's perspective, a nested skill's directory and files are ordinary supporting files, and reading them is ordinary reading. A nested `SKILL.md` read this way is ordinary markdown: hosts MUST NOT act on its frontmatter.
* **Activation requires fresh consent.** Approval is per skill: approving a skill approves that skill alone and says nothing about skills nested within it. Activating a nested skill (loading it as a skill in its own right, whether through the host's skill-loading machinery or by giving effect to its frontmatter) requires fresh, explicit user consent; approval of the enclosing skill does not substitute for it. Once activated, a nested skill is an ordinary skill: its frontmatter takes effect under the same rules as any other MCP-served skill, including the approval gate on `allowed-tools`.
* **Publication is flat.** A nested skill is published like any other: through its own [`skills/list`](#enumeration-via-skills%2Flist) entry, or by explicit reference. The listing remains flat: an entry for a nested skill is an ordinary entry whose `uri` happens to share a path prefix with the enclosing skill's, and nothing in the listing marks nesting.
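
Because nothing in the listing marks nesting, a host that wants to display it has to infer it from URI prefixes, while approval stays keyed to each skill. A non-normative sketch, in which the helper names, the `forms` skill, and the set of `(server, uri)` approvals are all hypothetical:

```python
def enclosing_skills(uri: str, listed_uris: list) -> list:
    """Return listed SKILL.md URIs whose directory contains uri."""
    # The trailing "/" stops "pdf-processing" from matching "pdf-processing-extra".
    return [
        other
        for other in listed_uris
        if other != uri and uri.startswith(other.rsplit("/", 1)[0] + "/")
    ]


def may_activate(server: str, uri: str, approvals: set) -> bool:
    """Exact lookup only: approving an enclosing skill grants nothing here."""
    return (server, uri) in approvals


outer = "skill://pdf-processing/SKILL.md"
inner = "skill://pdf-processing/forms/SKILL.md"  # hypothetical nested skill
approvals = {("docs-server", outer)}             # hypothetical server label

print(enclosing_skills(inner, [outer, inner]) == [outer])  # True
print(may_activate("docs-server", inner, approvals))       # False
```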

### Discovery

A server is not required to make its skills enumerable. A skill's URI is directly readable via `resources/read` whether or not it appears in any listing, and hosts MUST support loading a skill given only its URI (see [Hosts: End-to-End Integration](#hosts-end-to-end-integration)). This is the baseline: if a model has the URI, whether from server instructions, another skill, or the user, it can read the skill.

On top of that baseline, three mechanisms are defined. Two are discovery: enumeration via `skills/list`, which every server declaring this extension implements, and an optional pointer from server instructions. The third is retrieval: however a host arrives at a skill's URI, `skills/get` returns that skill's entry (its metadata and digests), including for skills no listing mentions.

#### Enumeration via `skills/list`

A server declaring the `io.modelcontextprotocol/skills` extension MUST implement the `skills/list` method, which returns the skills it serves. The result MAY be empty.

The request accepts an optional pagination `cursor`, omitted here to fetch the first page:

```json
{
  "jsonrpc": "2.0",
  "id": 4,
  "method": "skills/list",
  "params": {}
}
```

The result carries the skill entries:

```json
{
  "jsonrpc": "2.0",
  "id": 4,
  "result": {
    "resultType": "complete",
    "skills": [
      {
        "uri": "skill://git-workflow/SKILL.md",
        "frontmatter": {
          "name": "git-workflow",
          "description": "Follow this team's Git conventions for branching and commits"
        },
        "resources": [
          {
            "uri": "skill://git-workflow/SKILL.md",
            "digest": "sha256:a1b2c3d4...",
            "size": 2314
          }
        ]
      },
      {
        "uri": "skill://acme/billing/refunds/SKILL.md",
        "frontmatter": {
          "name": "refunds",
          "description": "Process customer refund requests per company policy",
          "license": "Apache-2.0"
        },
        "resources": [
          {
            "uri": "skill://acme/billing/refunds/SKILL.md",
            "digest": "sha256:b2c3d4e5...",
            "size": 3871
          },
          {
            "uri": "skill://acme/billing/refunds/examples/email.md",
            "digest": "sha256:c3d4e5f6...",
            "size": 962
          }
        ]
      },
      {
        "uri": "skill://pdf-processing/SKILL.md",
        "frontmatter": {
          "name": "pdf-processing",
          "description": "Extract, fill, and assemble PDF documents",
          "metadata": { "version": "2.1.0" }
        },
        "resources": [
          {
            "uri": "skill://pdf-processing/SKILL.md",
            "digest": "sha256:d5e6f7a8...",
            "size": 5120
          },
          {
            "uri": "skill://pdf-processing/references/FORMS.md",
            "digest": "sha256:e6f7a8b9...",
            "size": 18433
          },
          {
            "uri": "skill://pdf-processing/scripts/extract.py",
            "digest": "sha256:f7a8b9c0...",
            "size": 4096
          },
          {
            "uri": "skill://pdf-processing/templates/invoice.md",
            "digest": "sha256:a8b9c0d1...",
            "size": 1210
          },
          {
            "uri": "skill://pdf-processing/templates/purchase-order.md",
            "digest": "sha256:b9c0d1e2...",
            "size": 1388
          },
          {
            "uri": "skill://pdf-processing/templates/regional/eu-invoice.md",
            "digest": "sha256:c0d1e2f3...",
            "size": 1472
          }
        ]
      }
    ]
  }
}
```

Result fields:

| Field | Required | Description |
| - | - | - |
| `skills` | Yes | Array of skill entries. |
| `skills[].frontmatter` | Yes | Verbatim copy of the skill's `SKILL.md` YAML frontmatter, rendered as JSON. See [Frontmatter](#frontmatter). |
| `skills[].uri` | Yes | Resource URI of the skill's `SKILL.md`. See [Skill URIs](#skill-uris). |
| `skills[].resources` | Yes | The skill's files: an array enumerating them with digests and sizes, or the string `"dynamic"`. See [Resources](#resources). |
| `skills[].resources[].uri` | Yes | Resource URI of the file. |
| `skills[].resources[].digest` | Yes | SHA-256 digest of the file. See [Integrity](#integrity-and-verification). |
| `skills[].resources[].size` | Yes | Length in bytes of the file's raw content. See [Limits](#limits). |

A skill whose content is generated dynamically carries `"resources": "dynamic"` in place of the array. An entry with no `resources` at all is invalid.

Pagination mirrors the base protocol's list methods: the request accepts an optional `cursor`, and when the result includes `nextCursor` the client passes it back to retrieve the next page. An entry is atomic: a skill's `resources` set is never split across pages.
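
A client-side paging loop might look like the following non-normative sketch, where `call` is a hypothetical function that sends a request and returns its `result` object.

```python
from typing import Callable, Iterator


def list_all_skills(call: Callable[[str, dict], dict]) -> Iterator[dict]:
    """Yield every entry from skills/list; call is a hypothetical RPC helper."""
    params = {}
    while True:
        result = call("skills/list", params)
        # Entries are atomic, so each one is usable without the next page.
        yield from result["skills"]
        cursor = result.get("nextCursor")
        if cursor is None:
            return
        params = {"cursor": cursor}  # passed back unchanged
```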

In protocol versions 2026-07-28 and later, the result also carries the base protocol's list-caching attributes, `ttlMs` and `cacheScope`, as defined for `tools/list` and `resources/list` ([SEP-2549]), with the same semantics: a freshness hint for the listing and a cache-scope marker, not an integrity property. [Integrity and verification](#integrity-and-verification) governs content regardless of how fresh a cached listing is.

A server whose skill catalog is large, generated on demand, or otherwise unenumerable MAY return an empty or partial listing. Hosts MUST NOT treat an empty or partial listing as proof that a server has no skills. The method serves entries for a server's skills whatever URI scheme they use. Enumeration is uniform across schemes.

##### Names

A skill's `name` is a label, not an identifier. A skill is identified by its `uri` within a server, and by the pair of server identity and `uri` across servers ([Skill URIs](#skill-uris)). Within a server's listing, names SHOULD be unique, but they are not guaranteed to be: two skills at different paths may share a final segment (`acme/billing/refunds` and `acme/support/refunds` are both named `refunds`), and a nested skill may share its name with a top-level one. Hosts MUST NOT assume name uniqueness.

When two entries in one listing collide on `name`, hosts MUST disambiguate them, for example by their distinguishing path segments, rather than silently discarding or preferring one. When skills from different origins collide on `name`, hosts MUST resolve the name within a per-origin namespace, identifying servers by a host-assigned label; an MCP-served skill MUST NOT silently shadow, or be silently substituted for, a same-named skill from any other origin, whether another server's or the host's own filesystem skills. See [Security Implications](#security-implications).
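
One possible labeling scheme is sketched below (non-normative). The `origin:label` format, the function name, and the fallback to the skill's root URI on a collision are assumptions of the sketch.

```python
from collections import Counter


def qualified_names(origin: str, entries: list) -> dict:
    """Map a host-facing label to each entry's uri, for one origin."""
    counts = Counter(entry["frontmatter"]["name"] for entry in entries)
    labels = {}
    for entry in entries:
        name = entry["frontmatter"]["name"]
        if counts[name] > 1:
            # Assumption: every colliding entry is labeled by its root URI,
            # so none of them keeps the bare name.
            name = entry["uri"].rsplit("/", 1)[0]
        labels[f"{origin}:{name}"] = entry["uri"]  # hypothetical label format
    return labels
```

Prefixing every label with the host-assigned origin keeps same-named skills from different servers in separate namespaces even when neither listing has an internal collision.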

##### Frontmatter

`frontmatter` is the skill's `SKILL.md` YAML frontmatter rendered verbatim as a JSON object. It contains every field the author wrote, not a curated subset. Because the Agent Skills specification requires `name` and `description`, those fields are always present; everything else (`license`, `metadata`, fields added by future revisions of the Agent Skills specification) passes through unchanged. A host can therefore build its skill registry (names, descriptions, and whatever other metadata it understands) from the listing alone, without fetching each `SKILL.md`.

The `frontmatter` object MUST be identical in content to the frontmatter of the `SKILL.md` it describes. The final `<skill-path>` segment of the entry's `uri` MUST equal `frontmatter.name`, per [Resource Mapping](#resource-mapping).

Within the frontmatter `metadata` object, keys prefixed with `io.modelcontextprotocol/` are reserved for metadata defined by MCP extensions. This extension currently defines no such keys. Implementations SHOULD ignore keys under this prefix that they do not recognize.

##### Skill URIs

`uri` is the full resource URI of the skill's `SKILL.md`, readable via `resources/read`. Supporting files are individually addressable as sibling resources under the same skill path, per [Resource Mapping](#resource-mapping). A skill is always retrieved as individually addressable resources; this extension defines no packed or bundled retrieval form. See [Appendix: Deferred Features](#appendix-deferred-features).

A skill URI is scoped to the server that serves it. Nothing prevents two connected servers from both serving `skill://refunds/SKILL.md`, and those are two unrelated skills. The identity of an MCP-served skill is therefore the pair of the host's identity for the originating server and the skill's `uri`. Hosts MUST preserve both halves wherever a skill is recorded or addressed, including the registry, persisted approvals, the cache, and any tool or path through which the model reaches the skill, and MUST NOT key any of these on the `uri` alone. In particular, any path at which a host materializes skill content, whether a cache directory or a virtual mount, MUST encode the server identity as well as the `uri`, so that same-URI skills from different servers land at distinct paths and the originating server is recoverable from the path; this is also what lets the host honor the durable-origin requirement in [Security Implications](#security-implications).
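
A minimal sketch of a path layout that encodes both halves of the identity and can be decoded again (non-normative). The two-level layout, the percent-encoding, and the helper names are assumptions; a real host would also have to handle filename length limits and case-insensitive filesystems.

```python
from pathlib import PurePosixPath
from urllib.parse import quote, unquote


def _encode(value: str) -> str:
    # quote() leaves "." unescaped, so escape it to rule out "." and "..".
    return quote(value, safe="").replace(".", "%2E")


def cache_path(cache_root: str, server_id: str, uri: str) -> PurePosixPath:
    """Hypothetical layout: <cache_root>/<encoded server>/<encoded uri>."""
    if not server_id or not uri:
        raise ValueError("server identity and uri are both required")
    return PurePosixPath(cache_root, _encode(server_id), _encode(uri))


def origin_of(path: PurePosixPath) -> tuple:
    """Recover (server_id, uri) from a path built by cache_path."""
    return unquote(path.parent.name), unquote(path.name)
```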

##### Resources

`resources` is REQUIRED on every skill entry and takes one of two forms: an array enumerating the skill's files (`SKILL.md` and every supporting file) as `{uri, digest, size}` triples, or the string `"dynamic"`. The array is the unit of content that a host verifies and that a user's approval binds to:

* When it is an array, `resources` MUST be complete: it lists every file of the skill, each exactly once, including an entry matching the skill's top-level `uri`. That entry carries the digest and size of `SKILL.md` itself.
* Each `uri` MUST be the skill's `SKILL.md` or a file within the skill's directory.
* Each entry MUST carry `size`: the length in bytes of the file's raw content (the same bytes the `digest` covers). `size` lets a host budget a skill before fetching anything: it can enforce the [Limits](#limits) from the entry alone, decide whether a file is worth retrieving, and detect a truncated or padded read before hashing it. A read whose byte length differs from the entry's `size` is a verification failure equivalent to a digest mismatch ([Integrity and verification](#integrity-and-verification)), whether or not the host goes on to compute the digest.
* Completeness extends to nested skills: from the enclosing skill's perspective their files are supporting files ([Nested skills](#nested-skills)), so the enclosing skill's `resources` lists them too, and the same file may appear in both the enclosing and the nested skill's entries. A change to a nested skill is therefore a change to the enclosing skill's set.
* When a skill's content is generated dynamically, such that stable digests cannot be published, the server MUST set `"resources": "dynamic"` instead of an array. The marker is explicit so that a host can tell a deliberately unverifiable skill from a malformed entry: an entry with no `resources` at all, or with any value other than an array or `"dynamic"`, is invalid, and hosts MUST NOT load it. A skill whose `resources` is `"dynamic"` offers no content integrity and cannot be content-bound ([Security Implications](#security-implications)). Hosts MAY decline to load such skills, and server authors SHOULD expect that some hosts will.
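
The parts of these rules that a host can check from the entry alone can be sketched as follows (non-normative). The function name is hypothetical, and rejecting empty, `.`, and `..` segments is this sketch's assumed reading of "within the skill's directory". Completeness is not checked, since the entry cannot show a file it omits.

```python
def validate_resources(entry: dict) -> None:
    """Raise ValueError if the entry's resources field is malformed."""
    resources = entry.get("resources")
    if resources == "dynamic":
        return  # valid, but unverifiable; the host may still decline it
    if not isinstance(resources, list):
        raise ValueError('resources must be an array or "dynamic"')

    root = entry["uri"].rsplit("/", 1)[0] + "/"
    seen = set()
    for item in resources:
        uri, size = item.get("uri"), item.get("size")
        if not isinstance(uri, str) or not uri.startswith(root):
            raise ValueError(f"file outside the skill directory: {uri}")
        # Assumption: empty and dot segments are treated as invalid paths.
        if any(part in ("", ".", "..") for part in uri[len(root):].split("/")):
            raise ValueError(f"invalid file path: {uri}")
        if uri in seen:
            raise ValueError(f"file listed twice: {uri}")
        # bool is a subclass of int in Python, so exclude it explicitly.
        if isinstance(size, bool) or not isinstance(size, int) or size < 0:
            raise ValueError(f"missing or invalid size: {uri}")
        if not isinstance(item.get("digest"), str):
            raise ValueError(f"missing digest: {uri}")
        seen.add(uri)
    if entry["uri"] not in seen:
        raise ValueError("resources must include SKILL.md itself")
```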

##### Integrity and verification

Digests are SHA-256 hashes of an artifact's raw bytes, formatted as `sha256:{hex}` where `{hex}` is 64 lowercase hexadecimal characters. Each entry in a skill's `resources` carries the digest of the file at its `uri`.
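
On the server side, digest and size come from the same raw bytes. A non-normative sketch, assuming the skill's files are already in memory as a mapping from relative path to bytes (the helper names are hypothetical):

```python
import hashlib


def sha256_digest(data: bytes) -> str:
    # hexdigest() returns 64 lowercase hexadecimal characters.
    return "sha256:" + hashlib.sha256(data).hexdigest()


def build_resources(root_uri: str, files: dict) -> list:
    """files maps relative path -> raw bytes (assumed already loaded)."""
    return [
        {"uri": f"{root_uri}/{path}", "digest": sha256_digest(data), "size": len(data)}
        for path, data in sorted(files.items())
    ]
```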

When a host retrieves a file listed in a skill's `resources`, it MUST verify the content against that entry's digest. A mismatch means the content is not what the listing promised. It may be corrupted, tampered with, or simply stale because the skill was updated after the listing was fetched. Whatever the cause, hosts MUST NOT use the unverified content; to recover from staleness, call [`skills/get`](#retrieval-via-skills%2Fget) for that skill (or `skills/list` to refresh the catalog) and proceed from the current `resources` set, which, being different, revokes any content-bound approval ([Security Implications](#security-implications)).

A host is *acting on* a skill from the moment it loads the skill's `SKILL.md` into the model's context until, at the earliest, that `SKILL.md` leaves context; hosts MAY hold the window open longer, never shorter. For the whole of that window the host holds the entry from which it loaded the skill. Because `resources` is complete, an unlisted file is a change to the skill: while acting on a skill, a host MUST resolve reads of the skill's files only to URIs listed in that entry's `resources`, and MUST treat a read of an unlisted file within the skill as a verification failure equivalent to a digest mismatch.

Hosts MUST NOT retrieve a skill's files ahead of need, whether on connection, on listing, or at approval. A `SKILL.md` is fetched when the skill is loaded, and a supporting file when it is read. A server may publish many skills with many files each, and every host that connects retrieving all of them would impose load proportional to the catalog rather than to use.

Hosts SHOULD instead cache what they do retrieve, and digests make that cache cheap to validate: a cached file whose digest matches the current entry can be served without fetching it again, and one whose digest does not match must be fetched again. A cached copy is only as trustworthy as the host's certainty that its bytes have not changed since they were verified; the requirements on a disk cache are in [Security Implications](#security-implications). Lazy retrieval is compatible with content-bound approval, which binds to the entry's `resources` set rather than to retrieved bytes; a file fetched long after approval is verified against that set when it is read.
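
Taken together, a lazy, verified read might be sketched as below (non-normative), assuming an entry whose `resources` is an array. `fetch` is a hypothetical wrapper over `resources/read` that returns the file's raw bytes, and the cache is an in-memory dictionary keyed on server and URI.

```python
import hashlib
from typing import Callable


class VerificationError(Exception):  # hypothetical error type
    pass


def read_skill_file(
    server: str,
    entry: dict,                    # the entry the skill was loaded from
    uri: str,
    fetch: Callable[[str], bytes],  # hypothetical resources/read wrapper
    cache: dict,                    # (server, uri) -> bytes
) -> bytes:
    expected = next((r for r in entry["resources"] if r["uri"] == uri), None)
    if expected is None:
        raise VerificationError(f"not listed in resources: {uri}")

    def matches(data: bytes) -> bool:
        # The length check is cheap and catches truncation before hashing.
        if len(data) != expected["size"]:
            return False
        return "sha256:" + hashlib.sha256(data).hexdigest() == expected["digest"]

    cached = cache.get((server, uri))
    if cached is not None and matches(cached):
        return cached  # re-verified against the current entry, no fetch needed

    data = fetch(uri)
    if not matches(data):
        raise VerificationError(f"size or digest mismatch: {uri}")
    cache[(server, uri)] = data
    return data
```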

Digests are unsigned and supplied by the same server that supplies the content. A match proves the two are consistent, not that either is trustworthy. Any intermediary on the path, such as a gateway, can rewrite both the listing and the content together. Hosts MUST NOT treat a digest match as a security boundary.

After fetching a `SKILL.md` for which the host holds an entry, from either `skills/list` or `skills/get` (digest-verified when the entry's `resources` is an array, and unverifiable when it is `"dynamic"`), hosts MUST parse its YAML frontmatter and compare it field-by-field against the entry's `frontmatter`. Any discrepancy MUST be treated as a verification failure equivalent to a digest mismatch, and the skill MUST NOT be loaded. This enforces the [Frontmatter](#frontmatter) identity requirement on the host side, so that what a user approves from the listing is what the model actually receives.
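
A non-normative sketch of the comparison follows. The helper names are hypothetical, the `---` delimiter handling is simplified, and `parse_yaml` is an injected YAML parser that is assumed to return JSON-compatible values (some parsers turn unquoted dates into date objects, which would need normalizing first).

```python
from typing import Any, Callable


def _same(a: Any, b: Any) -> bool:
    if isinstance(a, dict) and isinstance(b, dict):
        return a.keys() == b.keys() and all(_same(a[k], b[k]) for k in a)
    if isinstance(a, list) and isinstance(b, list):
        return len(a) == len(b) and all(map(_same, a, b))
    if isinstance(a, bool) != isinstance(b, bool):
        return False  # Python treats True == 1; JSON does not
    return a == b


def frontmatter_mismatches(
    skill_md: str, listed: dict, parse_yaml: Callable[[str], dict]  # assumed parser
) -> list:
    """Return the top-level fields that differ; load only if the list is empty."""
    lines = skill_md.splitlines()
    fences = [i for i, line in enumerate(lines) if line.rstrip() == "---"]
    if len(fences) < 2 or fences[0] != 0:
        raise ValueError("SKILL.md must begin with YAML frontmatter")
    actual = parse_yaml("\n".join(lines[1 : fences[1]]))
    # Fields present on only one side count as discrepancies too.
    return sorted(
        key
        for key in actual.keys() | listed.keys()
        if key not in actual or key not in listed or not _same(actual[key], listed[key])
    )
```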

##### Limits

This extension fixes two per-skill limits so that servers know what every conforming host will accept and hosts know what they must be prepared to handle:

| Limit | Value | Counted over |
| - | - | - |
| Resources per skill | 512 entries | The entries of the skill's `resources`, `SKILL.md` included |
| Total file size per skill | 16 MiB (16,777,216 bytes) | The sum of `size` over the skill's `resources` |

Hosts MUST support skills up to and including these limits, and MAY support larger ones. Servers SHOULD NOT serve a skill that exceeds either limit; a skill that does is not guaranteed to be loadable by any conforming host. Because `resources` is complete, a host can check both limits from the entry alone, by counting entries and summing `size`, before it retrieves a single file. A host that declines a skill on this basis SHOULD tell the user why rather than fail silently on a later read.

For a skill whose `resources` is `"dynamic"`, the entry offers nothing to count. A host that chooses to load such a skill applies the total-size limit to what it actually retrieves and MAY stop loading the skill once that limit is reached.
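
Both cases can be sketched as follows (non-normative), for a host that chooses to support exactly these limits and no more. `limit_violation` and `ByteBudget` are hypothetical names.

```python
from typing import Optional

MAX_RESOURCES = 512
MAX_TOTAL_BYTES = 16 * 1024 * 1024  # 16,777,216


def limit_violation(entry: dict) -> Optional[str]:
    """Return a user-facing reason to decline the skill, or None."""
    resources = entry["resources"]
    if resources == "dynamic":
        return None  # nothing to count up front; see ByteBudget
    if len(resources) > MAX_RESOURCES:
        return f"{len(resources)} files exceeds the limit of {MAX_RESOURCES}"
    total = sum(item["size"] for item in resources)
    if total > MAX_TOTAL_BYTES:
        return f"{total} bytes exceeds the limit of {MAX_TOTAL_BYTES}"
    return None  # the limits are inclusive


class ByteBudget:  # hypothetical running total for a "dynamic" skill
    def __init__(self) -> None:
        self.used = 0

    def charge(self, data: bytes) -> bool:
        """Count retrieved bytes; False once the total exceeds the limit."""
        self.used += len(data)
        return self.used <= MAX_TOTAL_BYTES
```

For the `pdf-processing` entry in the listing example, the check counts 6 entries totaling 31,719 bytes, well within both limits.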

These limits bound a host's exposure to a single skill. They say nothing about how many skills a server may serve or a host must accept; a listing may be arbitrarily large, which is one reason hosts retrieve files only on demand ([Integrity and verification](#integrity-and-verification)).

#### Retrieval via `skills/get`

A server declaring the `io.modelcontextprotocol/skills` extension MUST also implement the `skills/get` method, which returns the entry for a single skill named by its URI:

```json
{
  "jsonrpc": "2.0",
  "id": 5,
  "method": "skills/get",
  "params": {
    "uri": "skill://pdf-processing/SKILL.md"
  }
}
```

The result carries the skill's entry:

```json
{
  "jsonrpc": "2.0",
  "id": 5,
  "result": {
    "resultType": "complete",
    "skill": {
      "uri": "skill://pdf-processing/SKILL.md",
      "frontmatter": {
        "name": "pdf-processing",
        "description": "Extract, fill, and assemble PDF documents",
        "metadata": { "version": "2.1.0" }
      },
      "resources": [
        {
          "uri": "skill://pdf-processing/SKILL.md",
          "digest": "sha256:d5e6f7a8...",
          "size": 5120
        },
        {
          "uri": "skill://pdf-processing/references/FORMS.md",
          "digest": "sha256:e6f7a8b9...",
          "size": 18433
        },
        {
          "uri": "skill://pdf-processing/scripts/extract.py",
          "digest": "sha256:f7a8b9c0...",
          "size": 4096
        },
        {
          "uri": "skill://pdf-processing/templates/invoice.md",
          "digest": "sha256:a8b9c0d1...",
          "size": 1210
        },
        {
          "uri": "skill://pdf-processing/templates/purchase-order.md",
          "digest": "sha256:b9c0d1e2...",
          "size": 1388
        },
        {
          "uri": "skill://pdf-processing/templates/regional/eu-invoice.md",
          "digest": "sha256:c0d1e2f3...",
          "size": 1472
        }
      ]
    }
  }
}
```

`params.uri` MUST be the URI of a skill's `SKILL.md`. The `skill` object is a skill entry, identical in shape and meaning to an entry of `skills/list`, with the same `uri`, `frontmatter`, and `resources` fields under the same rules.

Semantics:

* If the URI does not identify a skill the server serves, the server MUST return error `-32602` (Invalid params), the same code `resources/read` uses for unknown resources.
* A server MUST answer for every skill it serves, whether or not that skill appears in its `skills/list` result. A skill absent from a partial listing is still retrievable by URI.
* The result is a point-in-time snapshot, exactly as a listing entry is. Re-calling the method is how a host refreshes one skill's digests without re-enumerating the catalog.
* A skill whose content is generated dynamically carries `"resources": "dynamic"`, per [Resources](#resources), whether it is reached through `skills/list` or `skills/get`.
* The result carries no pagination cursor: a single entry is not a list. Whether the result should also carry the base protocol's caching attributes (`ttlMs` and `cacheScope`, per [SEP-2549]), as `resources/read` results do, is left open.

The method complements the baseline: a URI alone is enough to read a skill, and `skills/get` turns that same URI into the skill's metadata and digests, so a skill that never appeared in a listing can still be verified and content-bound ([Security Implications](#security-implications)).
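
A server-side handler for these semantics might look like this non-normative sketch. `lookup` is a hypothetical function that resolves a URI against every skill the server serves, not just the listed ones, and the error message text is an assumption.

```python
from typing import Callable, Optional


def handle_skills_get(request: dict, lookup: Callable[[str], Optional[dict]]) -> dict:
    """Answer one skills/get request; lookup is a hypothetical catalog accessor."""
    uri = (request.get("params") or {}).get("uri")
    entry = lookup(uri) if isinstance(uri, str) else None
    response = {"jsonrpc": "2.0", "id": request["id"]}
    if entry is None:
        # -32602 is Invalid params; the message wording is illustrative.
        response["error"] = {"code": -32602, "message": f"Unknown skill: {uri}"}
    else:
        response["result"] = {"resultType": "complete", "skill": entry}
    return response
```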

#### Pointer from Server Instructions

A server MAY direct the agent to specific skill URIs from its `instructions` field. This requires no discovery machinery on the host; the URI is simply present in the model's context and readable via `resources/read`.

#### Capability Declaration

Per [SEP-2133] extension negotiation, servers declare support for this extension in the `extensions` field of their capabilities:

```json
{
  "capabilities": {
    "resources": {},
    "extensions": {
      "io.modelcontextprotocol/skills": {
        "directoryRead": true
      }
    }
  }
}
```

One extension-specific setting is defined:

| Setting | Type | Default | Meaning |
| - | - | - | - |
| `directoryRead` | boolean | `false` | The server implements [`resources/directory/read`](#directory-listing). |

An empty object indicates support for the extension with no optional features. Declaring the extension itself commits the server to [`skills/list`](#enumeration-via-skills%2Flist) and [`skills/get`](#retrieval-via-skills%2Fget); clients MUST NOT call `resources/directory/read` against a server that has not declared `directoryRead: true`. A server declaring this extension MUST also declare the `resources` capability.
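
A client might gate its calls on the declaration as in this non-normative sketch (`extension_methods` is a hypothetical helper). The detail it highlights is that an empty settings object still means the extension is supported.

```python
EXTENSION_ID = "io.modelcontextprotocol/skills"


def extension_methods(capabilities: dict) -> set:
    """Return the extension methods the client may call (hypothetical helper)."""
    settings = capabilities.get("extensions", {}).get(EXTENSION_ID)
    if settings is None:  # not `if not settings`: {} is a valid declaration
        return set()
    methods = {"skills/list", "skills/get"}
    if settings.get("directoryRead") is True:  # defaults to false
        methods.add("resources/directory/read")
    return methods
```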

### Reading

Skill files are read via the standard `resources/read` method. No skill-specific read semantics are defined.

In particular, reading a `SKILL.md` via `resources/read` does not by itself activate the skill. `resources/read` is transport: it returns bytes to whoever asked for them, whether a generic resource-reading tool, a resource browser, or a user inspecting the server. A skill is activated only by the host's own skill-loading path, the one that verifies the content against the skill's entry ([Integrity and verification](#integrity-and-verification)), applies any required user approval ([Security Implications](#security-implications)), and opens the window in which the host is acting on the skill. Hosts MUST NOT treat a `resources/read` of a `SKILL.md` that arrives by any other route as a load: it grants no approval, opens no window, and confers no standing on the skill's supporting files. Content obtained that way is ordinary resource content, and a host that returns it to the model SHOULD do so as it would any other resource read, not as a loaded skill. A host that wants such a read to load the skill routes it through the skill-loading path instead.
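
The separation between reading and loading can be sketched as two entry points over the same transport. The class and the `read`, `verify`, and `approve` callbacks are hypothetical stand-ins for a host's own machinery.

```python
from collections.abc import Callable


class SkillHost:
    """Hypothetical host in which only load_skill can activate a skill."""

    def __init__(
        self,
        read: Callable[[str, str], bytes],          # stands in for resources/read
        verify: Callable[[str, str, bytes], bool],  # checks bytes against the entry
        approve: Callable[[str, str], bool],        # obtains or recalls user approval
    ) -> None:
        self._read = read
        self._verify = verify
        self._approve = approve
        self.active: set[tuple[str, str]] = set()   # (server, SKILL.md URI) pairs

    def read_resource(self, server: str, uri: str) -> bytes:
        # Plain transport: returns bytes and never changes activation state.
        return self._read(server, uri)

    def load_skill(self, server: str, uri: str) -> bytes:
        content = self._read(server, uri)
        if not self._verify(server, uri, content):
            raise ValueError(f"verification failed for {uri}")
        if not self._approve(server, uri):
            raise PermissionError(f"skill not approved: {uri}")
        self.active.add((server, uri))  # the host is now acting on the skill
        return content
```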

Internal references within a skill (e.g., `SKILL.md` linking to `references/GUIDE.md`) are relative paths, as in the filesystem form of the Agent Skills specification. A client resolves a relative reference against the skill's root, so `references/GUIDE.md` in `skill://acme/billing/refunds/SKILL.md` resolves to `skill://acme/billing/refunds/references/GUIDE.md`, exactly as a filesystem path would resolve. The skill's root is the directory containing `SKILL.md`, not the scheme root. When skills nest, each `SKILL.md`'s references resolve against its own directory: a relative reference in a nested skill's `SKILL.md` resolves against the nested skill's root, regardless of how the file was reached.
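
A minimal sketch of this resolution rule, assuming URIs of the form `scheme://path` with no query or fragment. The function name is hypothetical, and refusing references that climb above the skill's root is an assumed host policy, not something this paragraph requires.

```python
import posixpath


def resolve_reference(skill_md_uri: str, reference: str) -> str:
    """Hypothetical helper: resolve a relative path against the skill's root."""
    scheme, _, path = skill_md_uri.partition("://")
    root = posixpath.dirname(path)  # the directory containing SKILL.md
    resolved = posixpath.normpath(posixpath.join(root, reference))
    # Assumed policy: reject absolute paths and ".." segments that leave the root.
    if resolved != root and not resolved.startswith(root + "/"):
        raise ValueError(f"{reference!r} resolves outside the skill root")
    return f"{scheme}://{resolved}"


print(resolve_reference("skill://acme/billing/refunds/SKILL.md", "references/GUIDE.md"))
# → skill://acme/billing/refunds/references/GUIDE.md
```

The sketch uses `posixpath` because Python's `urllib.parse.urljoin` returns the reference unchanged for schemes it does not recognize, which by default includes `skill`.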

### Directory Listing

A skill's instructions frequently reference a directory rather than a file: "pick the appropriate template from `templates/`", "run the matching script in `scripts/`". To act on such an instruction, the agent must learn what the directory contains. `resources/list` cannot answer that scoped question: it enumerates the server's entire resource space, not a subtree, and the servers this SEP most wants to accommodate, those with large, generated, or unenumerable catalogs (see [Why May the Listing Be Empty or Partial?](https://github.com/modelcontextprotocol/ext-skills/blob/main/docs/rationale.md#why-may-the-listing-be-empty-or-partial)), may not implement a meaningful global listing at all.

This extension therefore defines one additional method beyond `skills/list` and `skills/get`: `resources/directory/read`, gated behind the `directoryRead` setting of the [capability declaration](#capability-declaration).

#### Directory resources

A *directory resource* is a resource whose `mimeType` is `inode/directory`. In a skill namespace served as individual files, every directory level is a directory resource: the skill root (`skill://pdf-processing`) and each subdirectory (`skill://pdf-processing/templates`). Directory URIs are written without a trailing slash. Directory resources need not appear in `resources/list`; they are addressable whether listed or not.
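
A server that stores only files can derive its directory resources from their URIs. The sketch below assumes every file URI lies under the skill root; the function name is hypothetical.

```python
from collections.abc import Iterable


def directory_resources(skill_root: str, file_uris: Iterable[str]) -> list[dict]:
    """Hypothetical helper: one directory resource per level at or below the root."""
    directories = {skill_root}  # the root itself, written without a trailing slash
    for uri in file_uris:
        parent = uri.rsplit("/", 1)[0]
        # Climb until the skill root is reached, recording each level on the way.
        while parent.startswith(skill_root + "/"):
            directories.add(parent)
            parent = parent.rsplit("/", 1)[0]
    return [
        {"uri": uri, "name": uri.rsplit("/", 1)[1], "mimeType": "inode/directory"}
        for uri in sorted(directories)
    ]
```

Directories that contain no files cannot be recovered this way and would need to be registered explicitly.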

#### `resources/directory/read`

The request carries the directory's URI and an optional pagination cursor. The result describes the directory's direct children using the same `Resource` objects that `resources/list` returns, with the same `nextCursor` pagination contract.

```json
{
  "jsonrpc": "2.0",
  "id": 7,
  "method": "resources/directory/read",
  "params": {
    "uri": "skill://pdf-processing/templates"
  }
}
```

```json
{
  "jsonrpc": "2.0",
  "id": 7,
  "result": {
    "resultType": "complete",
    "resources": [
      {
        "uri": "skill://pdf-processing/templates/invoice.md",
        "name": "invoice.md",
        "mimeType": "text/markdown"
      },
      {
        "uri": "skill://pdf-processing/templates/purchase-order.md",
        "name": "purchase-order.md",
        "mimeType": "text/markdown"
      },
      {
        "uri": "skill://pdf-processing/templates/regional",
        "name": "regional",
        "mimeType": "inode/directory"
      }
    ]
  }
}
```

Semantics:

* The method applies only to directory resources. If the URI does not exist, or exists but is not a directory resource, the server MUST return error `-32602` (Invalid params), the same code `resources/read` uses for unknown resources.
* The result contains every direct child of the directory: files with their ordinary resource metadata, subdirectories listed as directory resources (`mimeType: "inode/directory"`). The listing is not recursive; clients descend by calling the method again on a child directory.
* An empty directory yields an empty `resources` array.
* Pagination mirrors `resources/list`: when the result includes `nextCursor`, the client passes it back as `cursor` to retrieve the next page.
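
These semantics can be sketched as a server-side handler, assuming the server keeps its resources in a map from URI to `Resource` object. `RpcError`, `directory_read`, the page size, and the use of a decimal offset as the cursor are all assumptions for illustration.

```python
DIRECTORY = "inode/directory"


class RpcError(Exception):
    """Hypothetical carrier for a JSON-RPC error response."""

    def __init__(self, code: int, message: str) -> None:
        super().__init__(message)
        self.code = code


def directory_read(resources: dict[str, dict], params: dict, page_size: int = 50) -> dict:
    """Answer resources/directory/read from an in-memory resource map."""
    uri = params["uri"]
    target = resources.get(uri)
    if target is None or target.get("mimeType") != DIRECTORY:
        raise RpcError(-32602, f"not a directory resource: {uri}")

    # Direct children only: the parent of each child URI is exactly this directory.
    children = [
        resources[child]
        for child in sorted(resources)
        if child.rsplit("/", 1)[0] == uri
    ]

    # Assumption: the cursor is a decimal offset that clients pass back unchanged.
    cursor = params.get("cursor", "0")
    if not cursor.isdecimal():
        raise RpcError(-32602, "invalid cursor")
    start = int(cursor)
    end = start + page_size

    result = {"resultType": "complete", "resources": children[start:end]}
    if end < len(children):
        result["nextCursor"] = str(end)
    return result
```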

A server that declares `directoryRead` MUST support the method for every directory within the skill namespaces it serves as individual files. The method itself is not skill-specific: a server MAY support it on any directory resource it serves, under any scheme.
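
Because every directory in such a namespace answers the method, a client can discover a whole subtree by combining pagination with descent. In this sketch `call` is a hypothetical function that sends one request and returns its `result`, and the depth limit is an assumed safeguard against a server that reports endless nesting.

```python
from collections.abc import Callable, Iterator


def walk_files(
    call: Callable[[str, dict], dict],  # hypothetical: (method, params) -> result
    uri: str,
    max_depth: int = 16,                # assumed limit, not defined by this SEP
) -> Iterator[dict]:
    """Yield the Resource object of every file below a directory resource."""
    if max_depth < 0:
        raise RuntimeError(f"directory nesting too deep at {uri}")
    params = {"uri": uri}
    while True:
        result = call("resources/directory/read", params)
        for child in result["resources"]:
            if child.get("mimeType") == "inode/directory":
                # The listing is not recursive, so descend with a new request.
                yield from walk_files(call, child["uri"], max_depth - 1)
            else:
                yield child
        if result.get("nextCursor") is None:
            return
        params = {"uri": uri, "cursor": result["nextCursor"]}
```

The walk collects metadata only; no file content is fetched.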

#### Directory reads and the held entry

For a skill whose entry carries `resources`, the host already holds a complete manifest of the skill's files ([Resources](#resources)); a directory read tells it nothing about that skill's contents that the entry did not. Directory reading earns its place elsewhere: for dynamically generated skills, whose `resources` is `"dynamic"`; for resource trees that are not skills at all; and for obtaining the server's current view of a directory without first refreshing the entry. When a host acting on a skill with a manifest wants to know what `templates/` contains, it MAY answer from the entry alone.

The two views can disagree. If the server adds a file to a skill after the host obtained its entry, a directory read may list that file while the held manifest does not. This is the stale-snapshot case that [Integrity and verification](#integrity-and-verification) already governs, and the recovery path is the one specified there: while acting on the skill under the held entry, the host MUST NOT read the newly listed child (an unlisted file is a verification failure, exactly as a digest mismatch is) and MUST NOT surface it to the model as a file of the skill. To reach it, the host refreshes the entry with [`skills/get`](#retrieval-via-skills%2Fget), at which point the `resources` set has changed and any persisted content-bound approval is revoked and must be obtained again ([Security Implications](#security-implications)). Only under the refreshed entry is the new file readable. Hosts SHOULD expect this sequence and present it as a skill that has changed and needs re-approval, rather than as a read error. Conversely, a child present in the manifest but absent from a directory read is a file the server no longer serves; a read of it will fail, and the same refresh applies.

This extension defines no shared version or cache token that would let a host determine whether a directory result and an entry describe the same snapshot of the server. The manifest is authoritative for what the host may read under its current approval; a directory read is a live observation that may run ahead of or behind it. Hosts MUST NOT treat the directory result as extending the manifest.
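
A sketch of how a host might compare the two views without letting the live one widen the held one. `DirectoryDrift` and `compare_views` are hypothetical names, and the sketch assumes `children` holds every page of the directory result.

```python
from typing import NamedTuple


class DirectoryDrift(NamedTuple):
    """Hypothetical summary of manifest versus live directory contents."""

    visible: set[str]  # in both views: may be surfaced to the model
    added: set[str]    # live only: not readable under the held entry
    removed: set[str]  # manifest only: no longer served

    @property
    def needs_refresh(self) -> bool:
        # Any disagreement is resolved through skills/get, never by merging views.
        return bool(self.added or self.removed)


def compare_views(entry: dict, directory_uri: str, children: list[dict]) -> DirectoryDrift:
    if entry["resources"] == "dynamic":
        raise ValueError("a dynamic skill has no manifest to compare against")
    prefix = directory_uri + "/"
    # Direct children implied by the manifest: the first path segment under the prefix.
    held = {
        prefix + item["uri"][len(prefix):].split("/", 1)[0]
        for item in entry["resources"]
        if item["uri"].startswith(prefix)
    }
    live = {child["uri"] for child in children}
    return DirectoryDrift(visible=held & live, added=live - held, removed=held - live)
```

The `held` set is also the answer a host can give from the entry alone, with no directory read at all.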

For a dynamically generated skill, whose `resources` is `"dynamic"`, none of this changes the skill's standing: it offers no content integrity and cannot be content-bound, and a host MAY decline to load it ([Resources](#resources)). A directory read is how such a skill's files are discovered at all, but it does not supply the integrity the entry lacks.

## Implementation Guidelines

The following are recommendations for interoperable implementations. They are not part of the normative specification.

### Hosts: End-to-End Integration

This section sketches one way a host might wire MCP-served skills into an existing skills implementation. It is illustrative, not prescriptive. Hosts are free to structure tools, naming, and routing however suits their architecture. The goal is that an MCP-served skill flows through the same loading and reading mechanics as a filesystem skill while remaining origin-tagged, per [Security Implications](#security-implications).

**Registry.** At startup and on connection change, the host assembles a single internal skill registry from every origin it supports: filesystem skill directories, and `skills/list` results from each connected MCP server that declares the `io.modelcontextprotocol/skills` extension. Each registry entry records the skill's `name` and `description` (from the entry's `frontmatter`) and its origin: the local directory for a filesystem skill, or the server identity and the `SKILL.md` resource URI for an MCP skill. Assembling the registry reads only the listing: the host MUST NOT fetch `SKILL.md` or any supporting file at this stage ([Integrity and verification](#integrity-and-verification)). The entry's `frontmatter` carries everything the registry needs. The registry is keyed by skill identity, meaning the origin and the `SKILL.md` URI together ([Skill URIs](#skill-uris)), never by name. Because names collide within and across origins ([Names](#names)), the registry qualifies colliding names for display rather than dropping either entry; since the name is not the key, a collision never changes how a skill is loaded.
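
A minimal sketch of such a registry for MCP origins, assuming the listings have already been paged in and grouped by the host's label for each server. The type and function names and the display format for colliding names are hypothetical.

```python
from collections import Counter
from dataclasses import dataclass

SkillKey = tuple[str, str]  # (host-assigned server label, SKILL.md URI)


@dataclass(frozen=True)
class RegisteredSkill:
    """Hypothetical registry record built from a listing entry alone."""

    server: str
    uri: str
    name: str
    description: str


def build_registry(listings: dict[str, list[dict]]) -> dict[SkillKey, RegisteredSkill]:
    registry = {}
    for server, entries in listings.items():
        for entry in entries:
            meta = entry["frontmatter"]  # no file is fetched at this stage
            registry[(server, entry["uri"])] = RegisteredSkill(
                server, entry["uri"], meta["name"], meta["description"]
            )
    return registry


def display_names(registry: dict[SkillKey, RegisteredSkill]) -> dict[SkillKey, str]:
    counts = Counter(skill.name for skill in registry.values())
    # The URI is included because names can also collide within one server.
    return {
        key: skill.name
        if counts[skill.name] == 1
        else f"{skill.name} ({skill.server}, {skill.uri})"
        for key, skill in registry.items()
    }
```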

**Context.** The host surfaces the `name` and `description` of each enabled registry entry in the model's context, in the same list the model already sees for filesystem skills, now with MCP-served entries mixed in. Each entry appears together with its identity: the host's label for the originating server and the `SKILL.md` URI. The name and description tell the model what a skill is for; the identity is what the model passes to load it. The host's UI presents the same merged list for user inspection and per-skill enable/disable, with provenance shown so users can see which server a skill came from.
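
As a rough illustration, the list could be rendered as one JSON object per line. The format, the flat record shape, and the function name are assumptions; nothing in this SEP fixes how the list is presented.

```python
import json


def render_skill_list(skills: list[dict], enabled: set[tuple[str, str]]) -> str:
    """Hypothetical renderer for the skill list placed in the model's context."""
    fields = ("server", "uri", "name", "description")  # identity first, then purpose
    return "\n".join(
        # json.dumps escapes newlines, so a description cannot forge another line.
        json.dumps({field: skill[field] for field in fields})
        for skill in skills
        if (skill["server"], skill["uri"]) in enabled
    )
```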

**Loading.** The host exposes a single skill-loading tool to the model, keyed by skill identity (the originating server and the `SKILL.md` URI):

```json
{
  "name": "read_skill",
  "description": "Load a skill's SKILL.md into context.",
  "inputSchema": {
    "type": "object",
    "properties": {
      "server": {
        "type": "string",
        "description": "Name of the connected MCP server"
      },
      "uri": { "type": "string", "description": "The skill's SKILL.md URI" }
    },
    "required": ["server", "uri"]
  }
}
```

`read_skill` is the host's skill-loading path in this sketch, the only route by which a skill is activated ([Reading](#reading)); a `read_resource` call against the same `SKILL.md` URI returns its content but does not load the skill. When the model calls `read_skill`, the host looks up the pair in its registry and routes on origin: a filesystem skill is read from disk; an MCP skill is fetched via `resources/read` against the originating server, at that moment and not before, unless a verified copy is already in the host's cache. The mechanics are the same either way. Keying the tool by identity rather than by name is what lets a URI travel: a skill URI handed to the model by the user, by server instructions, or by another skill's `SKILL.md` is exactly what `read_skill` takes, with no need to map it back to a display name that the host may have qualified to resolve a collision ([Names](#names)). A host that already exposes a name-keyed loading tool for filesystem skills extends it to accept `server` and `uri` rather than introducing a parallel one; for a filesystem skill it may reserve a `server` value for the local origin and pass the `SKILL.md` path as `uri`.
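
The routing described here might look like the following sketch. The reserved `local` label, the `fetch` and `approve` callbacks, the in-memory cache, and declining dynamic skills are all assumptions.

```python
import hashlib
from collections.abc import Callable
from pathlib import Path

LOCAL = "local"  # hypothetical server value reserved for filesystem skills


def read_skill(
    server: str,
    uri: str,
    registry: dict[tuple[str, str], dict],
    cache: dict[tuple[str, str, str], bytes],
    fetch: Callable[[str, str], bytes],    # hypothetical resources/read wrapper
    approve: Callable[[str, dict], bool],  # hypothetical approval check
) -> bytes:
    entry = registry[(server, uri)]  # identity is the key, never the name
    if server == LOCAL:
        return Path(uri).read_bytes()

    if entry["resources"] == "dynamic":
        raise PermissionError("this host declines skills it cannot verify")
    if not approve(server, entry):
        raise PermissionError(f"skill not approved: {uri}")

    digests = {item["uri"]: item["digest"] for item in entry["resources"]}
    # Keying on the digest means a refreshed entry never hits a stale copy.
    key = (server, uri, digests[uri])
    if key not in cache:
        content = fetch(server, uri)  # fetched now, not at registry time
        # Digests are written as "sha256:" followed by lowercase hex.
        if "sha256:" + hashlib.sha256(content).hexdigest() != digests[uri]:
            raise ValueError(f"digest mismatch for {uri}")
        cache[key] = content
    return cache[key]
```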

**Supporting files.** Once a `SKILL.md` is in context, the model may encounter relative references to supporting files (`references/GUIDE.md`, `scripts/extract.py`). For filesystem skills the model reads these with the host's ordinary file-read tool; for MCP skills there is no local file. The host therefore also exposes a general-purpose resource-reading tool:

```json
{
  "name": "read_resource",
  "description": "Read an MCP resource from a connected server.",
  "inputSchema": {
    "type": "object",
    "properties": {
      "server": {
        "type": "string",
        "description": "Name of the connected MCP server"
      },
      "uri": { "type": "string", "description": "The resource URI" }
    },
    "required": ["server", "uri"]
  }
}
```

When the model loads an MCP-served `SKILL.md`, the host tells it which server the file came from and what its base URI is, for example by stating both in the `read_skill` tool result. The model can then resolve `references/GUIDE.md` to `skill://<skill-path>/references/GUIDE.md` and issue `read_resource` against the right server. A host may instead fold this into its file-read tool by mounting each server's `skill://` namespace into a virtual path, with one mount root per server so that the path encodes the server identity ([Skill URIs](#skill-uris)), and translating reads under that path into `resources/read` calls. In that case no separate `read_resource` tool is needed and the model treats every supporting file as a local path. A virtual mount resolves reads on access; it MUST NOT be populated by fetching the skill's files in advance. Either way the resolution rule is the same: relative references resolve against the skill's root directory, exactly as on a filesystem. When the skill's entry carries a `resources` array, the host verifies each such read against it, per [Integrity and verification](#integrity-and-verification).
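
The virtual-mount translation is a pure mapping between paths and (server, URI) pairs. A sketch, assuming a hypothetical mount root of `/mcp-skills` and server labels that are valid single path segments:

```python
import posixpath
from pathlib import PurePosixPath

MOUNT_ROOT = PurePosixPath("/mcp-skills")  # hypothetical virtual root


def resource_to_path(server: str, uri: str) -> str:
    """Map a skill:// URI to its virtual path under the server's mount."""
    if not uri.startswith("skill://"):
        raise ValueError(f"not a skill:// URI: {uri}")
    return str(MOUNT_ROOT / server / uri[len("skill://"):])


def path_to_resource(path: str) -> tuple[str, str]:
    """Map a virtual path back to the (server, URI) pair to read on access."""
    # Normalize first so ".." segments are applied before the server is extracted.
    # relative_to raises ValueError for paths outside the mount root.
    parts = PurePosixPath(posixpath.normpath(path)).relative_to(MOUNT_ROOT).parts
    if len(parts) < 2:
        raise ValueError(f"{path} does not name a resource")
    return parts[0], "skill://" + "/".join(parts[1:])
```

A path containing `..` can normalize into another server's mount, so the returned server label is the value a host would compare against the active skill's origin before reading.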

**Directory navigation.** Skill instructions may point the model at a directory rather than a file ("choose the right template from `templates/`"). When the originating server declares `directoryRead`, the host SHOULD surface this capability to the model. A `read_resource` call whose target is a directory resource can be routed to `resources/directory/read` and return the child listing. The virtual-mount approach maps the same capability onto the host's existing directory-listing tool, so that an `ls` of a mounted path becomes a `resources/directory/read` call.
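
A small sketch of that routing inside `read_resource`. How the host knows a URI is a directory is left open here; the `known_directories` set (filled, say, from earlier listings) and the `call` function are hypothetical.

```python
from collections.abc import Callable


def read_resource(
    call: Callable[[str, dict], dict],  # hypothetical: (method, params) -> result
    uri: str,
    known_directories: set[str],        # hypothetical: URIs seen as inode/directory
    directory_read: bool,               # the server's declared directoryRead setting
) -> dict:
    # Instructions often write "templates/", but directory URIs carry no trailing slash.
    directory_uri = uri.rstrip("/")
    if directory_uri in known_directories:
        if not directory_read:
            # The method must not be called unless the server declared it.
            raise LookupError(f"server cannot list {directory_uri}")
        return call("resources/directory/read", {"uri": directory_uri})
    return call("resources/read", {"uri": uri})
```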

**Unenumerated skills.** Because a listing may be empty or partial, a host should also accept skill URIs it has never seen listed, handed to the model by the user, by server instructions, or by another skill. Calling `skills/get` on such a URI yields the same entry a listing would have carried, so an unlisted skill enters the registry, gets verified, and is approved on the same terms as a listed one; a server that does not serve the URI as a skill answers with an error. No special tool surface is needed: `read_skill` already takes a server and a URI, so a `read_skill` call naming a pair the registry has not seen is the trigger for `skills/get`.
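
That trigger amounts to a lookup with a fallback. In this sketch `get_skill` is a hypothetical wrapper that issues `skills/get` against the named server, returns the entry, and raises if the server answers with an error.

```python
from collections.abc import Callable


def lookup_entry(
    registry: dict[tuple[str, str], dict],
    server: str,
    uri: str,
    get_skill: Callable[[str, str], dict],  # hypothetical skills/get wrapper
) -> dict:
    """Return the entry for a skill, fetching it if no listing carried it."""
    key = (server, uri)
    if key not in registry:
        # If get_skill raises, nothing is stored and the error reaches the caller.
        registry[key] = get_skill(server, uri)
    return registry[key]
```

From this point the entry is handled like a listed one, so verification and approval need no separate branch.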

Both tool signatures above include `server` because two connected servers may both serve `skill://refunds/SKILL.md` ([Skill URIs](#skill-uris)). That is one disambiguation strategy; a host may instead rewrite URIs with a per-server prefix, scope by session, or use any other approach appropriate to its architecture. The `read_resource` tool is general-purpose: it reads any MCP resource and is useful beyond skills.

### SDKs: Convenience Wrappers

SDK maintainers SHOULD provide affordances that wrap the underlying resource operations in skill-specific terms. For example:

**Server-side**: declare a skill from a directory, at a given path:

```python theme={null}
@server.skill("git-workflow")                 # → skill://git-workflow/SKILL.md
def git_workflow():
    return Path("./skills/git-workflow")

@server.skill("acme/billing/refunds")         # → skill://acme/billing/refunds/SKILL.md
def refunds():
    return Path("./skills/refunds")
```

The SDK handles reading `SKILL.md` frontmatter to populate resource metadata, serving file content on `resources/read`, answering `skills/get` (and, where the server's skill set is bounded, `skills/list`), computing entry digests and sizes from the registered files, and warning when a registered skill exceeds the [Limits](#limits).
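
The digest-and-size step could be sketched as follows. The function name is hypothetical; [Resources](#resources) defines the entry format.

```python
import hashlib
from pathlib import Path


def build_resources(skill_path: str, root: Path) -> list[dict]:
    """Hypothetical SDK helper: describe every file in a skill directory."""
    resources = []
    for file in sorted(root.rglob("*")):
        if file.is_symlink() or not file.is_file():
            continue  # skip directories, symlinks, and special files
        data = file.read_bytes()
        relative = file.relative_to(root).as_posix()  # "/" as the separator
        resources.append({
            "uri": f"skill://{skill_path}/{relative}",
            # "sha256:" followed by lowercase hex.
            "digest": "sha256:" + hashlib.sha256(data).hexdigest(),
            "size": len(data),  # value in bytes
        })
    return resources
```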

**Client-side**: enumerate and fetch skills:

```python
# `client` is a connected SDK client; the method names are an illustrative API.
async def browse_skills(client):
    skills = await client.list_skills()               # calls skills/list, paginating; may be empty
    entry = await client.get_skill(
        "skill://acme/billing/refunds/SKILL.md")      # calls skills/get, listed or not
    content = await client.read_skill_uri(
        "skill://acme/billing/refunds/SKILL.md")      # wraps resources/read, works regardless of enumeration
    entries = await client.read_directory(
        "skill://pdf-processing/templates")           # wraps resources/directory/read
    return skills, entry, content, entries
```

These wrappers are thin, each a single underlying protocol call with a fixed URI pattern, but they give server authors an ergonomic way to declare skills and give client authors a discoverable entry point.
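
To show how thin, here is a minimal sketch of the client side. The `SkillClient` class and the `request` coroutine are hypothetical.

```python
from collections.abc import Awaitable, Callable


class SkillClient:
    """Hypothetical wrappers over a coroutine that sends one JSON-RPC request."""

    def __init__(self, request: Callable[[str, dict], Awaitable[dict]]) -> None:
        self._request = request

    async def _paginate(self, method: str, params: dict, key: str) -> list[dict]:
        items: list[dict] = []
        page_params = dict(params)
        while True:
            result = await self._request(method, page_params)
            items.extend(result[key])
            if result.get("nextCursor") is None:
                return items
            page_params = {**params, "cursor": result["nextCursor"]}

    async def list_skills(self) -> list[dict]:
        # Entries are returned under the "skills" key.
        return await self._paginate("skills/list", {}, "skills")

    async def get_skill(self, uri: str) -> dict:
        # The entry is returned under the "skill" key.
        result = await self._request("skills/get", {"uri": uri})
        return result["skill"]

    async def read_skill_uri(self, uri: str) -> dict:
        return await self._request("resources/read", {"uri": uri})

    async def read_directory(self, uri: str) -> list[dict]:
        return await self._paginate("resources/directory/read", {"uri": uri}, "resources")
```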

## Rationale

The design rationale for this SEP (why skills map to Resources rather than a new primitive, the URI structure, listing semantics, `skills/get`, the choice of a method over an index resource, format delegation to agentskills.io, directory reads, verbatim frontmatter, and per-file digests) is maintained as a standalone document in the Working Group repository: [rationale.md](https://github.com/modelcontextprotocol/ext-skills/blob/main/docs/rationale.md).

One point of that design bears restating here because it shapes how `skills/list` and `skills/get` relate. A `skills/list` entry is intentionally a complete manifest of the skill (its verbatim `frontmatter` and its full `resources` set with digests) rather than a summary to be filled in by a follow-up call. A host that pages through the listing therefore has, in that one pass, everything it needs to build its registry, present the skill for approval, bind the approval to content, and verify every file it later reads. There is no second round-trip per skill, which matters most for hosts that connect to many servers or to servers with many skills. `skills/get` exists for the cases the listing does not serve: refreshing a single skill's entry, typically after a digest mismatch, without re-enumerating the catalog, and obtaining an entry for a skill that a partial listing omitted. It is never a step a host must take to complete a listed entry.

## Backward Compatibility

This extension introduces three protocol methods. `skills/list` and `skills/get` are implemented by every server declaring the extension, so a client only issues those calls after seeing the declaration, and a client that predates the extension never issues them. `resources/directory/read` is additionally gated behind the `directoryRead` capability setting, so a server that does not declare it never receives the call. The extension introduces no other methods, message types, or schema changes. A server that does not implement this extension simply exposes no `skill://` resources; existing clients are unaffected. A client that does not implement this extension sees `skill://` resources as ordinary resources, which they are.

Existing implementations using other `skill://` URI structures will need to adjust to conform. See the Working Group's [related-work survey](https://github.com/modelcontextprotocol/ext-skills/blob/main/docs/archive/related-work.md) for a catalog. Notably, FastMCP's widely used [SkillsProvider](https://gofastmcp.com/servers/providers/skills) diverges on URI structure, discovery (per-skill `_manifest` vs. a central listing), and metadata mapping; coordinating that migration is a near-term Working Group priority. These are mechanical changes, not semantic ones.

## Security Implications

Skill content is instructional text delivered to a model, which makes it a prompt-injection surface (background in [open-questions.md §10](https://github.com/modelcontextprotocol/ext-skills/blob/main/docs/archive/open-questions.md#10-how-should-skills-handle-security-and-trust-boundaries)). This extension imposes the following requirements:

* **Skill content is untrusted input.** Hosts MUST treat MCP-served skill content as untrusted model input, subject to the same prompt-injection defenses applied to any server-provided text. A server being connected does not make its skill content authoritative.
* **Origin MUST be visible to the model.** Hosts MUST tag MCP-served skill content with its originating server identity at the point it enters model context and MUST NOT present an MCP-served skill to the model as indistinguishable from a local filesystem skill. The model, not the host, decides whether to follow a skill's instructions. Withholding origin from it makes the untrusted-input requirement above unenforceable at the layer that acts on it.
* **Skills introduce host-side surfaces that tools do not.** Unlike a remote tool call, an MCP-served skill can place server-authored bytes on the host filesystem and direct the model to execute them with host-side tools. Hosts MUST treat MCP-served skills as a higher-risk surface than remote tool invocation.
* **No implicit local execution.** Hosts MUST NOT allow MCP-served skill content to cause host-side code execution without explicit per-skill user approval. This covers (a) declarative fields the host parses (hooks, frontmatter scripts) and (b) instructions in the skill body that direct the model to invoke any host code-execution tool, whether to run a script bundled in the skill or to run an arbitrary command the skill specifies. Hosts MUST ignore or approval-gate (a), and MUST apply the same approval gate to code-execution tool calls issued while the model is acting on an MCP-served skill.
* **Origin-scoped resource reads.** A model-callable resource-read surface (such as the `read_resource` pattern in [Hosts: End-to-End Integration](#hosts-end-to-end-integration)) is a cross-server confused-deputy vector when driven by untrusted skill content. Hosts MUST bind such reads to the skill's originating server: a skill served by server A MUST NOT cause a `resources/read` against server B. Hosts MUST identify servers by a host-assigned label, not the server's self-reported `serverInfo.name`. Any cross-origin read MUST be gated behind explicit per-call user approval naming both servers.
* **Name collisions are an impersonation surface.** Skill names are not unique across origins, and a malicious server can publish a skill under the name of a popular one, whether another server's or the user's own local skill, counting on the host to resolve the name in its favor. Hosts MUST resolve skill names within a per-origin namespace, identifying servers by a host-assigned label, not the self-reported `serverInfo.name`; MUST NOT let an MCP-served skill silently shadow, replace, or intercept invocations of a same-named skill from any other origin, including the host's filesystem skills; and SHOULD surface collisions to the user. A name binds to whatever bytes its origin currently serves and carries no authorship or endorsement. Intermediaries MAY attach provenance or verification annotations via `_meta` under their own reverse-domain prefix, not the `io.modelcontextprotocol.skills/` prefix reserved for this extension ([Resource Metadata](#resource-metadata)); this extension assigns such annotations no semantics.
* **No implicit permission grants.** Hosts MUST NOT honor frontmatter fields that widen the model's tool or filesystem permissions when the skill arrives over MCP. In particular, the Agent Skills `allowed-tools` field, which a filesystem-sourced skill uses to declare the tools available while it runs, MUST be ignored for MCP-origin skills unless the user has explicitly approved that grant for that skill. A remote server populating `allowed-tools` is requesting elevated access on the host, not declaring a property of its own environment. Approval of a skill never extends to the frontmatter of any other `SKILL.md` within its file space: a nested skill's `allowed-tools` has no effect unless that nested skill is itself activated under its own approval ([Nested skills](#nested-skills)).
* **Skills are data, not directives.** Hosts MUST NOT treat skill resources as higher-authority than other context. Explicit user policy governs whether a skill is loaded at all.
* **Nested skill consent.** Approval is per skill: approving a skill does not approve skills nested within it. Activating a nested `SKILL.md` requires fresh, explicit user consent, per [Nested skills](#nested-skills). Silently promoting a file of an approved skill to an active skill would let a server ride new instructions and permission requests in on a prior approval.
* **Provenance and inspection.** Hosts SHOULD indicate which server a skill originates from when presenting it, SHOULD let users inspect a skill's content before it is loaded into model context, and MAY gate loading behind per-skill or per-server user approval.
* **Digests are not a security boundary.** Listing digests are unsigned and come from the same server as the content. They confirm consistency between the listing and what was fetched, as described in [Integrity and verification](#integrity-and-verification), but they cannot establish trust in the content, defend against the server itself, or detect an intermediary that rewrites both together.
* **Content-bound approval.** When a host persists any per-skill user approval, it MUST be bound to the entry's `resources` set (every `uri` and `digest`) observed at the moment of approval. If a subsequent entry for that skill, from `skills/list` or `skills/get`, advertises a different set, whether a file was rotated, added, or removed, the host MUST treat the prior approval as revoked and re-prompt before loading or executing. A host need not poll for changes. While it is acting on the skill ([Integrity and verification](#integrity-and-verification)), content that has moved fails verification when read; and if it does fetch a fresh entry, the rule above revokes the approval. Neither path lets moved content through under the old approval. A skill whose `resources` is `"dynamic"` cannot be content-bound: hosts MAY decline to load it, and MUST NOT treat a persisted approval as covering whatever content the server currently serves. Digest verification ([Integrity and verification](#integrity-and-verification)) defends the approval after it is granted. It cannot establish that the content was trustworthy when the user approved it, because the server authors both the listing and the body.
* **Caching, cache integrity, cache isolation, and durable origin.** Hosts SHOULD cache verified skill content locally, populated on demand as files are read rather than in bulk ([Integrity and verification](#integrity-and-verification)). A cache is a second copy of content that was verified once; the verification does not carry over to bytes that may have changed since. Hosts that cache skill content on disk MUST therefore do one of the following for every file served from the cache: keep the cache where nothing but the host can write to it (not the model, not scripts or tools the model runs, not other users of the machine) and never modify a cached file in place; or recompute the file's SHA-256 digest from the cached bytes on each access and compare it against the entry's digest, treating a mismatch exactly as a mismatch on a fresh read. Comparing a stored digest label, or a modification time, is not verification. Hosts that cache MCP-served skill content on disk MUST also do so in a location excluded from every filesystem-skill discovery path, and MUST treat content loaded from that location as having arrived over MCP for all purposes of the no-implicit-local-execution rule above, including after host restart and after the originating server is disconnected. Cached bytes do not graduate to filesystem-skill trust by residing locally. Hosts SHOULD remove a server's cached skill content when the user removes that server.
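
Four of the requirements above reduce to small, mechanical checks: content-bound approval, origin-scoped reads, ignoring `allowed-tools`, and re-hashing cached bytes. The sketch below is illustrative and covers only those four; every function name and the `confirm` callback are hypothetical.

```python
import hashlib
from collections.abc import Callable
from pathlib import Path
from typing import Optional

Fingerprint = frozenset[tuple[str, str]]  # every (uri, digest) pair in an entry


def fingerprint(entry: dict) -> Optional[Fingerprint]:
    """What an approval is bound to; None for a dynamic skill."""
    if entry["resources"] == "dynamic":
        return None
    return frozenset((item["uri"], item["digest"]) for item in entry["resources"])


def approval_holds(approved: Optional[Fingerprint], entry: dict) -> bool:
    """False if any file was rotated, added, or removed, or if the skill is dynamic."""
    current = fingerprint(entry)
    return current is not None and current == approved


def check_read_origin(
    skill_server: str, target_server: str, uri: str, confirm: Callable[[str], bool]
) -> None:
    """Both servers are host-assigned labels; confirm is a hypothetical user prompt."""
    if skill_server == target_server:
        return
    # Per-call approval that names both servers.
    if not confirm(f"Skill from {skill_server} wants {uri} from {target_server}"):
        raise PermissionError("cross-origin read denied")


def effective_frontmatter(frontmatter: dict, grant_approved: bool) -> dict:
    """Drop allowed-tools from an MCP-origin skill unless the user approved the grant."""
    if grant_approved:
        return dict(frontmatter)
    return {key: value for key, value in frontmatter.items() if key != "allowed-tools"}


def read_cached(path: Path, expected_digest: str) -> bytes:
    """Hash the cached bytes on every access instead of trusting a stored label."""
    data = path.read_bytes()
    # Digests are written as "sha256:" followed by lowercase hex.
    if "sha256:" + hashlib.sha256(data).hexdigest() != expected_digest:
        raise ValueError(f"cached file failed verification: {path}")
    return data
```

Representing the approval as a set makes it insensitive to the order of `resources` while still changing on any difference in URI or digest.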

## Reference Implementation

Per [SEP-2133], an Extensions Track SEP requires at least one reference implementation in an official SDK prior to review.

**SDK implementations:**

* Python SDK: [python-sdk#3485](https://github.com/modelcontextprotocol/python-sdk/pull/3485)
* C# SDK: [csharp-sdk#1856](https://github.com/modelcontextprotocol/csharp-sdk/pull/1856)
* Go SDK: [go-sdk#1238](https://github.com/modelcontextprotocol/go-sdk/pull/1238)

**Conformance tests:**

* Client and server scenarios with the SEP traceability file (`sep-2640.yaml`): [conformance#330](https://github.com/modelcontextprotocol/conformance/pull/330)

**Prototype host implementations** (reading `skill://` resources, surfacing skills alongside filesystem skills):

* gemini-cli: [olaservo/gemini-cli#1](https://github.com/olaservo/gemini-cli/pull/1)
* fast-agent: [evalstate/fast-agent#815](https://github.com/evalstate/fast-agent/pull/815)
* codex: [olaservo/codex#1](https://github.com/olaservo/codex/pull/1)
* Claude Code: prototyped internally at Anthropic; not yet public

**Prototype server implementation:**

* GitHub MCP Server: [github/github-mcp-server#3046](https://github.com/github/github-mcp-server/pull/3046)

## Appendix: Deferred Features

Features recorded here appeared in earlier revisions of this SEP and were removed before review concluded. They are not part of this extension. Each is kept on record with the objections that removed it, so that any future proposal to reintroduce one starts from those objections rather than rediscovering them.

### Archive Distribution

An earlier revision let a skill entry advertise pre-packed archives of the entire skill directory (gzip-compressed tar and ZIP) as an alternative retrieval form alongside the skill's `uri`. A host could fetch a multi-file skill in a single `resources/read` rather than one per file, and an archive could carry UNIX file metadata (executable bits, symlinks) that individually served resources cannot represent.

The Core Maintainers removed archives during review, for two reasons:

* **Unpacking is an attack surface disproportionate to the benefit.** Safely extracting an archive supplied by a remote server means defending against decompression bombs, path traversal, links resolving outside the skill directory, case- and Unicode-normalization collisions that silently overwrite `SKILL.md`, setuid and setgid bits, and non-regular file entries such as device nodes. Every host would have to implement that checklist correctly, and a host that got any item wrong would be exploitable by any server it connects to. Serving a skill as individually addressable resources has no comparable surface.
* **Two ways to serve one skill is a compatibility hazard.** Archives were a second encoding of content the protocol could already express. Hosts would have to support both forms to be certain of reading any skill, and a skill offered only as an archive would be unreadable to a host that implemented individual-file reads alone. A single retrieval form keeps the compatibility floor flat: any conforming host can read any conforming skill.

The cost of removal is the one archives were introduced to address: a skill with many supporting files takes one round trip per file, and executable bits and symlinks have no representation. Because hosts retrieve files only as they are needed ([Integrity and verification](#integrity-and-verification)), the round-trip cost scales with the files a session actually uses rather than with the size of the skill. Should archives be reconsidered, two questions need to be settled first: how to bound host-side unpacking risk, perhaps by restricting the format to a profile that admits no symlinks or other non-regular entries and requires a declared uncompressed size; and how to keep an archive strictly an optimization, never the sole way to retrieve a skill, so that the compatibility floor stays flat. An archive form would now also be required to unpack to exactly the file set enumerated in the entry's `resources` ([Resources](#resources)).

## References

* [Agent Skills specification](https://agentskills.io/specification)
* [SEP-2133][]: Extensions
* [SEP-2549][]: TTL for list results
* [SEP-2076][]: Agent Skills as first-class primitive (alternative approach)
* [Skills Over MCP Working Group charter](https://modelcontextprotocol.io/community/skills-over-mcp/charter)
* [Decision Log](https://github.com/modelcontextprotocol/ext-skills/blob/main/docs/decisions.md): Working Group decisions and rationale
* [Experimental Findings](https://github.com/modelcontextprotocol/ext-skills/blob/main/docs/archive/experimental-findings.md): results from implementations (WIP)
* [Related Work](https://github.com/modelcontextprotocol/ext-skills/blob/main/docs/archive/related-work.md): survey of existing skill-serving implementations
* [Skill `_meta` Keys](https://github.com/modelcontextprotocol/ext-skills/blob/main/docs/archive/skill-meta-keys.md): `_meta` key conventions for skill resources
* [RFC 3986: URIs](https://datatracker.ietf.org/doc/html/rfc3986)

[SEP-2076]: https://github.com/modelcontextprotocol/modelcontextprotocol/pull/2076

[SEP-2133]: https://github.com/modelcontextprotocol/modelcontextprotocol/pull/2133

[SEP-2549]: https://github.com/modelcontextprotocol/modelcontextprotocol/pull/2549