# SEP-2663: Tasks Extension
Source: https://modelcontextprotocol.io/seps/2663-tasks-extension

> [!NOTE]
>
> This SEP has reached Final status and is preserved as a historical record of
> the design as accepted. Changes made to the protocol after finalization are
> not reflected here. Refer to the [current
> specification](/specification/latest) and its changelog for authoritative
> requirements.

| Field | Value |
| - | - |
| **SEP** | 2663 |
| **Title** | Tasks Extension |
| **Status** | Final |
| **Type** | Extensions Track |
| **Created** | 2026-04-27 |
| **Author(s)** | Luca Chang ([@LucaButBoring](https://github.com/LucaButBoring)), Caitie McCaffrey ([@CaitieM20](https://github.com/CaitieM20)); on behalf of the Agents Working Group |
| **Sponsor** | Caitie McCaffrey ([@CaitieM20](https://github.com/CaitieM20)) |
| **PR** | [#2663](https://github.com/modelcontextprotocol/modelcontextprotocol/pull/2663) |

***

## Abstract

This SEP defines an extension that lets a server respond to a `tools/call` request with an asynchronous *task handle* instead of a final result; the client then retrieves the eventual result by polling. The extension introduces three methods (`tasks/get`, `tasks/update`, and `tasks/cancel`), a polymorphic-result discriminator (`resultType: "task"`), and a `Task` shape that carries a task status, in-progress server-to-client requests, and a final result or error. Task creation is server-directed: the client signals support by including the extension in its per-request capabilities, and the server decides for each request whether to materialize a task.

Tasks will become a foundational building block of MCP and are expected to be supported in future protocol versions. The experimental `tasks` feature in the `2025-11-25` specification served as a stopgap until the protocol's extension mechanism was available. Now that [extensions](https://modelcontextprotocol.io/extensions/overview) have been [formalized](./2133-extensions.md), moving tasks to an official extension gives the feature time to incubate and evolve based on additional real-world implementation feedback, without being constrained by the core specification's release cadence. Once the extension has stabilized and achieved broad adoption, it is intended to be promoted into the core protocol.

This proposal *removes* the version of [tasks](https://modelcontextprotocol.io/specification/2025-11-25/basic/utilities/tasks) specified in the `2025-11-25` release from the core protocol and moves it to an extension. It also proposes updates to tasks shaped by implementation feedback since that release and by several changes to the base protocol included in the `2026-06-30` specification:

* [SEP-2260: Require Server requests to be associated with a Client request](./2260-Require-Server-requests-to-be-associated-with-Client-requests.md)
* [SEP-2322: Multi Round-Trip Requests](./2322-MRTR.md)
* [SEP-2243: HTTP Header Standardization for Streamable HTTP Transport](./2243-http-standardization.md)
* [SEP-2567: Sessionless MCP via Explicit State Handles](./2567-sessionless-mcp.md)
* [SEP-2575: Make MCP Stateless](https://github.com/modelcontextprotocol/modelcontextprotocol/pull/2575)

## Motivation

The experimental [tasks](https://modelcontextprotocol.io/specification/2025-11-25/basic/utilities/tasks) feature served as an alternate execution mode for tool calls, elicitation, and sampling, allowing receivers to return a poll handle instead of blocking until a final result was ready. Implementation experience surfaced several challenges:

1. **The handshake is fragile.** Tasks today expose method-level capabilities (`tasks.requests.tools.call` declares that `tools/call` **MAY** be task-augmented) alongside a tool-level `execution.taskSupport` field that declares whether a particular tool will accept the augmentation. Clients express their own support for tasks by passing a `task` parameter on their requests, but **MUST NOT** include it if the method or tool does not support tasks. A client that wants to opt into tasks must therefore prime its state with a `tools/list` call before issuing any task-augmented request, and it cannot simply attach a `task` parameter to every request to treat all tools uniformly. This is confusing, implicit, and easy to get wrong.

2. **`tasks/result` is a blocking trap.** In the current flow, a client that observes `input_required` is required to call `tasks/result` prematurely so that the server has an SSE stream on which to side-channel elicitation or sampling requests. `tasks/result` then blocks until the entire operation completes. This forces long-lived persistent connections that many clients and servers do not want to implement, and it conflicts with [SEP-2260](./2260-Require-Server-requests-to-be-associated-with-Client-requests.md), which disallows unsolicited server-to-client requests outright. Under SEP-2260, the SSE semantics that justified the blocking behavior no longer apply.

3. **`tasks/list` scoping cannot be defined.** To prevent clients from cancelling or retrieving results for tasks they should not have access to, all tasks should be bound to an "authorization context," the implementation of which is left to individual servers according to their existing bespoke permission models. In many cases this binding is not possible, and the task ID becomes the only line of defense against cross-client access. In that scenario, it is unsafe for a server to support `tasks/list` at all. Tasks could previously be bound to a session instead, but [SEP-2567](https://github.com/modelcontextprotocol/modelcontextprotocol/pull/2567) removes sessions from the protocol. There is no other natural scope a server can define unilaterally: task IDs can be unguessable handles that a server recognizes one at a time, but servers cannot reliably correlate two unrelated handles to the same caller without additional state.

Beyond implementation challenges, tasks face another structural issue: **Client-hosted tasks are no longer expressible.** [SEP-1686](./1686-tasks.md) permitted clients to host tasks for elicitation and sampling, in part to avoid coupling tasks to tool calls. [SEP-2260](./2260-Require-Server-requests-to-be-associated-with-Client-requests.md) makes any unsolicited server-to-client request invalid; every server-to-client polling request under client-hosted tasks would be unsolicited by definition.

This proposal addresses these issues by redesigning parts of the feature and moving tasks to an official extension, which gives the feature more time to incubate and evolve independently of the core specification and promotes adoption. The redesign consolidates the polling lifecycle into `tasks/get` and a new `tasks/update`, removing the blocking `tasks/result` method. It allows servers to return tasks unsolicited (in response to ordinary, non-`task`-flagged requests), which eliminates the per-request opt-in and the `tools/list` warmup and leaves the extension capability as the single handshake point. Finally, it removes client-hosted elicitation and sampling tasks in compliance with [SEP-2260](./2260-Require-Server-requests-to-be-associated-with-Client-requests.md).

## Specification

The MCP Tasks extension allows certain requests to be augmented with **tasks**. Tasks are durable state machines that carry information about the underlying execution state of the request they augment, and are intended for client polling and deferred result retrieval. Each task is uniquely identifiable by a server-generated **task ID**.

Tasks are useful for representing expensive computations and batch processing requests, and map naturally onto external job APIs.

### Extension Identifier

This extension is identified as `io.modelcontextprotocol/tasks`.

### Capability Negotiation

The client and server declare support for the tasks extension in their respective capabilities objects (using the updated form from [SEP-2575: Make MCP Stateless](https://github.com/modelcontextprotocol/modelcontextprotocol/pull/2575)):

```jsonc theme={null}
// Client to server, in per-request capabilities
{
  // Other request parameters...
  "params": {
    "_meta": {
      "io.modelcontextprotocol/clientCapabilities": {
        "extensions": {
          "io.modelcontextprotocol/tasks": {},
        },
      },
    },
  },
}
```

```jsonc theme={null}
// Server to client, in response to server/discover
{
  "result": {
    // Other response parameters...
    "capabilities": {
      "extensions": {
        "io.modelcontextprotocol/tasks": {},
      },
    },
  },
}
```

No extension-specific settings are currently defined; an empty object indicates support.
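
Because the capability travels with each request, a client can attach it in one place. The following is a minimal, non-normative sketch; the helper name `withTasksCapability` and the loose `JsonObject` type are hypothetical and not part of any SDK.

```typescript
const TASKS_EXTENSION = "io.modelcontextprotocol/tasks";
const CLIENT_CAPABILITIES_KEY = "io.modelcontextprotocol/clientCapabilities";

// Hypothetical loose type standing in for JSON-RPC params.
type JsonObject = { [key: string]: unknown };

// Hypothetical helper: returns a copy of `params` that declares the tasks
// extension while preserving existing metadata, capabilities, and extensions.
function withTasksCapability(params: JsonObject): JsonObject {
  const meta = (params._meta ?? {}) as JsonObject;
  const capabilities = (meta[CLIENT_CAPABILITIES_KEY] ?? {}) as JsonObject;
  const extensions = (capabilities.extensions ?? {}) as JsonObject;
  return {
    ...params,
    _meta: {
      ...meta,
      [CLIENT_CAPABILITIES_KEY]: {
        ...capabilities,
        // An empty object indicates support.
        extensions: { ...extensions, [TASKS_EXTENSION]: {} },
      },
    },
  };
}

const callParams = withTasksCapability({
  name: "get_weather",
  arguments: { city: "New York" },
});
```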

A server that has negotiated this extension **MAY** return `CreateTaskResult` in lieu of a standard result (e.g. `CallToolResult`) in response to any supported request, at its own discretion and on a per-request basis. The server is the sole decider; clients do not signal task preference on the request itself. Declaring the extension capability does not mean that the client requires a `CreateTaskResult` in response to that request.

A server **MUST NOT** return `CreateTaskResult` to a client that did not include the extension capability on its request, regardless of prior declarations. A client that has negotiated this extension **MUST** be prepared to handle either `CallToolResult` or `CreateTaskResult` in response to any supported request it issues. A client that receives `CreateTaskResult` in response to an unsupported request type **MUST** interpret this as an invalid response to the request.

If a client does not declare this extension capability and the server cannot service its request without returning `CreateTaskResult`, the server **MUST** return an error with the code `-32021` (Missing Required Client Capability), indicating the required extension in the error response:

```jsonc theme={null}
{
  "jsonrpc": "2.0",
  "id": 1,
  "error": {
    // MISSING_REQUIRED_CLIENT_CAPABILITY
    "code": -32021,
    // Message provided for example purposes only. The content of this example message is non-normative.
    "message": "Missing required client capability",
    "data": {
      "requiredCapabilities": {
        "extensions": {
          "io.modelcontextprotocol/tasks": {}
        }
      }
    }
  }
}
```
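
The server-side negotiation rules can be sketched as a single per-request decision. This is a non-normative illustration; `ToolMode`, `Decision`, and the function names are hypothetical, and the three modes are an assumed server-internal policy rather than anything the protocol defines.

```typescript
const TASKS_EXTENSION = "io.modelcontextprotocol/tasks";

interface RequestParams {
  _meta?: {
    "io.modelcontextprotocol/clientCapabilities"?: {
      extensions?: Record<string, unknown>;
    };
  };
}

// Hypothetical server-internal policy for a tool; never sent on the wire.
type ToolMode = "sync-only" | "prefers-task" | "requires-task";

type Decision =
  | { kind: "standard" }
  | { kind: "task" }
  | { kind: "error"; error: { code: number; message: string; data: unknown } };

// Only the current request's capabilities count; prior declarations are ignored.
function clientSupportsTasks(params: RequestParams): boolean {
  const extensions =
    params._meta?.["io.modelcontextprotocol/clientCapabilities"]?.extensions;
  return extensions !== undefined && TASKS_EXTENSION in extensions;
}

function decideResponse(params: RequestParams, mode: ToolMode): Decision {
  if (mode === "sync-only") return { kind: "standard" };
  if (clientSupportsTasks(params)) return { kind: "task" };
  // The client did not declare the extension: fall back when possible.
  if (mode === "prefers-task") return { kind: "standard" };
  return {
    kind: "error",
    error: {
      code: -32021,
      message: "Missing required client capability",
      data: { requiredCapabilities: { extensions: { [TASKS_EXTENSION]: {} } } },
    },
  };
}
```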

### Supported Methods

The following methods currently support task-augmented execution:

* `tools/call`

Future revisions of this specification may support tasks over other request types; implementations **SHOULD** be designed to accommodate them.
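
One way to stay extensible is to keep the supported methods in a single set and validate responses against it. The sketch below is non-normative; `TASK_CAPABLE_METHODS` and `isValidResultFor` are hypothetical names, and a `CreateTaskResult` is recognized by `resultType: "task"`.

```typescript
// Hypothetical registry: add entries here if later revisions support more methods.
const TASK_CAPABLE_METHODS: ReadonlySet<string> = new Set(["tools/call"]);

// Returns false only for a CreateTaskResult sent in response to a method that
// does not support task-augmented execution. Other validation is out of scope.
function isValidResultFor(
  method: string,
  result: { resultType?: string },
): boolean {
  return result.resultType !== "task" || TASK_CAPABLE_METHODS.has(method);
}
```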

### Polymorphic Results

A request that is eligible for task augmentation may return one of two distinct result shapes: the request's standard result or a `CreateTaskResult`. The discriminator is the `resultType` field on the result object, introduced by [SEP-2322](./2322-MRTR.md):

```typescript theme={null}
// "task" is introduced by this extension.
type ResultType = "complete" | "input_required" | "task" | string;
```

Servers **MUST** set `resultType` to `"task"` when returning a `CreateTaskResult` so that clients can distinguish it from a standard result. Servers **MUST NOT** set `resultType` to `"task"` on result types other than `CreateTaskResult`.

Client implementors are advised that existing code returning a fixed shape (e.g., a `tools/call` method returning `CallToolResult`) need not change its public contract: it can drive the polling flow internally and surface only the final, completed result. New implementation surfaces **MAY** expose the task lifecycle directly for applications able to use it.
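
A minimal sketch of such a wrapper follows. The `Send` transport function, the `callTool` name, and the 1000 ms fallback interval are assumptions for illustration, and the caller is assumed to have already declared the extension capability in `params`.

```typescript
type JsonObject = { [key: string]: unknown };

// Hypothetical transport: sends a JSON-RPC request and resolves with `result`.
type Send = (method: string, params: JsonObject) => Promise<JsonObject>;

const sleep = (ms: number): Promise<void> =>
  new Promise((resolve) => setTimeout(resolve, ms));

async function callTool(send: Send, params: JsonObject): Promise<JsonObject> {
  let current = await send("tools/call", params);

  // Anything other than a CreateTaskResult is passed through unchanged.
  if (current.resultType !== "task") return current;

  const taskId = current.taskId as string;
  for (;;) {
    // Assumed 1000 ms fallback when the server suggests no interval.
    await sleep((current.pollIntervalMs as number | undefined) ?? 1000);
    current = await send("tasks/get", { taskId });
    switch (current.status) {
      case "completed":
        return current.result as JsonObject;
      case "failed":
        throw new Error(`Task failed: ${JSON.stringify(current.error)}`);
      case "cancelled":
        throw new Error(`Task ${taskId} was cancelled`);
      case "input_required":
        // A real client would answer via tasks/update; omitted in this sketch.
        throw new Error("input_required is not handled in this sketch");
    }
  }
}
```

Callers receive the same result shape whether or not the server chose to create a task.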

### Tasks

A `Task` carries operational metadata about ongoing work.

```typescript theme={null}
interface Task {
  /** Stable identifier for this task. */
  taskId: string;

  /** Current task status. */
  status: "working" | "input_required" | "completed" | "cancelled" | "failed";

  /**
   * Optional message describing the current task state.
   * This can provide context for any status, for example (non-normative):
   * - Progress descriptions for "working"
   * - Work blocked on "input_required"
   * - Reasons for "cancelled" status
   * - Summaries for "completed" status
   * - Additional information for "failed" status (e.g., error details, what went wrong)
   *
   * This MAY be exposed to the end-user or model.
   */
  statusMessage?: string;

  /** ISO 8601 timestamp when the task was created. */
  createdAt: string;

  /** ISO 8601 timestamp when the task was last updated. */
  lastUpdatedAt: string;

  /**
   * Time-to-live duration from creation in integer milliseconds, null for unlimited.
   * The server may discard the task after the TTL elapses. This value MAY change
   * over the lifetime of a task.
   */
  ttlMs: number | null;

  /**
   * Suggested polling interval in integer milliseconds. Clients SHOULD honor
   * this value to avoid overwhelming the server. This value MAY change over
   * the lifetime of a task.
   */
  pollIntervalMs?: number;
}
```

#### Task Status

Tasks can be in one of the following states:

* `working`: The request is currently being processed.
* `input_required`: The server needs input from the client before the task can proceed. The `tasks/get` response will include outstanding requests in the `inputRequests` field. The client **MUST** inspect this field and **SHOULD** provide responses via the `inputResponses` field in subsequent `tasks/update` requests.
* `completed`: The request completed successfully and results are available in the `result` field. This includes tool calls that returned results with `isError: true`.
* `failed`: The request failed due to a JSON-RPC error during execution. The task will include the `error` field with the JSON-RPC error details. This status **MUST NOT** be used for non-JSON-RPC errors.
* `cancelled`: The request was cancelled before completion.
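
The boundary between `completed` and `failed` is easy to get wrong, so the non-normative sketch below makes it explicit. The `Outcome` type and both function names are hypothetical, and treating `completed`, `failed`, and `cancelled` as the terminal statuses is this sketch's reading of the list above.

```typescript
type TaskStatus =
  | "working"
  | "input_required"
  | "completed"
  | "cancelled"
  | "failed";

// Hypothetical server-internal representation of how execution ended.
type Outcome =
  | { kind: "result"; result: { content: unknown[]; isError?: boolean } }
  | { kind: "jsonrpc_error"; error: { code: number; message: string } };

// A tool result is "completed" even when `isError` is true.
// Only a JSON-RPC error maps to "failed".
function statusForOutcome(outcome: Outcome): TaskStatus {
  return outcome.kind === "result" ? "completed" : "failed";
}

// Assumption: these three statuses are the terminal ones.
function isTerminal(taskStatus: TaskStatus): boolean {
  return (
    taskStatus === "completed" ||
    taskStatus === "failed" ||
    taskStatus === "cancelled"
  );
}
```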

Derived shapes of `Task` inline status-specific payload fields and are used by `tasks/get` responses and `notifications/tasks` notifications:

```ts theme={null}
/**
 * A task that is in a normal working state.
 * Used by tasks/get and notifications/tasks.
 */
export interface WorkingTask extends Task {
  status: "working";
}

/**
 * A task that is waiting for input from the client.
 * Used by tasks/get and notifications/tasks.
 */
export interface InputRequiredTask extends Task {
  status: "input_required";
  /**
   * Server-to-client requests that need to be fulfilled during task execution.
   * Keys are arbitrary identifiers for matching requests to responses.
   */
  inputRequests: InputRequests;
}

/**
 * A task that has completed successfully.
 * Used by tasks/get and notifications/tasks.
 */
export interface CompletedTask extends Task {
  status: "completed";
  /**
   * The final result of the task.
   * The structure matches the result type of the original request.
   * For example, a CallToolRequest task would return the CallToolResult structure.
   */
  result: JSONObject;
}

/**
 * A task that has failed due to a JSON-RPC error.
 * Used by tasks/get and notifications/tasks.
 */
export interface FailedTask extends Task {
  status: "failed";
  /**
   * The JSON-RPC error that caused the task to fail.
   */
  error: JSONObject;
}

/**
 * A task that has been cancelled.
 * Used by tasks/get and notifications/tasks.
 */
export interface CancelledTask extends Task {
  status: "cancelled";
}

/**
 * A union type representing a task with optional inlined result/error/inputRequests fields.
 * This type is used by tasks/get and notifications/tasks to provide complete task state
 * including terminal results or pending input requests.
 */
export type DetailedTask =
  WorkingTask | InputRequiredTask | CompletedTask | FailedTask | CancelledTask;
```
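
Because `status` discriminates the union, a client can switch on it and access only the payload that belongs to each variant. The sketch below uses a hypothetical, trimmed-down `TaskView` type in place of `DetailedTask` so that it stands alone; `describeTask` is likewise illustrative.

```typescript
// Hypothetical reduced form of DetailedTask (common Task fields omitted).
type TaskView =
  | { status: "working"; statusMessage?: string }
  | { status: "input_required"; inputRequests: Record<string, unknown> }
  | { status: "completed"; result: Record<string, unknown> }
  | { status: "failed"; error: { message?: string } }
  | { status: "cancelled" };

function describeTask(task: TaskView): string {
  switch (task.status) {
    case "working":
      return task.statusMessage ?? "working";
    case "input_required":
      return `waiting on: ${Object.keys(task.inputRequests).join(", ")}`;
    case "completed":
      return `result: ${JSON.stringify(task.result)}`;
    case "failed":
      return `error: ${task.error.message ?? "unknown"}`;
    case "cancelled":
      return "cancelled";
    default: {
      // Compile-time check that every variant is handled.
      const unreachable: never = task;
      return unreachable;
    }
  }
}
```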

### Task Creation

A server returns `CreateTaskResult` in lieu of the standard result shape to indicate that the request will be processed asynchronously.

```typescript theme={null}
// resultType: "task"
type CreateTaskResult = Result & Task;
```

**Example Request (CallToolRequest):**

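```json theme={null}
{
  "jsonrpc": "2.0",
  "id": 1,
  "method": "tools/call",
  "params": {
    "name": "get_weather",
    "arguments": {
      "city": "New York"
    },
    "_meta": {
      "io.modelcontextprotocol/clientCapabilities": {
        "extensions": {
          "io.modelcontextprotocol/tasks": {}
        }
      }
    }
  }
}
```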

**Example Response (CreateTaskResult):**

```json theme={null}
{
  "jsonrpc": "2.0",
  "id": 1,
  "result": {
    "resultType": "task",
    "taskId": "786512e2-9e0d-44bd-8f29-789f320fe840",
    "status": "working",
    "statusMessage": "The operation is now in progress.",
    "createdAt": "2025-11-25T10:30:00Z",
    "lastUpdatedAt": "2025-11-25T10:40:00Z",
    "ttlMs": 60000,
    "pollIntervalMs": 5000
  }
}
```

The embedded `task` is the seed state for the task, typically (though not necessarily) with `status: "working"`. The client uses `task.taskId` for all subsequent `tasks/get`, `tasks/update`, and `tasks/cancel` calls.

A server **MUST NOT** return `CreateTaskResult` until the task is durably created, that is, until a `tasks/get` for the returned `taskId` would resolve. In eventually consistent environments, the server **MUST** wait for consistency before responding. This requirement eliminates the need for clients to speculatively poll for task creation.
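
One possible approach is to write the task and then read it back before responding. This is a sketch under stated assumptions: `TaskStore`, `createTaskDurably`, the retry limits, and the one-hour TTL are hypothetical, and `store.get` is assumed to use the same read path that serves `tasks/get`.

```typescript
interface StoredTask {
  taskId: string;
  status: "working";
  createdAt: string;
  lastUpdatedAt: string;
  ttlMs: number | null;
}

// Hypothetical storage layer whose reads may lag behind its writes.
interface TaskStore {
  put(task: StoredTask): Promise<void>;
  get(taskId: string): Promise<StoredTask | undefined>;
}

async function createTaskDurably(store: TaskStore, taskId: string) {
  const now = new Date().toISOString();
  const task: StoredTask = {
    taskId,
    status: "working",
    createdAt: now,
    lastUpdatedAt: now,
    ttlMs: 3600000, // Assumed one-hour TTL.
  };
  await store.put(task);

  // Respond only once the task is readable (assumed limit: 50 tries, 20 ms apart).
  for (let attempt = 0; attempt < 50; attempt++) {
    if ((await store.get(taskId)) !== undefined) {
      return { resultType: "task" as const, ...task };
    }
    await new Promise<void>((resolve) => setTimeout(resolve, 20));
  }
  throw new Error(`Task ${taskId} did not become readable`);
}
```

With replicated stores, one successful read may not cover every replica, so a store-level consistency guarantee may be needed instead.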

Server implementations that use multi round-trip requests (MRTR) in conjunction with task creation (for example, a tool that requires elicitation via `InputRequiredResult` before creating a task) **SHOULD** resolve all MRTR exchanges *synchronously* before responding with a `CreateTaskResult`.

### Task Polling

Clients poll for task completion by sending `tasks/get` requests.

Clients **SHOULD** respect the `pollIntervalMs` provided in responses when determining polling frequency. The `pollIntervalMs` **MAY** change over the lifetime of a task. Servers **MAY** rate-limit clients polling more frequently than the recorded `pollIntervalMs`.

Clients **SHOULD** continue polling until the task reaches a terminal status or until invoking `tasks/cancel`. Clients **SHOULD** persist task IDs to durable storage so that polling can resume after a crash or restart.
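
These recommendations can be combined into a resumable polling loop. The sketch is non-normative: `PendingTaskStore`, `PollDeps`, the function names, and the 5000 ms default are assumptions, and handling of `input_required` and `tasks/cancel` is left out.

```typescript
interface TaskSnapshot {
  taskId: string;
  status: string;
  pollIntervalMs?: number;
}

// Hypothetical durable storage for task IDs that are still in flight.
interface PendingTaskStore {
  add(taskId: string): Promise<void>;
  remove(taskId: string): Promise<void>;
  list(): Promise<string[]>;
}

// Hypothetical dependencies: `getTask` issues a tasks/get request.
interface PollDeps {
  getTask(taskId: string): Promise<TaskSnapshot>;
  sleep(ms: number): Promise<void>;
  pending: PendingTaskStore;
}

const TERMINAL = new Set(["completed", "failed", "cancelled"]);
const DEFAULT_POLL_MS = 5000; // Assumed fallback interval.

async function pollUntilTerminal(taskId: string, deps: PollDeps) {
  // Persist first so a crash during polling does not lose the handle.
  await deps.pending.add(taskId);
  for (;;) {
    const task = await deps.getTask(taskId);
    if (TERMINAL.has(task.status)) {
      await deps.pending.remove(taskId);
      return task;
    }
    // Re-read the interval on every poll because it may change.
    await deps.sleep(task.pollIntervalMs ?? DEFAULT_POLL_MS);
  }
}

// Called on startup to resume every task recorded before a restart.
async function resumePending(deps: PollDeps): Promise<TaskSnapshot[]> {
  const ids = await deps.pending.list();
  return Promise.all(ids.map((id) => pollUntilTerminal(id, deps)));
}
```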

#### Request

```typescript theme={null}
interface GetTaskRequest extends JSONRPCRequest {
  method: "tasks/get";
  params: {
    /** Identifier of the task to query. */
    taskId: string;
  };
}
```

#### Response

Upon receiving a `tasks/get` request, the server **MUST** check the status of the task and respond accordingly:

1. If the status is `working`, the server **MUST** return a `Task` object with status `working`.
2. If the status is `input_required`, the server **MUST** return a `Task` object with status `input_required` and an `inputRequests` field as defined in [Multi Round-Trip Requests](./2322-MRTR.md). The `inputRequests` field **MUST** contain all outstanding requests from the server to the client that need to be fulfilled before the task can proceed.
3. If the status is `completed`, the server **MUST** return a `Task` object with status `completed` and a `result` field containing the final result of the task.
4. If the status is `cancelled`, the server **MUST** return a `Task` object with status `cancelled`.
5. If the status is `failed`, the server **MUST** return a `Task` object with status `failed` and an `error` field containing the error that occurred during execution.

```typescript theme={null}
type GetTaskResult = Result & DetailedTask;
```

The response carries the `DetailedTask` variant that matches the task's current status (see [Task Status](#task-status)). The `resultType` field **MUST** be set to `"complete"` on this object, as it is the standard result shape for the `tasks/get` request.
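
The five cases can be sketched as a projection from a stored record to the wire result. `TaskRecord` and `toGetTaskResult` are hypothetical names for server-internal state, and the optional `statusMessage` and `pollIntervalMs` fields are omitted for brevity.

```typescript
// Hypothetical server-internal record for one task.
interface TaskRecord {
  taskId: string;
  status: "working" | "input_required" | "completed" | "cancelled" | "failed";
  createdAt: string;
  lastUpdatedAt: string;
  ttlMs: number | null;
  outstanding: Record<string, unknown>; // Unanswered input requests, by key.
  result?: Record<string, unknown>;
  error?: Record<string, unknown>;
}

function toGetTaskResult(record: TaskRecord): Record<string, unknown> {
  const base = {
    // Always "complete", regardless of the task's own status.
    resultType: "complete",
    taskId: record.taskId,
    status: record.status,
    createdAt: record.createdAt,
    lastUpdatedAt: record.lastUpdatedAt,
    ttlMs: record.ttlMs,
  };
  switch (record.status) {
    case "input_required":
      return { ...base, inputRequests: record.outstanding };
    case "completed":
      return { ...base, result: record.result };
    case "failed":
      return { ...base, error: record.error };
    default:
      // "working" and "cancelled" carry no extra payload.
      return base;
  }
}
```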

If the task has a non-null `ttlMs`, clients **MAY** treat the TTL as a backstop: if the task's observable status has not reflected an expected update by the time `createdAt` plus `ttlMs` has passed, the client **MAY** consider the task no longer usable. Conversely, servers **MAY** mark a task as `failed` at any point after the TTL elapses and subsequently delete it at any time. The value of `ttlMs` **MAY** change over the lifetime of a task.
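
The deadline is measured from `createdAt`, not from `lastUpdatedAt`. A minimal sketch, assuming a hypothetical `isPastTtl` helper and reasonably synchronized client and server clocks:

```typescript
// Hypothetical helper. Pass the most recent snapshot, since ttlMs may change.
function isPastTtl(
  task: { createdAt: string; ttlMs: number | null },
  nowMs: number,
): boolean {
  if (task.ttlMs === null) return false; // null means unlimited.
  return nowMs > Date.parse(task.createdAt) + task.ttlMs;
}

// Created at 10:30:00Z with a 60000 ms TTL, so the deadline is 10:31:00Z.
const ttlExample = { createdAt: "2025-11-25T10:30:00Z", ttlMs: 60000 };
const expired = isPastTtl(ttlExample, Date.parse("2025-11-25T10:32:00Z")); // true
```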

### Task Update Requests

When a task requires input from the client (indicated by the `input_required` status), the server includes outstanding requests in the `inputRequests` field of the `tasks/get` response (see [Multi Round-Trip Requests](./2322-MRTR.md)). The client provides responses via the `inputResponses` field in one or more subsequent `tasks/update` requests.

When a client observes a `tasks/get` response (or `notifications/tasks` notification) with `status: "input_required"`, the client **SHOULD** fulfill the outstanding requests in `inputRequests` by sending one or more `tasks/update` requests with corresponding `inputResponses`. After sending a `tasks/update`, the client **SHOULD** continue observing the task's status via polling (`tasks/get`) or notifications (`notifications/tasks`) until it reaches a terminal state.

Clients **MUST** treat each entry in `inputRequests` as they would the equivalent standalone server-to-client request. For example, an elicitation request surfaced via `inputRequests` is subject to the same trust model and user-facing behavior as a direct `elicitation/create` request. Clients **SHOULD** deduplicate `inputRequests` keys across consecutive polls to avoid presenting the same request to the user or model more than once.
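
Deduplication can be as simple as remembering which keys have been surfaced. The `InputRequestTracker` class below is a hypothetical sketch and assumes one instance per task, since keys are scoped to a single task.

```typescript
// Hypothetical per-task tracker of inputRequests keys already surfaced.
class InputRequestTracker {
  private readonly seen = new Set<string>();

  // Returns the entries not seen in earlier polls and marks them as seen.
  takeNew<T>(inputRequests: Record<string, T>): Array<[string, T]> {
    const fresh = Object.entries(inputRequests).filter(
      ([key]) => !this.seen.has(key),
    );
    for (const [key] of fresh) this.seen.add(key);
    return fresh;
  }
}

const tracker = new InputRequestTracker();
const snapshot = { name: { method: "elicitation/create" } };
const firstPoll = tracker.takeNew(snapshot); // one entry, keyed "name"
const secondPoll = tracker.takeNew(snapshot); // empty: already presented
```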

Each request key in `inputRequests` **MUST** be unique over the lifetime of a single task. A server **MUST NOT** reuse a key for a subsequent server-to-client request after a response for that key has been delivered, and **MUST NOT** use the same key to refer to two distinct requests over a task's lifetime. This guarantees that `inputResponses` keyed by the same identifier always refer to the request the client expects, eliminates ambiguity for clients deduplicating across polls, and lets servers ignore `inputResponses` for unknown or already-satisfied requests.
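
One way a server could satisfy the uniqueness rule is a monotonic counter stored with the task. This is an illustrative choice rather than a requirement; `TaskInputState`, `issueInputRequest`, and the `req-` prefix are hypothetical.

```typescript
// Hypothetical per-task state; persist it with the task so restarts keep the counter.
interface TaskInputState {
  nextKeyIndex: number;
  outstanding: Record<string, unknown>;
}

// The counter only increases, so a key is never reissued, even after its
// request has been answered and removed from `outstanding`.
function issueInputRequest(state: TaskInputState, request: unknown): string {
  const key = `req-${state.nextKeyIndex}`;
  state.nextKeyIndex += 1;
  state.outstanding[key] = request;
  return key;
}
```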

#### Request

```typescript theme={null}
interface UpdateTaskRequest extends JSONRPCRequest {
  method: "tasks/update";
  params: {
    /** Identifier of the task to update. */
    taskId: string;

    /**
     * Responses to outstanding inputRequests previously surfaced by the
     * server. Shape per MRTR. Each key MUST correspond to a currently-
     * outstanding inputRequest key.
     */
    inputResponses: InputResponses;
  };
}
```

#### Response

```typescript theme={null}
type UpdateTaskResult = Result; // empty acknowledgement
```

On success, the server **MUST** acknowledge the request with an empty result. The acknowledgement is *eventually consistent*: the server **MAY** accept the responses and return the ack before the task's observable status (via `tasks/get` or `notifications/tasks`) reflects them. Servers **SHOULD** return a JSON-RPC error if the `taskId` does not correspond to a known task. Clients **SHOULD** track `inputRequests` keys to avoid responding to requests more than once.

A server **SHOULD** ignore any `inputResponses` entry mapped to a key that is not currently outstanding for the task, including keys that were never issued, keys that have already been answered, and keys whose corresponding request has been superseded. A server **MAY** accept a partial set of responses (a strict subset of currently outstanding keys).

The `resultType` field **MUST** be set to `"complete"` on `UpdateTaskResult` as it is the standard result shape for the `tasks/update` request.
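
A handler following these rules might look like the sketch below. `TaskState` and `handleTaskUpdate` are hypothetical, the thrown `Error` stands in for a JSON-RPC error response, and returning to `working` once no keys remain outstanding is an assumption of this sketch.

```typescript
// Hypothetical server-internal state for a non-terminal task.
interface TaskState {
  status: "working" | "input_required";
  outstanding: Set<string>;
  accepted: Map<string, unknown>;
}

function handleTaskUpdate(
  tasks: Map<string, TaskState>,
  params: { taskId: string; inputResponses: Record<string, unknown> },
): { resultType: "complete" } {
  const task = tasks.get(params.taskId);
  // Stand-in for returning a JSON-RPC error for an unknown taskId.
  if (task === undefined) throw new Error(`Unknown task: ${params.taskId}`);

  for (const [key, response] of Object.entries(params.inputResponses)) {
    // Set.delete returns false for keys that are not outstanding, so unknown,
    // already-answered, and superseded keys are ignored.
    if (task.outstanding.delete(key)) task.accepted.set(key, response);
  }

  // Assumption: resume work only after every outstanding key is answered.
  if (task.status === "input_required" && task.outstanding.size === 0) {
    task.status = "working";
  }
  return { resultType: "complete" };
}
```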

### Task Cancellation

A client sends a `tasks/cancel` request to signal its intent to cancel an in-progress task. The `notifications/cancelled` notification **MUST NOT** be used for task cancellation.

#### Request

```typescript theme={null}
interface CancelTaskRequest extends JSONRPCRequest {
  method: "tasks/cancel";
  params: {
    taskId: string;
  };
}
```

#### Response

```typescript theme={null}
type CancelTaskResult = Result; // empty acknowledgement
```

The server **MUST** acknowledge the request with an empty result. Servers **SHOULD** return a JSON-RPC error if the `taskId` does not correspond to a known task. Cancellation processing is *eventually consistent*: the task's observable status **MAY** remain `working` (or some other non-terminal status) after the ack, and **MAY** ultimately reach a terminal status other than `cancelled` if the work finished before cancellation could take effect.

Cancellation is **cooperative**: The request signals intent, and the server decides whether and when to honor it. A server is not obligated to actually stop the work; it is only obligated to acknowledge the request. Eventual transition to `cancelled` is not guaranteed.

A client **MAY** delete all state associated with the task as soon as it sends a cancellation (e.g., it no longer needs to retain the list of `inputRequests` keys that it has already responded to). The client does not need to poll `tasks/get` again to wait for the task to reach the `cancelled` state.

The `resultType` field **MUST** be set to `"complete"` on `CancelTaskResult` as it is the standard result shape for the `tasks/cancel` request.
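
A common way to implement cooperative cancellation is a flag checked between units of work. The sketch below is one such option, with hypothetical names (`RunningTask`, `handleCancel`, `runSteps`); it also shows why a late cancellation can still end in `completed`.

```typescript
// Hypothetical server-internal state.
interface RunningTask {
  status: "working" | "completed" | "cancelled";
  cancelRequested: boolean;
}

// Records the intent and acknowledges; the observable status is unchanged here.
function handleCancel(task: RunningTask): { resultType: "complete" } {
  task.cancelRequested = true;
  return { resultType: "complete" };
}

// Checks the flag only before each step. A cancellation that arrives during
// the final step is never observed, so the task completes normally.
function runSteps(task: RunningTask, steps: Array<() => void>): void {
  for (const step of steps) {
    if (task.cancelRequested) {
      task.status = "cancelled";
      return;
    }
    step();
  }
  task.status = "completed";
}
```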

### Task Status Notifications

Servers **MAY** push status updates via `notifications/tasks` notifications in addition to servicing client polls:

```typescript theme={null}
export type TaskStatusNotificationParams = NotificationParams & Task;

export interface TaskStatusNotification extends JSONRPCNotification {
  method: "notifications/tasks";
  params: TaskStatusNotificationParams;
}
```

To begin listening for task status notifications, clients send a `subscriptions/listen` request to the server including a list of task IDs the client is interested in (see [SEP-2575](https://github.com/modelcontextprotocol/modelcontextprotocol/pull/2575)):

```typescript theme={null}
export interface SubscriptionsListenRequest extends Request {
  method: "subscriptions/listen";
  params: {
    // Other existing fields...
    notifications: {
      taskIds?: string[];
      // Other existing fields...
    };
  };
}
```

In its acknowledgement notification, the server includes the list of task IDs it has agreed to send task status notifications for, if any:

```typescript theme={null}
export interface SubscriptionsAcknowledgedNotification extends Notification {
  method: "notifications/subscriptions/acknowledged";
  params: {
    notifications: {
      /**
       * Task IDs for which the server has agreed to send notifications/tasks.
       */
      taskIds?: string[];
      // Other existing fields...
    };
  };
}
```
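
Since the server may agree to only some of the requested IDs, a client that relies on notifications still needs to observe the rest by polling. A minimal sketch, with a hypothetical `taskIdsToPoll` helper that takes the acknowledgement's `params`:

```typescript
// Hypothetical helper: requested task IDs that the server did not acknowledge.
function taskIdsToPoll(
  requested: string[],
  ackParams: { notifications: { taskIds?: string[] } },
): string[] {
  // A missing taskIds field is treated as "none accepted".
  const accepted = new Set<string>(ackParams.notifications.taskIds ?? []);
  return requested.filter((taskId) => !accepted.has(taskId));
}
```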

If a client requests task status notifications but does not declare the `io.modelcontextprotocol/tasks` extension capability, the server **MUST** return a JSON-RPC error specifying the missing capabilities:

```jsonc theme={null}
{
  "jsonrpc": "2.0",
  "id": 12,
  "error": {
    // MISSING_REQUIRED_CLIENT_CAPABILITY
    "code": -32021,
    // Message provided for example purposes only. The content of this example message is non-normative.
    "message": "Missing required client capability",
    "data": {
      "requiredCapabilities": {
        "extensions": {
          "io.modelcontextprotocol/tasks": {}
        }
      }
    }
  }
}
```

Each notification carries a complete `DetailedTask` for the current status, identical to what `tasks/get` would have returned at that moment.

**Notification:**

```json theme={null}
{
  "jsonrpc": "2.0",
  "method": "notifications/tasks",
  "params": {
    "taskId": "786512e2-9e0d-44bd-8f29-789f320fe840",
    "status": "completed",
    "createdAt": "2025-11-25T10:30:00Z",
    "lastUpdatedAt": "2025-11-25T10:50:00Z",
    "ttlMs": 60000,
    "pollIntervalMs": 5000,
    "result": {
      "content": [
        {
          "type": "text",
          "text": "Operation completed successfully."
        }
      ],
      "isError": false
    }
  }
}
```

The notification includes the full task object, allowing clients to access the complete task state and final results without polling the `tasks/get` method. Clients **MAY** continue polling `tasks/get` in addition to subscribing to task status notifications, but need not do so.
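
A client that both polls and subscribes may receive snapshots out of order. This specification does not define a merge rule; one plausible approach, sketched with a hypothetical `newerSnapshot` helper, is to compare `lastUpdatedAt` and drop older snapshots.

```typescript
// Hypothetical merge rule: keep the snapshot with the later lastUpdatedAt.
// Assumption: on a tie, the most recently received snapshot wins.
function newerSnapshot<T extends { lastUpdatedAt: string }>(
  current: T | undefined,
  incoming: T,
): T {
  if (current === undefined) return incoming;
  return Date.parse(incoming.lastUpdatedAt) >= Date.parse(current.lastUpdatedAt)
    ? incoming
    : current;
}
```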

`notifications/progress` and `notifications/message` notifications **MUST NOT** be sent on the `subscriptions/listen` stream for a task; this specification does not support them for tasks at all.

### Streamable HTTP: Routing Headers

When `tasks/get`, `tasks/update`, or `tasks/cancel` is sent over the Streamable HTTP transport, the client **MUST** set the `Mcp-Name` header (defined by [SEP-2243](./2243-http-standardization.md)) to the value of `params.taskId`. This allows transport intermediaries and load balancers to route subsequent requests for the same task to the server instance holding its state, which is typically required for correctness. The `Mcp-Method` header is set to the JSON-RPC method name per [SEP-2243](./2243-http-standardization.md).
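
A minimal sketch of deriving both routing headers from the request body, assuming a hypothetical `taskRoutingHeaders` helper. Other headers the transport requires are omitted.

```typescript
type TaskMethod = "tasks/get" | "tasks/update" | "tasks/cancel";

// Hypothetical helper: builds only the two routing headers described above.
function taskRoutingHeaders(request: {
  method: TaskMethod;
  params: { taskId: string };
}): Record<string, string> {
  return {
    "Mcp-Method": request.method,
    "Mcp-Name": request.params.taskId,
  };
}

const routingHeaders = taskRoutingHeaders({
  method: "tasks/get",
  params: { taskId: "786512e2-9e0d-44bd-8f29-789f320fe840" },
});
```

Deriving the headers from the request object keeps them from drifting out of sync with the body.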

### Example Message Flow

Consider a simple tool, `hello_world`, that uses an elicitation to ask the user for their name. The tool itself takes no arguments.

To invoke this tool, the client makes a `CallToolRequest` as follows:

```jsonc theme={null}
{
  "jsonrpc": "2.0",
  "id": 2,
  "method": "tools/call",
  "params": {
    "name": "hello_world",
    "arguments": {},
    "_meta": {
      // Other metadata...
      "io.modelcontextprotocol/clientCapabilities": {
        "extensions": {
          "io.modelcontextprotocol/tasks": {},
        },
      },
    },
  },
}
```

The server determines (via bespoke logic) that it wants to create a task to represent this work, and it immediately returns a `CreateTaskResult`:

```json theme={null}
{
  "jsonrpc": "2.0",
  "id": 2,
  "result": {
    "resultType": "task",
    "taskId": "786512e2-9e0d-44bd-8f29-789f320fe840",
    "status": "working",
    "createdAt": "2025-11-25T10:30:00Z",
    "lastUpdatedAt": "2025-11-25T10:50:00Z",
    "ttlMs": 3600000,
    "pollIntervalMs": 5000
  }
}
```

Once the client receives the `CreateTaskResult`, it begins polling `tasks/get`:

```json theme={null}
{
  "jsonrpc": "2.0",
  "id": 3,
  "method": "tasks/get",
  "params": {
    "taskId": "786512e2-9e0d-44bd-8f29-789f320fe840"
  }
}
```

On each request while the task is in a `"working"` status, the server returns a regular task response:

```json theme={null}
{
  "jsonrpc": "2.0",
  "id": 3,
  "result": {
    "resultType": "complete",
    "taskId": "786512e2-9e0d-44bd-8f29-789f320fe840",
    "status": "working",
    "createdAt": "2025-11-25T10:30:00Z",
    "lastUpdatedAt": "2025-11-25T10:50:00Z",
    "ttlMs": 3600000,
    "pollIntervalMs": 5000
  }
}
```

Eventually, the server reaches the point at which it needs to send an elicitation to the user. It sets the task status to `"input_required"` to signal this. On the next `tasks/get` request from the client, the server sends the elicitation payload via the `inputRequests` field. Note that while task `inputRequests` share structural similarities with [SEP-2322](./2322-MRTR.md) multi round-trip requests, they are a distinct mechanism: task `inputRequests` are surfaced via `tasks/get` and fulfilled via `tasks/update`, not via retries of the original method. A server that needs client input *before* returning a `CreateTaskResult` (e.g. to decide whether to proceed) uses the multi round-trip request flow on the original request; a server that needs client input *during* task execution uses the `inputRequests`/`inputResponses` mechanism described here.

```json theme={null}
{
  "jsonrpc": "2.0",
  "id": 4,
  "method": "tasks/get",
  "params": {
    "taskId": "786512e2-9e0d-44bd-8f29-789f320fe840"
  }
}
```

```json theme={null}
{
  "id": 4,
  "jsonrpc": "2.0",
  "result": {
    "resultType": "complete",
    "taskId": "786512e2-9e0d-44bd-8f29-789f320fe840",
    "status": "input_required",
    "createdAt": "2025-11-25T10:30:00Z",
    "lastUpdatedAt": "2025-11-25T10:50:00Z",
    "ttlMs": 3600000,
    "pollIntervalMs": 5000,
    "inputRequests": {
      "name": {
        "method": "elicitation/create",
        "params": {
          "mode": "form",
          "message": "Please enter your name.",
          "requestedSchema": {
            "type": "object",
            "properties": {
              "name": { "type": "string" }
            },
            "required": ["name"]
          }
        }
      }
    }
  }
}
```

For thoroughness, consider the case where the client polls `tasks/get` again *before* the user has fulfilled the elicitation request. Because `inputRequests` is effectively a point-in-time snapshot of all outstanding server-to-client requests associated with the task, the server includes the same request again even though the client has already seen it (clients are advised to deduplicate `inputRequests` by key so the user is not prompted twice):

```json theme={null}
{
  "jsonrpc": "2.0",
  "id": 5,
  "method": "tasks/get",
  "params": {
    "taskId": "786512e2-9e0d-44bd-8f29-789f320fe840"
  }
}
```

```json theme={null}
{
  "id": 5,
  "jsonrpc": "2.0",
  "result": {
    "resultType": "complete",
    "taskId": "786512e2-9e0d-44bd-8f29-789f320fe840",
    "status": "input_required",
    "createdAt": "2025-11-25T10:30:00Z",
    "lastUpdatedAt": "2025-11-25T10:50:00Z",
    "ttlMs": 3600000,
    "pollIntervalMs": 5000,
    "inputRequests": {
      "name": {
        "method": "elicitation/create",
        "params": {
          "mode": "form",
          "message": "Please enter your name.",
          "requestedSchema": {
            "type": "object",
            "properties": {
              "name": { "type": "string" }
            },
            "required": ["name"]
          }
        }
      }
    }
  }
}
```
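
One way to deduplicate is to remember which keys have already been shown to the user. A minimal sketch, assuming one tracker per task and relying on `inputRequests` keys being unique for the lifetime of the task; the class and method names are hypothetical.

```python
from typing import Any


class InputRequestTracker:
    """Hypothetical helper: create one instance per task."""

    def __init__(self) -> None:
        self._seen: set[str] = set()

    def new_requests(self, task: dict[str, Any]) -> dict[str, Any]:
        """Return only the inputRequests entries whose keys were not seen before."""
        snapshot = task.get("inputRequests", {})
        fresh = {key: req for key, req in snapshot.items() if key not in self._seen}
        # Record the keys so later snapshots do not prompt the user again.
        self._seen.update(fresh)
        return fresh
```

Given the two `input_required` responses in this exchange, the first call yields the `"name"` request and the second yields an empty mapping.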

The user enters their name, and the client sends a `tasks/update` request carrying the requested information:

```json theme={null}
{
  "jsonrpc": "2.0",
  "id": 6,
  "method": "tasks/update",
  "params": {
    "taskId": "786512e2-9e0d-44bd-8f29-789f320fe840",
    "inputResponses": {
      "name": {
        "action": "accept",
        "content": {
          "input": "Luca"
        }
      }
    }
  }
}
```

The server acknowledges the request:

```json theme={null}
{
  "jsonrpc": "2.0",
  "id": 6,
  "result": {
    "resultType": "complete"
  }
}
```

The server processes the response asynchronously and moves the task back into the `"working"` status, which the client observes on a later poll:

```json theme={null}
{
  "jsonrpc": "2.0",
  "id": 7,
  "method": "tasks/get",
  "params": {
    "taskId": "786512e2-9e0d-44bd-8f29-789f320fe840"
  }
}
```

```json theme={null}
{
  "id": 7,
  "jsonrpc": "2.0",
  "result": {
    "resultType": "complete",
    "taskId": "786512e2-9e0d-44bd-8f29-789f320fe840",
    "status": "working",
    "createdAt": "2025-11-25T10:30:00Z",
    "lastUpdatedAt": "2025-11-25T10:50:00Z",
    "ttlMs": 3600000,
    "pollIntervalMs": 5000
  }
}
```
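
On the server side, the acknowledgement and the status change can be separate steps. The following is a minimal in-memory sketch of that split. The class and the `drain` worker step are hypothetical; responses for keys that are not outstanding are ignored, as a server **SHOULD** do; timestamps and TTL fields are omitted.

```python
from collections import deque
from typing import Any


class PendingInputTask:
    """Hypothetical server-side state for a task waiting on client input."""

    def __init__(self, task_id: str, input_requests: dict[str, Any]) -> None:
        self.task_id = task_id
        self.status = "input_required"
        self.input_requests = dict(input_requests)
        self.answers: dict[str, Any] = {}
        self._inbox: deque[dict[str, Any]] = deque()

    def handle_update(self, params: dict[str, Any]) -> dict[str, Any]:
        # tasks/update: queue the responses and acknowledge without changing status.
        self._inbox.append(params["inputResponses"])
        return {"resultType": "complete"}

    def drain(self) -> None:
        # Hypothetical worker step that runs some time after the acknowledgement.
        while self._inbox:
            for key, response in self._inbox.popleft().items():
                # A server SHOULD ignore responses for keys that are not outstanding.
                if key in self.input_requests:
                    del self.input_requests[key]
                    self.answers[key] = response
        if self.status == "input_required" and not self.input_requests:
            self.status = "working"

    def handle_get(self) -> dict[str, Any]:
        # tasks/get: a snapshot that includes any still-outstanding requests.
        task: dict[str, Any] = {
            "resultType": "complete",
            "taskId": self.task_id,
            "status": self.status,
        }
        if self.input_requests:
            task["inputRequests"] = dict(self.input_requests)
        return task
```

Between `handle_update` and `drain`, a poll still reports `"input_required"`; this is the eventual-consistency window of `tasks/update`.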

Eventually, the server completes the request, so it stores the final `CallToolResult` and moves the task into the `"completed"` status. On the next `tasks/get` request, the server sends the final tool result inlined into the task object:

```json theme={null}
{
  "jsonrpc": "2.0",
  "id": 8,
  "method": "tasks/get",
  "params": {
    "taskId": "786512e2-9e0d-44bd-8f29-789f320fe840"
  }
}
```

```json theme={null}
{
  "jsonrpc": "2.0",
  "id": 8,
  "result": {
    "resultType": "complete",
    "taskId": "786512e2-9e0d-44bd-8f29-789f320fe840",
    "status": "completed",
    "createdAt": "2025-11-25T10:30:00Z",
    "lastUpdatedAt": "2025-11-25T10:50:00Z",
    "ttlMs": 3600000,
    "pollIntervalMs": 5000,
    "result": {
      "content": [
        {
          "type": "text",
          "text": "Hello, Luca!"
        }
      ],
      "isError": false
    }
  }
}
```
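
The whole exchange can be condensed into a single client-side driver. This is a sketch rather than a reference client: `send` is a hypothetical transport returning the JSON-RPC `result`, `ask_user` is a hypothetical callback that turns an input request into a response object, and raising on any other status is a simplification.

```python
import time
from typing import Any, Callable

Json = dict[str, Any]


def run_task(
    send: Callable[[str, Json], Json],  # Hypothetical transport.
    task_id: str,
    ask_user: Callable[[Json], Json],  # Hypothetical UI callback.
    sleep: Callable[[float], None] = time.sleep,
) -> Json:
    """Drive a task to completion and return its inlined result."""
    answered: set[str] = set()
    while True:
        task = send("tasks/get", {"taskId": task_id})
        status = task["status"]
        if status == "completed":
            return task["result"]
        if status == "input_required":
            # Answer only keys that have not been submitted already.
            responses = {
                key: ask_user(req)
                for key, req in task.get("inputRequests", {}).items()
                if key not in answered
            }
            if responses:
                send("tasks/update", {"taskId": task_id, "inputResponses": responses})
                answered.update(responses)
        elif status != "working":
            # Simplification: any other status is surfaced as an exception.
            raise RuntimeError(f"task ended with status {status!r}")
        # Assumption: fall back to 5000 ms if no interval is provided.
        sleep(task.get("pollIntervalMs", 5000) / 1000)
```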

### Error Handling

Tasks use two error-reporting mechanisms:

1. **Protocol Errors**: Standard JSON-RPC errors for protocol-level issues
2. **Task Execution Errors**: Errors in the underlying request execution, reported through task status

#### Protocol Errors

Servers **MUST** return standard JSON-RPC errors for the following protocol error cases:

* Invalid or nonexistent `taskId`: `-32602` (Invalid params)
  * Servers **MUST** return this error for `tasks/get`.
  * Servers **SHOULD** return this error for `tasks/update` and `tasks/cancel`.
* Internal errors: `-32603` (Internal error)
* Missing required client capabilities: `-32021` (Missing Required Client Capability)
  * Servers **MUST** return this error for non-declaring clients requesting task notifications on `subscriptions/listen`.
  * Servers **MUST** return this error for non-declaring clients issuing `tasks/get`, `tasks/update`, or `tasks/cancel` requests.

Servers **SHOULD** provide informative error messages to describe the cause of errors.
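
These cases can be expressed as a pre-dispatch check. A minimal sketch, assuming the capability check runs before the `taskId` lookup (the ordering, the function name, and the message strings are assumptions) and ignoring the allowance for legacy clients described under Backward Compatibility.

```python
from typing import Any, Container, Optional

INVALID_PARAMS = -32602
MISSING_CLIENT_CAPABILITY = -32021


def check_task_request(
    method: str,
    task_id: str,
    known_task_ids: Container[str],
    client_declared_extension: bool,
) -> Optional[dict[str, Any]]:
    """Hypothetical guard: return a JSON-RPC error object, or None to proceed."""
    # Assumption: the capability check comes before the task lookup.
    if not client_declared_extension:
        return {
            "code": MISSING_CLIENT_CAPABILITY,
            "message": f"{method} requires the io.modelcontextprotocol/tasks capability",
            "data": {
                "requiredCapabilities": {
                    "extensions": {"io.modelcontextprotocol/tasks": {}}
                }
            },
        }
    # MUST for tasks/get; SHOULD for tasks/update and tasks/cancel (applied to all here).
    if task_id not in known_task_ids:
        return {"code": INVALID_PARAMS, "message": "Task not found"}
    return None
```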

**Example: Task not found**

```json theme={null}
{
  "jsonrpc": "2.0",
  "id": 70,
  "error": {
    "code": -32602,
    "message": "Failed to retrieve task: Task not found"
  }
}
```

**Example: Task expired**

```json theme={null}
{
  "jsonrpc": "2.0",
  "id": 71,
  "error": {
    "code": -32602,
    "message": "Failed to retrieve task: Task has expired"
  }
}
```

Servers are not required to retain tasks indefinitely. A server that has purged an expired task is compliant if it returns an error stating that the task cannot be found.
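
Both error examples can come from the same lookup path. A minimal sketch, in which `ttlMs` counts from `createdAt` (`null` means unlimited), assuming that the server purges lazily on first access after expiry; the in-memory `store` and the function name are hypothetical.

```python
from datetime import datetime, timedelta
from typing import Any


def get_task(store: dict[str, Any], task_id: str, now: datetime) -> dict[str, Any]:
    """Hypothetical tasks/get lookup; `now` must be timezone-aware."""
    task = store.get(task_id)
    if task is None:
        message = "Failed to retrieve task: Task not found"
        return {"error": {"code": -32602, "message": message}}
    # Replace the trailing "Z" so fromisoformat also works before Python 3.11.
    created = datetime.fromisoformat(task["createdAt"].replace("Z", "+00:00"))
    # ttlMs counts from creation; None (JSON null) means unlimited.
    ttl_ms = task["ttlMs"]
    if ttl_ms is not None and now >= created + timedelta(milliseconds=ttl_ms):
        del store[task_id]  # Lazy purge: later lookups report "not found".
        message = "Failed to retrieve task: Task has expired"
        return {"error": {"code": -32602, "message": message}}
    return {"result": {"resultType": "complete", **task}}
```

In this sketch, a task created at `10:30:00Z` with `ttlMs` of `3600000` expires at `11:30:00Z`. The first lookup after that reports expiry and subsequent ones report "not found", both with code `-32602`.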

#### Task Execution Errors

When the underlying request encounters a JSON-RPC protocol error during execution, the task moves to the `failed` status. The `tasks/get` response **SHOULD** include a `statusMessage` field with diagnostic information about the failure, and **MUST** include the `error` field with the JSON-RPC error.

The `failed` status **MUST NOT** be used to represent non-JSON-RPC errors, such as a tool result that completed with `isError: true`. Errors within the context of a protocol method result **MUST** use the `completed` status with the error details in the `result` field. This maintains a strong separation between protocol-level faults (which use the `failed` status) and other faults.

**Example: Task with JSON-RPC execution error**

```json theme={null}
{
  "jsonrpc": "2.0",
  "id": 4,
  "result": {
    "resultType": "task",
    "taskId": "786512e2-9e0d-44bd-8f29-789f820fe840",
    "status": "failed",
    "createdAt": "2025-11-25T10:30:00Z",
    "lastUpdatedAt": "2025-11-25T10:40:00Z",
    "ttlMs": 3600000,
    "statusMessage": "Tool execution failed: API rate limit exceeded",
    "error": {
      "code": -32603,
      "message": "API rate limit exceeded"
    }
  }
}
```

**Example: Tool call completed with tool error (isError: true)**

For tool calls that complete successfully at the protocol level but return a tool-level error (indicated by `isError: true` in the tool result), the task reaches the `completed` status with the tool result in the `result` field:

```json theme={null}
{
  "jsonrpc": "2.0",
  "id": 5,
  "result": {
    "resultType": "task",
    "taskId": "786512e2-9e0d-44bd-8f29-789f820fe840",
    "status": "completed",
    "createdAt": "2025-11-25T10:30:00Z",
    "lastUpdatedAt": "2025-11-25T10:40:00Z",
    "ttlMs": 3600000,
    "result": {
      "content": [
        {
          "type": "text",
          "text": "Failed to process request: invalid input"
        }
      ],
      "isError": true
    }
  }
}
```

Once the underlying request finishes, the `tasks/get` response carries exactly what that request would have returned:

* If the underlying request resulted in a JSON-RPC error, the task uses `failed` status and the `error` field **MUST** contain that JSON-RPC error.
* If the request completed with a result (even if `isError: true` for tool results), the task uses `completed` status and the `result` field **MUST** contain that result.
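
The two rules above map directly onto a `try`/`except` around the underlying request. A minimal sketch, assuming the server represents JSON-RPC errors with a hypothetical `JsonRpcError` exception; `settle` is likewise an illustrative name.

```python
from typing import Any, Callable


class JsonRpcError(Exception):
    """Hypothetical exception carrying a JSON-RPC error."""

    def __init__(self, code: int, message: str) -> None:
        super().__init__(message)
        self.code = code
        self.message = message


def settle(run: Callable[[], dict[str, Any]]) -> dict[str, Any]:
    """Run the underlying request and return the terminal task fields."""
    try:
        result = run()
    except JsonRpcError as exc:
        # Protocol-level fault: "failed" with the JSON-RPC error attached.
        return {
            "status": "failed",
            "statusMessage": f"Tool execution failed: {exc.message}",
            "error": {"code": exc.code, "message": exc.message},
        }
    # Any returned result, including isError: true, is "completed".
    return {"status": "completed", "result": result}
```

Note that `settle` never inspects `isError`, so tool-level errors cannot end up in the `failed` status.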

### Reservations

* The `tasks/` method prefix and `notifications/tasks/` notification prefix are reserved for this extension.
* The result-discriminator value `"task"` for `resultType` is reserved for this extension.
* The label `io.modelcontextprotocol/tasks` is reserved for this extension.

## Rationale

### Unsolicited Tasks vs. Immediate Results

An [alternative proposal](https://github.com/modelcontextprotocol/modelcontextprotocol/pull/1905) would have handled the immediate-result case separately, with slightly different preconditions: *If* tasks are supported, *and* the client supports immediate task results, *then* servers may return a regular result in response to a task-augmented request. That version of immediate results looked like a better option at the time, as it implied no breaking changes on top of the initial tasks specification.

However, as we look to [move away](https://blog.modelcontextprotocol.io/posts/2025-12-19-mcp-transport-future/) from stateful protocol interactions, and given that tasks are still experimental, it seems worth proposing a somewhat more radical change now that reduces the complexity of the overall specification and makes tasks more "native" to MCP. In particular, allowing unsolicited tasks (in *addition* to immediate results) promotes tasks to a first-class concept intended for all persistent operations, rather than a parallel and somewhat specialized one.

This happens to align with the proposed [SEP-2322](./2322-MRTR.md), but the two are not coupled with one another.

### Splitting Reads (`tasks/get`) and Writes (`tasks/update`)

Earlier drafts of this redesign let `tasks/get` carry `inputResponses` so that a single round trip would both submit responses and observe the resulting state. That conflation has costs: it makes the read path non-idempotent (a retried `tasks/get` could re-submit responses), it forces the read path to share the eventual-consistency model of the write, and it complicates intermediaries that want to cache or deduplicate reads. Splitting the methods leaves `tasks/get` as a pure, idempotent read that any layer can cache or replay safely, and confines write semantics (including their eventual-consistency window) to `tasks/update`.

The ack-only response shape of `tasks/update` follows from the same separation: the server has no read data to return that the client cannot get from a follow-up `tasks/get`, and forcing an embedded `Task` into the response would reintroduce the non-idempotency we are trying to avoid. The cost is one extra round trip per round of input, paid only when the task actually requires input from the client.
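
One practical consequence is that a transport layer can decide whether to replay a request from the method name alone. A minimal sketch, assuming a hypothetical `send` transport that raises `ConnectionError` on network failure; declining to retry writes automatically is a conservative policy chosen for this example, not a requirement of this SEP.

```python
from typing import Any, Callable

Json = dict[str, Any]


def send_with_retry(
    send: Callable[[str, Json], Json],  # Hypothetical transport.
    method: str,
    params: Json,
    attempts: int = 3,  # Assumption: arbitrary retry budget, at least 1.
) -> Json:
    """Replay the idempotent read; send anything else exactly once."""
    tries = attempts if method == "tasks/get" else 1
    for _ in range(tries - 1):
        try:
            return send(method, params)
        except ConnectionError:
            continue  # Safe to replay: tasks/get has no side effects.
    # Final (or only) attempt: let any error propagate to the caller.
    return send(method, params)
```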

### Task Creation Consistency

The following new requirement is introduced:

> A server **MUST NOT** return `CreateTaskResult` until the task is durably created — that is, until a `tasks/get` for the returned `taskId` would resolve. In eventually-consistent environments, the server **MUST** wait for consistency before responding. This requirement eliminates the need for clients to speculatively poll for task creation.

Unlike `tasks/update` and `tasks/cancel`, task creation is strongly consistent. Without this guarantee, a client whose `tasks/get` fails could not tell whether the task was silently dropped or simply not created yet, and would have to keep polling speculatively. Conversely, eventual consistency works for `tasks/update` and `tasks/cancel` because the client's behavior does not depend on the results of those operations (the client can continue to poll either way). While consistent task creation does increase latency in distributed systems that did not already behave this way, making the requirement explicit simplifies client implementations and eliminates a source of undefined behavior.

This also aligns with long-running operation APIs in general, which typically require that once an operation is acknowledged, it must be findable via the polling endpoint.
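
On an eventually consistent store, one way to meet the requirement is to read the task back before responding. A minimal sketch, assuming hypothetical `write` and `read` storage callbacks where `read` uses the same path that serves `tasks/get`; the retry budget and delay are arbitrary.

```python
import time
from typing import Any, Callable, Optional

Json = dict[str, Any]


def create_task(
    write: Callable[[Json], None],  # Hypothetical durable write.
    read: Callable[[str], Optional[Json]],  # Hypothetical read used by tasks/get.
    task: Json,
    sleep: Callable[[float], None] = time.sleep,
    attempts: int = 50,  # Assumption: arbitrary budget.
    delay_s: float = 0.05,  # Assumption: arbitrary delay between checks.
) -> Json:
    """Return a CreateTaskResult only once the task is readable."""
    write(task)
    for _ in range(attempts):
        if read(task["taskId"]) is not None:
            return {"resultType": "task", **task}
        sleep(delay_s)
    # Fail the request rather than hand out a taskId that may not resolve.
    raise TimeoutError("task did not become readable in time")
```

A single successful read is only sufficient if later reads cannot be routed to a replica that is further behind; a store with multiple lagging replicas would need a stronger write acknowledgement instead.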

### Ack-only Cancellation

In the `2025-11-25` design of tasks, `tasks/cancel` returned a task object describing the task's state immediately after the cancellation attempt. That return shape implies a synchronous read, since the server must consult task state to populate it. However, cancellation is inherently asynchronous in many applications (a separate worker decides whether and when to honor it), so the returned task object would often simply repeat what the next `tasks/get` would show. Reducing `tasks/cancel` to an ack matches the operation's actual semantics: The request is a signal, not a state query. Clients that want to know the post-cancel status read it via `tasks/get`, on the same code path they use for all other state observation.

The ack is eventually consistent for the same reason as in `tasks/update`: The server may record the cancellation request and respond before the worker has actually transitioned the task, so the client cannot interpret the ack as a strongly consistent statement of task state.

While `tasks/update` and `tasks/cancel` use ack-only response shapes for the reasons above, servers **SHOULD** still return errors for clearly invalid requests, such as those with an unknown `taskId`. The ack-only design is about avoiding synchronous reads of task state in the success path, not about suppressing errors that the server can detect at request time. Returning errors for invalid inputs gives clients a faster signal that something is wrong, rather than forcing them to discover the problem indirectly through subsequent `tasks/get` polls.
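
The signal-not-query semantics can be sketched with a flag that the handler sets and the worker checks. This minimal sketch assumes the ack has the same shape as the `tasks/update` ack and that the terminal status is spelled `"cancelled"`; the class and function names are hypothetical.

```python
import threading
from dataclasses import dataclass, field
from typing import Any


@dataclass
class RunningTask:
    """Hypothetical server-side task record."""

    status: str = "working"
    cancel_requested: threading.Event = field(default_factory=threading.Event)


def handle_cancel(tasks: dict[str, RunningTask], params: dict[str, Any]) -> dict[str, Any]:
    task = tasks.get(params["taskId"])
    if task is None:
        # Detectable at request time, so report it instead of acknowledging.
        return {"error": {"code": -32602, "message": "Task not found"}}
    task.cancel_requested.set()  # Record the signal; do not read or change status.
    # Assumption: same ack shape as tasks/update.
    return {"result": {"resultType": "complete"}}


def worker_checkpoint(task: RunningTask) -> None:
    # The worker honors the signal only if the task has not already finished.
    if task.cancel_requested.is_set() and task.status in ("working", "input_required"):
        task.status = "cancelled"  # Assumption: status name.
```

If the worker finishes before reaching a checkpoint, the task keeps its terminal status even though the cancel request was acknowledged.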

### Composition with Multi Round-Trip Requests

The following new requirement is introduced:

> Server implementations that use multi round-trip requests in conjunction with task creation (for example, a tool that requires elicitation over `InputRequiredResult` before creating a task) **SHOULD** resolve all MRTR exchanges *synchronously* before responding with a `CreateTaskResult`.

A `tools/call` that supports both MRTR ([SEP-2322](./2322-MRTR.md)) and this extension may use them sequentially: one or more `InputRequiredResult` exchanges gather input synchronously, followed by a `CreateTaskResult` that hands off to asynchronous execution. This composition is a consequence of the `resultType` discriminator: each response is independently typed, and the client switches behavior based on the value it receives, *without* maintaining any state between the two modes. Prohibiting this composition would impose an artificial constraint with no protocol-level mechanism to enforce it, since the client does not know ahead of time whether the server will create a task.

The two flows maintain separate state despite sharing field names. The MRTR phase ends when the server returns any non-`"input_required"` `resultType`, at which point its `inputRequests` keys are consumed. The task phase begins with `CreateTaskResult` and maintains *its own* `inputRequests` keys independently. Key uniqueness for task `inputRequests` is scoped to the lifetime of the task and does not extend to keys from the preceding MRTR phase. Clients do not need to deduplicate across the two flows.
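
The client-side switch on `resultType` might look like the following. This is a simplified sketch: `send` and `answer` are hypothetical callbacks, placing `inputResponses` directly in the retried params is an assumption, and any other fields SEP-2322 requires on a retry are omitted.

```python
from typing import Any, Callable

Json = dict[str, Any]


def call_tool(
    send: Callable[[str, Json], Json],  # Hypothetical transport.
    params: Json,
    answer: Callable[[Json], Json],  # Hypothetical input callback.
) -> tuple[str, Any]:
    """Return ("task", taskId) or ("result", CallToolResult)."""
    request = dict(params)
    while True:
        result = send("tools/call", request)
        kind = result.get("resultType")
        if kind == "input_required":
            # MRTR phase: answer, then retry the original method.
            responses = {k: answer(r) for k, r in result.get("inputRequests", {}).items()}
            # Assumption: simplified retry shape; see SEP-2322 for the full rules.
            request = {**params, "inputResponses": responses}
        elif kind == "task":
            # Task phase begins; no MRTR keys are carried over.
            return "task", result["taskId"]
        else:
            return "result", result
```

Only the `taskId` leaves the loop, so the polling code starts with an empty set of seen `inputRequests` keys.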

## Backward Compatibility

The experimental tasks feature in the `2025-11-25` release is **not wire-compatible** with this extension. Implementations that need to interoperate with both surfaces can shim at the SDK level by implementing the experimental and extension flows in parallel and dispatching on the negotiated protocol version and the client capability the peer declared. The following table summarizes the expected behavior for each permutation:

| Protocol Version | `tasks.*` (legacy) | `io.modelcontextprotocol/tasks` |
| - | - | - |
| `2025-11-25` | Legacy experimental tasks per the `2025-11-25` specification. The client opts into task augmentation per request via the `task` parameter on `CallToolRequest`; the server uses `tasks/result`, `tasks/get`, `tasks/cancel`, and (where supported) `tasks/list` per that specification. This extension does not apply. | This extension is not defined under the `2025-11-25` protocol version. Servers **MUST NOT** treat this capability as enabling tasks under that protocol version; requests proceed as if the client had declared no task capability at all. |
| `2026-06-30` | The legacy capability is not part of this extension. Servers **MUST** treat clients declaring only the legacy capability as non-declaring with respect to this extension. Servers that simultaneously support the `2025-11-25` Tasks specification alongside this extension **SHOULD** continue to permit `tasks/get` and `tasks/cancel` requests from such clients to operate on tasks created under that flow. | The canonical case. Full task lifecycle as specified in this document, with the following wire-level differences from the `2025-11-25` experimental feature:<ul><li>`tasks/result` is removed; clients calling it **MUST** receive `-32601` (Method Not Found).</li><li>The `task` parameter on `CallToolRequest` is removed; servers **MUST** ignore it (treat the field as unknown) rather than using it as an opt-in.</li><li>The `tasks.requests.*`, `tasks.cancel`, and `tasks.list` capability declarations are not part of this extension. Servers that previously advertised these **MUST** migrate to declaring `io.modelcontextprotocol/tasks`, and **MUST NOT** continue to advertise the legacy capabilities under any protocol version that includes this extension.</li></ul> |

A server that always returns the standard `CallToolResult` shape (i.e., never elects to create a task) remains fully spec-compliant under this extension. Clients that have negotiated the extension **MUST** handle both result shapes for any augmented request.
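
The core of an SDK-level shim is a dispatch on protocol version and declared capability. A minimal sketch of the compatibility table, assuming the two capability flags have already been extracted from the request; the function name, the returned labels, and the handling of other versions are illustrative, and the allowance for `tasks/get` and `tasks/cancel` on legacy-created tasks is not modeled.

```python
def task_mode(version: str, declares_legacy: bool, declares_extension: bool) -> str:
    """Hypothetical dispatcher returning "legacy", "extension", or "none"."""
    if version == "2025-11-25":
        # The extension capability does not enable tasks under this version.
        return "legacy" if declares_legacy else "none"
    if version == "2026-06-30":
        # A legacy-only client counts as non-declaring for the extension.
        return "extension" if declares_extension else "none"
    # Assumption: versions outside the table are rejected by this sketch.
    raise ValueError(f"unhandled protocol version: {version}")
```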

## Security Implications

* **Task ID unguessability.** A server **MAY** use task IDs as bearer tokens for its stored state. Servers **MUST** generate them with sufficient entropy that a third party cannot enumerate or guess them.
* **Auth binding.** Servers **MUST** perform authentication and authorization checks on each task-related request to ensure that the client has permission to access a task.
* **Cross-caller correlation.** Because there is no `tasks/list`, a server cannot inadvertently leak the existence of one caller's tasks to another through a listing. This is an improvement over the `2025-11-25` tasks specification, in which a poorly scoped list could expose unrelated task IDs.
* **Input-request trust model.** `inputRequests` carry elicitation and sampling payloads from the server through the client to the user or model. Hosts **MUST** apply the same trust model to these payloads as they would to standard elicitation/sampling requests. A task is not a higher-trust channel.
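
The unguessability and auth-binding requirements can be sketched together. This minimal example assumes the caller has already been authenticated to a `principal` string and that only the creator may access a task; the class name, the ownership policy, and the 32-byte size are assumptions, not requirements of this SEP.

```python
import secrets


class TaskRegistry:
    """Hypothetical mapping from task IDs to the principal that created them."""

    def __init__(self) -> None:
        self._owners: dict[str, str] = {}

    def create(self, principal: str) -> str:
        # Assumption: 32 random bytes (256 bits) from a cryptographic source.
        task_id = secrets.token_urlsafe(32)
        self._owners[task_id] = principal
        return task_id

    def is_authorized(self, principal: str, task_id: str) -> bool:
        # Call on every task-related request. Unknown and foreign IDs both yield False.
        owner = self._owners.get(task_id)
        return owner is not None and owner == principal
```

Answering unknown and foreign task IDs with the same error avoids revealing whether another caller's task exists.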

## Reference Implementation

Implemented in [mcpkit](https://github.com/panyam/mcpkit/blob/02cfbe0d2cada8167b9043b9130804c8638b0aa5/core/task_v2.go) (see [usage example](https://github.com/panyam/mcpkit/tree/02cfbe0d2cada8167b9043b9130804c8638b0aa5/examples/tasks-v2)).