# SEP-3392: Extension Lifecycle
Source: https://modelcontextprotocol.io/seps/3392-extension-lifecycle

> [!NOTE]
>
> This SEP has reached Final status and is preserved as a historical record of
> the design as accepted. Changes made to the protocol after finalization are
> not reflected here. Refer to the [current
> specification](/specification/latest) and its changelog for authoritative
> requirements.

| Field | Value |
| - | - |
| **SEP** | 3392 |
| **Title** | Extension Lifecycle |
| **Status** | Final |
| **Type** | Process |
| **Created** | 2026-09-25 |
| **Author(s)** | Peter Alexander ([@pja-ant](https://github.com/pja-ant)) |
| **Sponsor** | [@pja-ant](https://github.com/pja-ant) |
| **PR** | [#3392](https://github.com/modelcontextprotocol/modelcontextprotocol/pull/3392) |

***

## Abstract

This SEP gives MCP extensions a maturity lifecycle. An extension starts as Experimental, may advance to Beta, and then either becomes Stable as an extension or is promoted into the core specification. The directory that holds the extension's specification shows the stage (`specification/experimental/`, `specification/beta/`, `specification/stable/`). One `ext-<area>` repository can therefore hold extensions at different stages, and no repository is renamed when a stage changes. The stage decides which protocol changes are allowed, who approves them, and what stability implementers can expect.

Experimental and Beta extensions iterate with Extension Maintainer approval only, and may make breaking changes. Entering Beta and entering Stable each require an Extensions Track SEP. A Stable extension changes only when a new core protocol revision is released. Promotion to the core specification requires a Standards Track SEP.

This SEP updates the extension lifecycle defined in [SEP-2133](./2133-extensions.md). It does not change how extensions are negotiated.

## Motivation

SEP-2133 defines two kinds of extension: an experimental extension in an `experimental-ext-` repository with no stability promise, and an official extension in an `ext-` repository that graduated through an Extensions Track SEP. SEP-2133 has no notion of maturity, and two problems follow.

**Official extensions carry no stability signal.** An Extensions Track SEP is the only gate, and once an extension is official, SEP-2133 lets its maintainers change it at any time without Core Maintainer review. An implementer cannot tell whether an official extension is settled or still being reworked. Extensions signal maturity in different, undefined words: `ext-auth` uses `specification/stable/` and `specification/draft/`, `ext-tasks` labels its schema snapshots "Stable" and "Development", and `ext-skills` publishes `specification/stable/`.

**Change points for official extensions are undefined.** SEP-2133 lets extension maintainers change an official extension whenever they choose, and requires a new identifier for every breaking change. Implementers need predictable moments when behavior may change. The protocol already provides such a moment, because every request declares a protocol revision, and [SEP-2663](./2663-tasks-extension.md) already defines extension behavior per protocol revision.

[SEP-2596](./2596-spec-feature-lifecycle-and-deprecation.md) left "feature maturity tiers" as an open question and pointed to the alpha/beta/GA model in Kubernetes. This SEP answers that question for extensions.

## Specification

### Stages

| Stage | Location | Protocol changes | Changes approved by | Entry | What implementers can expect |
| - | - | - | - | - | - |
| **Experimental** | `specification/experimental/<name>`, or an `experimental-ext-<name>` repository | Any change, at any time, without notice | Extension Maintainer | An Extension Maintainer adds it, or any Maintainer creates an `experimental-ext-` repository | Nothing. The design may change or disappear. |
| **Beta** | `specification/beta/<name>` | Any change, with breaking changes expected to be rare | Extension Maintainer | Extensions Track SEP | Real usage is welcome. Breaking changes are documented. |
| **Stable** | `specification/stable/<name>` | Only with a new core protocol revision | Extension Maintainer | Second Extensions Track SEP | Behavior is fixed within a protocol revision. |
| **Core** | The core specification, with the extension's final revision kept in `specification/archived/<name>` | As for the core specification | Core Maintainers | Standards Track SEP | As for the core specification. |

The `specification/` locations are paths inside an `ext-<area>` repository. See [Repositories and directories](#repositories-and-directories).

```mermaid
flowchart LR
    Exp["Experimental<br/>specification/experimental/"]
    Beta["Beta<br/>specification/beta/"]
    Stable["Stable<br/>specification/stable/"]
    Core["Core specification<br/>(extension archived)"]

    Exp -->|"Extensions Track SEP"| Beta
    Beta -->|"Extensions Track SEP"| Stable
    Beta -->|"Standards Track SEP"| Core
    Stable -->|"Standards Track SEP"| Core
```

An extension MUST NOT skip Beta, unless the Core Maintainers waive the requirement by a recorded vote. Extensions that are official when this SEP is finalized are classified in [Transition](#transition).
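
The diagram and the no-skip rule can be read together as a small transition table. The following is a minimal sketch, not a normative definition. The names `Stage`, `TRANSITIONS` and `required_sep` are hypothetical, and the sketch assumes that a waiver removes only the Beta step, so the entry SEP of the target stage is still needed.

```python
from enum import Enum


class Stage(Enum):
    EXPERIMENTAL = "experimental"
    BETA = "beta"
    STABLE = "stable"
    CORE = "core"


# One entry per arrow in the diagram: (from, to) -> SEP track that grants the move.
TRANSITIONS = {
    (Stage.EXPERIMENTAL, Stage.BETA): "Extensions Track",
    (Stage.BETA, Stage.STABLE): "Extensions Track",
    (Stage.BETA, Stage.CORE): "Standards Track",
    (Stage.STABLE, Stage.CORE): "Standards Track",
}


def required_sep(current: Stage, target: Stage, beta_waived: bool = False) -> str:
    """Hypothetical helper: return the SEP track needed to advance, or raise."""
    if current is Stage.EXPERIMENTAL and target in (Stage.STABLE, Stage.CORE):
        if not beta_waived:
            raise ValueError("skipping Beta needs a recorded Core Maintainer vote")
        # Assumption: the waiver skips Beta only, so the target's SEP still applies.
        current = Stage.BETA
    try:
        return TRANSITIONS[(current, target)]
    except KeyError:
        raise ValueError(f"no path from {current.value} to {target.value}") from None
```

The sketch covers advancement only. Archiving and deprecation follow their own rules in [Ending an extension](#ending-an-extension).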

### Roles

An **Extension Maintainer** is a maintainer of the extension's repository who is listed in that repository's `MAINTAINERS.md`, a file `ext-tasks` already keeps. As SEP-2133 provides for repository maintainers, the Core Maintainers appoint Extension Maintainers, who are normally the leads of the associated Working Group or the facilitators of the associated Interest Group. Every extension MUST have at least one Extension Maintainer.

"Extension Maintainer approval" means a pull request approved by at least one Extension Maintainer who is not its author. Extension Maintainers SHOULD coordinate changes through the associated Working Group or Interest Group, following its [decision-making process](https://modelcontextprotocol.io/community/working-interest-groups#making-decisions).

The Core Maintainers keep the authority SEP-2133 gives them over every extension, including the ability to modify, deprecate, archive or remove it. Lead Maintainers retain veto authority over each Core Maintainer decision in this SEP, per the [governance roles](https://modelcontextprotocol.io/community/governance#roles).
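
The definition of "Extension Maintainer approval" reduces to a set check. A minimal sketch follows, assuming the names in `MAINTAINERS.md` and the pull request's approvers are already available as sets of usernames. The function name is hypothetical.

```python
def has_extension_maintainer_approval(
    author: str, approvers: set[str], maintainers: set[str]
) -> bool:
    """Hypothetical check. Assumes `maintainers` was read from MAINTAINERS.md."""
    # Keep only approvals from listed maintainers, then discard the author's own.
    qualifying = (approvers & maintainers) - {author}
    return len(qualifying) >= 1
```

Under this reading, an extension with a single Extension Maintainer cannot meet the definition for a pull request that maintainer writes.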

### Repositories and directories

An official extension lives in an `ext-<area>` repository, which MAY group related extensions as SEP-2133 allows. The extensions in one repository MAY be at different stages. The repository name does not show a stage, and does not change when a stage changes.

Inside the repository, the stage is the directory that holds the extension's specification. For example (the extension names are illustrative):

```
ext-tasks/
  specification/
    experimental/
      partial-results.md
    beta/
      steering.md
    stable/
      tasks/
        2026-07-28/
        draft/
    archived/
```

* Each extension's specification MUST be at `specification/<stage>/<name>`, where `<stage>` is `experimental`, `beta` or `stable`, and `<name>` is a file or a directory. An extension MUST NOT appear under more than one stage directory.
* The stage directory MUST match the extension's stage, and is the only required marker of it. The layout below `<name>` is for the Extension Maintainers to decide, except as [Stable](#stable) requires for revisions.
* A stage change is a move from one stage directory to another, or to `specification/archived/`. An Extension Maintainer opens a pull request that makes the move and links the SEP that the change requires, if any, and a Core Maintainer approves it. This is the only change to an extension repository that needs Core Maintainer approval.
* An Extension Maintainer MAY add a new extension under `specification/experimental/` with Extension Maintainer approval only.
* GitHub does not redirect a moved path. The Extension Maintainers update the links that a move breaks.
* Schemas, SDK packages, examples and other supporting files MAY live elsewhere in the repository. Where they belong to one extension, they SHOULD say which.
* `specification/archived/` holds extensions that have been promoted to Core or have ended. See [Core](#core) and [Ending an extension](#ending-an-extension).
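
Because the directory is the only required marker, the one-stage-per-extension rule can be checked from file paths alone. The sketch below is one possible check, with hypothetical function names. It assumes that the input is a list of file paths relative to the repository root, that every entry directly under a stage directory is an extension, and that a single-file extension is named by its file name without the suffix.

```python
from collections import defaultdict
from pathlib import PurePosixPath

STAGES = ("experimental", "beta", "stable")


def stages_by_extension(paths: list[str]) -> dict[str, set[str]]:
    """Hypothetical helper: map each extension name to the stages it appears in."""
    found = defaultdict(set)
    for raw in paths:
        parts = PurePosixPath(raw).parts
        # Skip supporting files and specification/archived/.
        if len(parts) < 3 or parts[0] != "specification" or parts[1] not in STAGES:
            continue
        # Assumption: `steering.md` is the extension `steering`, and a longer
        # path such as `tasks/draft/...` belongs to the extension `tasks`.
        name = parts[2] if len(parts) > 3 else PurePosixPath(parts[2]).stem
        found[name].add(parts[1])
    return dict(found)


def duplicated(paths: list[str]) -> list[str]:
    """Return the extensions that appear under more than one stage directory."""
    return sorted(
        name for name, stages in stages_by_extension(paths).items() if len(stages) > 1
    )
```

A check like this would catch a stage change that copied a specification instead of moving it.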

**Experimental repositories.** The `experimental-ext-<name>` repositories that SEP-2133 defines remain. Any Maintainer MAY create one. Everything in it is Experimental, so it needs no stage directories. An extension in an experimental repository enters Beta by moving into an `ext-<area>` repository, under `specification/beta/`. That repository is an existing one for the area, or a new one that the Core Maintainers create. The Core Maintainers MAY create it by renaming the experimental repository, as they did for `ext-tasks` and `ext-skills`.

The following apply at every stage:

* Every extension MUST stay associated with a Working Group or Interest Group, as SEP-2133 requires.
* The licensing, contributor license grant, trademark and antitrust terms of SEP-2133 apply.
* Each extension MUST be listed on the extensions page of the MCP website with its current stage and, for a Beta extension, its intended destination.

SDKs keep the autonomy SEP-2133 gives them. Extensions stay disabled by default and require explicit opt-in, at every stage.

### Experimental

An Experimental extension is a prototype. An Extension Maintainer MAY add one under `specification/experimental/` in an existing `ext-<area>` repository, and any Maintainer MAY create an `experimental-ext-<name>` repository. Either can happen before or after a SEP is drafted.

* Extension Maintainers MAY merge any change, including breaking changes, without notice, deprecation or Core Maintainer review.
* Implementers MUST NOT expect two revisions of the extension to be compatible. They SHOULD pin to a tag or commit.

Core Maintainers retain the ability to archive an Experimental extension, or an experimental repository, at any time.

### Beta

A Beta extension is one the Core Maintainers are willing to have implementers try. The goal is real usage: implementers learn what needs to change, and the design iterates.

**Entry.** An Extension Maintainer, or the Working Group, submits an Extensions Track SEP under SEP-2133 and the [SEP guidelines](https://modelcontextprotocol.io/community/sep-guidelines). The SEP is reviewed like a Standards Track SEP, and SEP-2133 already requires it to identify the Working Group and Extension Maintainers and to have a reference implementation in an official SDK. When the SEP is accepted, the extension moves to `specification/beta/<name>`, as [Repositories and directories](#repositories-and-directories) describes.

**Intended destination.** The Beta SEP SHOULD state whether the extension is intended to become Stable or to be promoted to Core. The destination is a signal to implementers, not a commitment. Extension Maintainers MAY change it during Beta, and the SEP that moves the extension out of Beta decides. A change of intended destination SHOULD be announced like a breaking change.

**Iteration.** After entry, Extension Maintainers approve changes without further Core Maintainer review.

* Extensions SHOULD prefer additive changes, such as new optional fields or capability flags, over breaking changes.
* Breaking changes are allowed but SHOULD be infrequent and SHOULD be batched.
* Every breaking change MUST appear in a changelog with the revision that introduces it.
* Extension Maintainers SHOULD announce a breaking change in the Working Group or Interest Group channel before merging it.
* Extension Maintainers SHOULD maintain a public list of known implementations and the feedback received from them. This list is the evidence for the next stage.
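
Two of these rules apply to each breaking change individually: the changelog entry (MUST) and the announcement (SHOULD). A reviewer could separate them into errors and warnings as in this sketch. The `Change` fields and the changelog shape (revision mapped to entry summaries) are assumptions, since this SEP does not define a changelog format.

```python
from dataclasses import dataclass


@dataclass(frozen=True)
class Change:
    """Hypothetical description of one proposed change to a Beta extension."""

    summary: str
    breaking: bool
    revision: str  # revision that introduces the change
    announced: bool  # posted to the Working Group or Interest Group channel


def review_beta_change(
    change: Change, changelog: dict[str, list[str]]
) -> tuple[list[str], list[str]]:
    """Return (errors, warnings). Assumes changelog maps revision -> summaries."""
    errors: list[str] = []
    warnings: list[str] = []
    if change.breaking:
        # MUST: listed under the revision that introduces it.
        if change.summary not in changelog.get(change.revision, []):
            errors.append("breaking change missing from changelog")
        # SHOULD: announced before merging.
        if not change.announced:
            warnings.append("breaking change not announced")
    return errors, warnings
```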

**Exit.** A Beta extension advances to Stable or Core, or is archived.

### Stable

A Stable extension is a released, maintained part of the MCP ecosystem that lives outside the core specification.

**Entry.** An Extension Maintainer, or the Working Group, submits a second Extensions Track SEP. It follows the same review and acceptance process as a Standards Track SEP. The SEP MUST:

* Link the Beta SEP and the extension's location, and show that the extension has been in real use, through the known-implementations list.
* Show two independent implementations, at least one client-side and one server-side, that interoperate.
* Carry a conformance scenario that meets the requirements of [SEP-2484](./2484-conformance-tests-required-for-final-seps.md) for a Standards Track SEP, unless the extension has no observable protocol behavior. This SEP extends SEP-2484 to Extensions Track SEPs that move an extension to Stable.
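
The three requirements can be sketched as a checklist that reports what is still missing. All type and field names below are hypothetical. The sketch does not replace the reviewers' judgment of the evidence.

```python
from dataclasses import dataclass


@dataclass(frozen=True)
class InteropRun:
    """Hypothetical record of one client tested against one server."""

    independent: bool
    passed: bool


@dataclass(frozen=True)
class StableSep:
    """Hypothetical summary of the evidence a Stable entry SEP presents."""

    links_beta_sep: bool
    links_location: bool
    known_implementations: tuple[str, ...]
    interop_runs: tuple[InteropRun, ...]
    has_conformance_scenario: bool
    observable_behavior: bool = True


def missing_evidence(sep: StableSep) -> list[str]:
    """Return the entry requirements that the SEP does not yet show."""
    missing = []
    if not (sep.links_beta_sep and sep.links_location and sep.known_implementations):
        missing.append("links and real use")
    if not any(r.passed and r.independent for r in sep.interop_runs):
        missing.append("independent interoperating client and server")
    # The scenario is not required when there is no observable protocol behavior.
    if sep.observable_behavior and not sep.has_conformance_scenario:
        missing.append("conformance scenario")
    return missing
```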

When the SEP reaches Final, the extension moves to `specification/stable/<name>`, and the Extension Maintainers publish the first Stable revision.

**Revisions.** A Stable extension is published as revisions keyed to core protocol revisions, for example a `specification/stable/<name>/2026-07-28/` snapshot beside a `specification/stable/<name>/draft/` directory.

* A published revision is immutable, apart from the editorial fixes that this list allows.
* The extension MAY change only by publishing a new revision when, or after, a new core protocol revision is released as Current. Proposed changes accumulate in `draft/` and are visible to implementers before they take effect.
* Extension Maintainer approval is sufficient for a new revision. The Core Maintainers do not review it.
* Editorial fixes that do not change the requirements on any implementation MAY be made to a published revision at any time.
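
Taken together, these rules decide which directory a change can land in. A minimal sketch follows, with a hypothetical function name.

```python
def landing_directory(
    name: str, target: str, editorial: bool, released: set[str], published: set[str]
) -> str:
    """Hypothetical helper: where a change aimed at revision `target` may land.

    `released` holds core revisions that have been released as Current, and
    `published` holds the snapshots this extension has already published.
    """
    base = f"specification/stable/{name}"
    if target in published:
        # A published snapshot accepts editorial fixes only.
        return f"{base}/{target}/" if editorial else f"{base}/draft/"
    if target in released:
        return f"{base}/{target}/"
    # The core revision is not available yet, so the change waits in draft/.
    return f"{base}/draft/"
```

For example, a change in requirements aimed at `2027-01-01` stays in `draft/` until that core revision is released as Current.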

**Compatibility.** See [Identifiers and compatibility](#identifiers-and-compatibility).

**Exit.** A Stable extension may be promoted to Core or deprecated.

### Core

An extension that belongs in the core protocol is promoted by a Standards Track SEP, reviewed like any other. The proposal MAY come from a Beta or a Stable extension. The SEP MUST cite the extension's repository and location.

The feature becomes part of the core protocol in a specific core protocol revision R, for example `2027-01-01`. Once R is released, the following rules apply:

* **R or later.** For a request that declares R or later, the feature is core behavior. It applies whether or not the extension identifier is advertised, so a server responding under R or later does not need to advertise the extension or respond with it.
* **Earlier than R.** For a request that declares an earlier revision, the extension applies as defined by its final revision. A client that still supports earlier revisions SHOULD keep advertising the extension identifier, so that a server that does not yet support R can fall back to the extension behavior.
* **When to stop.** A peer stops advertising the extension when it no longer supports any revision earlier than R. There is no separate sunset period.
* **Differences.** The core behavior MAY differ from the extension. The SEP MUST define the differences, so that each protocol revision has one defined behavior.
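
The first three rules amount to two small decisions: which definition applies to a request, and whether a peer keeps advertising the identifier. The sketch below uses the example value of R from above. The function names and return labels are hypothetical, and it assumes `YYYY-MM-DD` revision strings and that `negotiated` means both peers opted in to the extension.

```python
R = "2027-01-01"  # example revision in which the feature becomes core


def behavior_for(request_revision: str, negotiated: bool) -> str:
    """Hypothetical helper: which definition governs this request."""
    # Assumption: YYYY-MM-DD strings, so string comparison follows date order.
    if request_revision >= R:
        return "core"  # applies whether or not the identifier is advertised
    # Before R the feature is still an opt-in extension at its final revision.
    return "extension" if negotiated else "disabled"


def should_advertise(supported_revisions: set[str]) -> bool:
    """Keep advertising while any supported revision is earlier than R."""
    return any(revision < R for revision in supported_revisions)
```

A client that supports both `2026-07-28` and `2027-01-01` keeps advertising. It stops once it drops `2026-07-28`, with no separate sunset period.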

When the SEP reaches Final, the specification text lands in the core draft. The extension keeps its current stage until R is released as Current. The extension then moves to `specification/archived/<name>`, with a notice at the top that points to the core specification section and the SEP. The archived copy keeps the extension's final revision, which remains the definition for earlier protocol revisions. From that point every change is a core specification change. Other extensions in the same repository are not affected.

### Ending an extension

* **Withdrawal or inactivity.** An Extension Maintainer MAY withdraw an Experimental or Beta extension, which then moves to `specification/archived/`. The Core Maintainers MAY archive an Experimental or Beta extension that has had no merged change and no Working Group or Interest Group activity for six months.
* **Deprecation.** A Stable extension is deprecated by an Extensions Track SEP, with the requirements, minimum window and Tier 1 SDK obligations that SEP-2596 sets for a core feature. It stays under `specification/stable/` while deprecated, and moves to `specification/archived/` when it is removed.
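
The inactivity condition needs both signals to be quiet, so the clock runs from the later of the two dates. A minimal sketch follows, with hypothetical function names, assuming "six months" means six full calendar months.

```python
from datetime import date


def full_months_between(start: date, end: date) -> int:
    """Count complete calendar months from `start` to `end`."""
    months = (end.year - start.year) * 12 + (end.month - start.month)
    # The last month is incomplete until the day of the month is reached again.
    return months - 1 if end.day < start.day else months


def meets_inactivity_rule(
    stage: str, last_merge: date, last_group_activity: date, today: date
) -> bool:
    """Hypothetical check of the six-month inactivity condition."""
    if stage not in ("experimental", "beta"):
        return False  # a Stable extension ends through deprecation instead
    # Assumption: six months means six full calendar months.
    return full_months_between(max(last_merge, last_group_activity), today) >= 6
```

Meeting the condition permits archiving but does not trigger it, because the decision stays with the Core Maintainers.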

An archived extension keeps its name, identifier and history, with a notice at the top that says why it was archived. The Core Maintainers archive a repository when every extension in it is archived, and archive an `experimental-ext-<name>` repository as a whole.

### Identifiers and compatibility

This section replaces the rule in SEP-2133 that every breaking change MUST use a new identifier.

* An extension's identifier is fixed when the extension is created and does not change when its stage changes.
* **Experimental and Beta.** Extensions SHOULD prefer additive changes, such as new optional fields or capability flags in the settings object, over breaking changes. Breaking changes keep the same identifier, and the identifier carries no compatibility promise between revisions. An extension that makes a breaking change SHOULD add or increment a `revision` string in its settings object so that peers can detect a mismatch. An absent `revision` means the initial revision. A peer that receives a `revision` it does not know SHOULD NOT enable the extension.
* **Stable.** Breaking changes appear only in a new revision, keyed to a core protocol revision. Between two peers, the extension behaves as defined for the protocol revision they negotiate. A revision MUST NOT change the behavior already defined for an earlier protocol revision. A breaking change needs no new identifier. A new identifier is used only when the old and new behavior must coexist under one protocol revision.
* An extension specification MUST state which protocol revisions each of its revisions applies to.
* Implementers of extensions at every stage SHOULD treat extension data received from a peer as untrusted, as SEP-2133 requires.
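
The two compatibility mechanisms can be placed side by side. Experimental and Beta peers compare the `revision` setting, while Stable peers look up the negotiated protocol revision. The sketch below is illustrative: the function names, the use of `None` for the initial revision, and the contents of `APPLIES_TO` are assumptions.

```python
from typing import Optional

INITIAL = None  # assumption: None stands for "no `revision` in the settings object"


def enable_experimental_or_beta(settings: object, known: set[Optional[str]]) -> bool:
    """Hypothetical check of a peer's settings object, treated as untrusted."""
    if not isinstance(settings, dict):
        return False
    if "revision" not in settings:
        return INITIAL in known  # an absent `revision` means the initial revision
    revision = settings["revision"]
    # Refuse a malformed value and any revision this peer does not know.
    return isinstance(revision, str) and revision in known


# Hypothetical statement from a Stable specification:
# extension revision -> protocol revisions it applies to.
APPLIES_TO = {
    "2026-07-28": {"2026-07-28"},
    "2027-01-01": {"2027-01-01"},
}


def stable_revision_for(protocol_revision: str) -> Optional[str]:
    """Return the extension revision defined for the negotiated protocol revision."""
    for extension_revision, protocol_revisions in APPLIES_TO.items():
        if protocol_revision in protocol_revisions:
            return extension_revision
    return None  # the specification defines no behavior for this revision
```

The Stable lookup reads an explicit table instead of guessing the nearest date, because the specification has to state which protocol revisions each of its revisions applies to.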

### Transition

When this SEP reaches Final:

* `docs/extensions/overview.mdx` and the Extensions Track description in `docs/community/sep-guidelines.mdx` are updated to match this SEP.
* The extensions page lists each extension with its stage.
* The extensions in existing repositories are classified as follows. No repository is renamed. The Extension Maintainers of each `ext-` repository move its specification into the stage directory shown, and a Core Maintainer approves the move.

| Repository | Stage at Final | Specification moves to |
| - | - | - |
| `ext-apps`, `ext-auth` | Stable | `specification/stable/` |
| `ext-skills`, `ext-tasks` | Beta | `specification/beta/` |
| `ext-server-card` | Beta | `specification/beta/` |
| `experimental-ext-interceptors`, `experimental-ext-variants`, `experimental-ext-triggers-events`, `experimental-ext-tool-annotations` | Experimental | No change |

* The classified extensions need no new SEP. Their existing SEPs, including SEP-2127 for `ext-server-card`, count as the SEP for the stage assigned, and they keep their identifiers and wire behavior. Their existing SEPs do not state an intended destination, so the Extension Maintainers of each Beta extension record one on the extensions page.
* Extensions classified as Stable follow the revision rules from Final. Their next revision is keyed to the next core protocol revision, and their existing published specifications keep their content.
* Dated snapshots and `draft/` directories that sit directly under `specification/` today, as in `ext-apps` and `ext-tasks`, move under the extension's own directory, for example `specification/beta/tasks/2026-07-28/`.
* `ext-auth` keeps hosting several extensions, and each is classified as Stable. Its `specification/stable/` and `specification/draft/` directories hold different extensions today. The extensions in both directories move under `specification/stable/`, and each gets its own `draft/` directory.
* `ext-skills` publishes `specification/stable/` today, where "stable" means the released revision. Its specification moves to `specification/beta/`.
* An `experimental-ext-` repository that hosts several Experimental extensions, such as `experimental-ext-tool-annotations`, is unchanged. An extension in it that requests Beta moves to an `ext-<area>` repository, and the others stay.
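
The move of dated snapshots and `draft/` directories is a mechanical path rewrite, which is also what a link update needs. A minimal sketch follows, with a hypothetical function name. It assumes that all such directories in the repository belong to one extension, so it does not cover `ext-auth`, whose `specification/draft/` holds a separate extension.

```python
import re

DATED = re.compile(r"\d{4}-\d{2}-\d{2}")


def moved_path(old: str, stage: str, name: str) -> str:
    """Hypothetical helper: rewrite a pre-transition path for one extension."""
    parts = old.split("/")
    # Assumption: every dated or draft directory here belongs to `name`.
    if (
        len(parts) >= 2
        and parts[0] == "specification"
        and (parts[1] == "draft" or DATED.fullmatch(parts[1]))
    ):
        return "/".join(["specification", stage, name, *parts[1:]])
    return old  # supporting files and other paths are left where they are
```

For example, `moved_path("specification/2026-07-28/", "beta", "tasks")` returns `specification/beta/tasks/2026-07-28/`.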

## Rationale

**Why put the stage in a directory, and not in the repository name?** An earlier draft of this SEP used the repository name (`experimental-ext-<name>`, `beta-ext-<name>`, `ext-<name>`). That allows one stage per repository, but one area often holds work at several stages. The Tasks and Events Working Group plans to stabilize the current Tasks extension while steering and intermediate results incubate beside it ([agents-wg#29](https://github.com/modelcontextprotocol/agents-wg/pull/29)), and `ext-auth` already keeps one extension under `specification/stable/` and another under `specification/draft/`. With stages in repository names, each of those would need a second repository with its own maintainers file, issues and packages. A directory lets them share one. It also avoids renames, which GitHub redirects but which break package names and module paths at every stage change.

The directory is still visible in every link to the specification, unlike a README banner or front-matter label. There are two costs. First, GitHub does not redirect a moved path, so links to the old path on the default branch break. Links to a tag or commit do not break, and the extensions page on the MCP website is the stable entry point. Second, a move needs only write access, whereas a rename needs administrator access. This SEP therefore requires a Core Maintainer to approve the move.

**Why does Beta need a SEP, but iteration inside Beta does not?** Beta is the first stage where the project's name stands behind an extension, so it gets the full review that SEP-2133 already requires for official extensions. Iteration after that follows the reasoning in SEP-2133: routing every change through Core Maintainer review would bottleneck extensions on a process that already takes months.

**Why a second SEP for Stable?** Stable is a stronger promise than Beta: behavior is fixed within a protocol revision. A second review lets the Core Maintainers judge the evidence from Beta (real usage, independent implementations and conformance) before making that promise.

**Why can a Stable extension change only with a core protocol revision?** Implementers need known dates for behavior changes. Because every request declares its protocol revision, tying extension revisions to core revisions gives a change a place to take effect without breaking peers on an earlier revision. It also matches current practice: `ext-tasks` snapshots its schema by core revision, and `ext-skills` pins its stable specification to `2026-07-28`.

**Why is Beta required before Stable?** The purpose of Beta is real usage before the project commits to a design. The Stable evidence is easier to gather during Beta, and a Beta extension is cheap to change if the evidence shows a problem. The Core Maintainers can still waive the requirement.

**Why does a Beta extension state an intended destination?** The two exits from Beta set different expectations. An extension heading for Core will later be defined by core protocol revisions and its identifier will stop being advertised, while one heading for Stable stays an extension. Implementers deciding how deeply to adopt a Beta extension need to know which to expect. The destination is not binding, because Beta exists to gather the evidence that decides it.

**Why does the extension stay advertised after promotion to Core?** Protocol revisions are negotiated per request, so a client cannot know in advance whether a server supports R, the revision in which the feature becomes core. Advertising the extension lets the same client work with servers on either side of R, and the core behavior needs no negotiation once both sides are on R.

**Alternatives considered.**

* *Put the stage in the repository name (`experimental-ext-<name>`, `beta-ext-<name>`, `ext-<name>`).* It limits a repository to one stage, so an area with work at several stages needs several repositories, and it renames the repository at every stage change. See the first question above.
* *Put the extension first and the stage second, for example `tasks/beta/spec.md`.* It keeps an extension's path prefix fixed across stages, but a reader cannot list everything at one stage, and the stage sits deeper in every link.
* *Beta by Core Maintainer vote instead of a SEP.* Lighter, but it creates a second, unwritten approval path for official extensions and leaves no written record of the design.
* *Give Experimental and Beta extensions a distinct identifier, for example `io.modelcontextprotocol.experimental/<name>`.* It makes the stage visible on the wire, but every stage change would force implementers to change code and identifiers. The `revision` setting gives most of the benefit at less cost.
* *Require a new identifier for every Stable breaking change (SEP-2133 as written).* It leaves old and new behavior coexisting indefinitely and forces both to be implemented. Keying behavior to the negotiated protocol revision reuses a mechanism the protocol already has.

**Prior art.** Kubernetes moves features through [alpha, beta and GA stages](https://kubernetes.io/docs/reference/command-line-tools-reference/feature-gates/) with different stability promises and [deprecation windows](https://kubernetes.io/docs/reference/using-api/deprecation-policy/), which [SEP-2596](./2596-spec-feature-lifecycle-and-deprecation.md) already cites. OpenTelemetry Collector components carry [development, alpha, beta and stable stability levels](https://github.com/open-telemetry/opentelemetry-collector/blob/main/docs/component-stability.md). The Node.js [Stability Index](https://nodejs.org/api/documentation.html#stability-index) marks APIs as experimental or stable, among other levels.

## Backward Compatibility

This SEP changes process only, and changes no message on the wire.

* It replaces the identifier rule and the creation, iteration and promotion steps of SEP-2133 with the rules above.
* No repository is renamed, so repository URLs, package names and module paths do not change.
* Existing Experimental repositories are unchanged.
* `ext-skills`, `ext-tasks` and `ext-server-card` are classified as Beta. Their identifiers and wire behavior do not change. Their specifications move to `specification/beta/`, which breaks links to the old paths on the default branch.
* `ext-apps` and `ext-auth` are classified as Stable, and their specifications move to `specification/stable/`. From Final, changes to their published specifications wait for a core protocol revision.

## Security Implications

Experimental and Beta extensions iterate without Core Maintainer review, so an insecure design can be implemented before anyone with security expertise reads it. The controls are:

* Extensions stay disabled by default at every stage, so an implementer opts in deliberately.
* Beta entry requires an Extensions Track SEP, including its Security Implications section, and Stable entry requires a second full SEP review.
* An extension enters `specification/beta/` or `specification/stable/` only through a pull request that a Core Maintainer approves, so an extension cannot show a stage that no SEP has granted.
* Stable changes take effect only with a core protocol revision, and are visible in `draft/` beforehand.
* Core Maintainers keep the authority to archive an extension at any stage, for example when a vulnerability is reported.

Allowing breaking changes under one identifier at the Experimental and Beta stages means two implementations built against different revisions can negotiate the extension and then misparse each other's data. Implementations MUST validate extension data (SEP-2133), and the `revision` setting, where present, lets a peer refuse a revision it does not know.

## Reference Implementation

This is a Process SEP and has no protocol implementation. On reaching Final it lands the documentation changes and directory moves listed in [Transition](#transition).