# SEP-3398: Release Cycle Updates
Source: https://modelcontextprotocol.io/seps/3398-release-cycle-updates

| Field | Value |
| - | - |
| **SEP** | 3398 |
| **Title** | Release Cycle Updates |
| **Status** | Accepted |
| **Type** | Process |
| **Created** | 2026-09-17 |
| **Accepted** | 2026-10-14 |
| **Author(s)** | Kurtis Van Gent ([@kurtisvg](https://github.com/kurtisvg)) |
| **Sponsor** | Kurtis Van Gent ([@kurtisvg](https://github.com/kurtisvg)), on behalf of the Core Maintainers |
| **PR** | [#3398](https://github.com/modelcontextprotocol/modelcontextprotocol/pull/3398) |

***

## Abstract

This proposal establishes a predictable release cycle for the Model Context Protocol (MCP). Specification releases occur every six months, generally on the last Tuesday of March and September. Each release has an eight-month cycle: two months of planning, a defined Core Maintainer review window, and stabilization before publication. Successive cycles overlap by two months.

A Working Group (WG) or the Core Maintainer (CM) group sponsors each Specification Enhancement Proposal (SEP). Proposal development continues year-round, and all SEP types use the scheduled Core Maintainer review window. Release-bound proposals must be Final and merged by soft freeze. SDK implementation begins after acceptance. Unfinished proposals move to a later cycle without moving the release date.

A primary and secondary release manager coordinate each cycle, with the secondary becoming primary for the following release. The proposed transition moves the December 2026 release target to late March 2027, followed by the recurring cadence.

## Motivation

Contributors need to know when priorities are set, when proposals can receive a decision, and when implementations must be ready. Core Maintainers have limited review capacity, while Working Groups and SDK maintainers need enough time to develop proposals, test implementations, and resolve ambiguities before a specification is released.

The current [SEP guidelines](https://modelcontextprotocol.io/community/sep-guidelines) define sponsorship, review, acceptance, and finalization, but do not connect those stages to a recurring release calendar. The [SDK tiering policy](https://modelcontextprotocol.io/community/sdk-tiers) expects Tier 1 support before a specification release, with timelines agreed per release. Explicit milestones make that coordination predictable.

The Core Maintainers established this proposed process during the latest Core Maintainer Day at MCPCon Europe. This SEP formalizes that process, under which unfinished proposals move to the next release.

## Specification

### Release Cadence Overview

MCP generally publishes specification releases on the last Tuesday of March and September. Release managers confirm the exact date in each cycle's published calendar. Each cycle begins eight calendar months before its target release date. The first two months are dedicated to planning, and the final two months overlap with planning for the following release.
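The default target dates can be derived mechanically. The following is a minimal sketch of the "last Tuesday" rule; the function names are hypothetical, and the published calendar remains the authority on the exact date.

```python
import calendar
from datetime import date, timedelta

RELEASE_MONTHS = (3, 9)  # March and September


def last_tuesday(year: int, month: int) -> date:
    """Return the last Tuesday of the given month (hypothetical helper)."""
    last_day = date(year, month, calendar.monthrange(year, month)[1])
    # Step back from the last day of the month to the nearest Tuesday.
    days_back = (last_day.weekday() - calendar.TUESDAY) % 7
    return last_day - timedelta(days=days_back)


def default_release_dates(year: int) -> list[date]:
    """Default targets only; release managers confirm the actual dates."""
    return [last_tuesday(year, month) for month in RELEASE_MONTHS]


for target in default_release_dates(2027):
    print(target)  # 2027-03-30, then 2027-09-28
```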

All release milestones are expressed in calendar months before release, including half-month intervals. These offsets set the planning targets; the published release calendar defines the exact dates and deadlines.

| Milestone | Timing before release | Outcome |
| - | - | - |
| Planning begins | 8 months | Propose a roadmap and gather maintainer and WG feedback. |
| CM review opens | 6 months | Publish priorities and begin scheduled SEP reviews. |
| Soft freeze | 2.5 months | Close review and freeze scope to Final, merged SEPs. |
| Next-cycle planning | 2 months | Begin planning the following release. |
| SDK beta | 1.5 months | Publish Tier 1 SDK betas for ecosystem testing. |
| Hard freeze | 1 month | Restrict specification changes to emergencies. |
| Release | 0 months | Publish the specification, release notes, and readiness guidance. |
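As a rough illustration, the offsets in the table can be turned into planning targets. This sketch assumes a half month is 15 days and that a day of month missing from a shorter month is clamped to that month's last day; this SEP specifies neither convention, and the helper names are hypothetical.

```python
import calendar
from datetime import date, timedelta

HALF_MONTH_DAYS = 15  # Assumption: not defined by this SEP.

# Months before release, taken from the milestone table.
MILESTONES = {
    "Planning begins": 8,
    "CM review opens": 6,
    "Soft freeze": 2.5,
    "Next-cycle planning": 2,
    "SDK beta": 1.5,
    "Hard freeze": 1,
    "Release": 0,
}


def months_before(release: date, months: float) -> date:
    """Subtract whole calendar months, then an optional half month."""
    whole, half = divmod(round(months * 2), 2)
    year, month_index = divmod(release.year * 12 + release.month - 1 - whole, 12)
    month = month_index + 1
    # Assumption: clamp to the last valid day, e.g. March 30 -> February 28.
    day = min(release.day, calendar.monthrange(year, month)[1])
    return date(year, month, day) - timedelta(days=HALF_MONTH_DAYS * half)


def planning_targets(release: date) -> dict[str, date]:
    """Map each milestone name to its approximate target date."""
    return {name: months_before(release, m) for name, m in MILESTONES.items()}


targets = planning_targets(date(2028, 3, 28))
print(targets["Planning begins"])  # 2027-07-28
print(targets["Soft freeze"])  # 2028-01-13
```

A different half-month convention shifts the soft freeze and SDK beta targets by a day or so, which is one reason to treat the published calendar as authoritative.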

The two cycles below share one month axis. **Late January through late March is the two-month overlap:** the March release is stabilizing while planning for the September release is underway. The diagram illustrates the recurring cadence; its dates are schematic, and the published release calendar supplies exact deadlines.

```mermaid theme={null}
---
config:
    gantt:
        displayMode: compact
        leftPadding: 140
---
gantt
    title Eight-month cycles, six months between releases
    dateFormat YYYY-MM-DD
    axisFormat %b
    tickInterval 1month
    todayMarker off

    section March release
    Planning      :march_plan, 2027-07-28, 2027-09-28
    CM review     :march_review, 2027-09-28, 2028-01-13
    Stabilization :march_stabilize, 2028-01-13, 2028-03-28

    section September release
    Planning      :september_plan, 2028-01-28, 2028-03-28
    CM review     :september_review, 2028-03-28, 2028-07-12
    Stabilization :september_stabilize, 2028-07-12, 2028-09-26

    section Releases
    March         :milestone, march_release, 2028-03-28, 0d
    September     :milestone, september_release, 2028-09-26, 0d
```

On the current release day, the following cycle's planning ends and its CM review window opens. For a September release, the same overlap runs from late July through late September while the following March cycle begins planning. SDK beta and freeze timings are listed in the milestone table above.

### Release Management

Each release has a primary and secondary release manager. Release managers are Maintainers who self-nominate and are selected by affirmative votes from more than half of all eligible Core Maintainers (CMs). Voter eligibility follows [Voting and Recorded Outcomes](#voting-and-recorded-outcomes).

Core Maintainers give both release managers the access needed for their duties, including repositories, release tooling, the review queue, and communication channels, and invite them to all CM meetings.

A manager serves as secondary for one cycle and primary for the next. CMs select an incoming secondary before planning for the following release begins.

The primary is accountable for the release calendar, review scheduling, scope tracking, freeze coordination, SDK readiness, publication, and communication. The secondary participates in that work, maintains the queue and handoff notes with the primary, and learns the release procedures. Release managers coordinate and escalate decisions; SEP acceptance and exception authority remain with the roles specified in this SEP.

If a manager becomes unavailable, CMs select a replacement through the same nomination and voting process and record the revised assignments.

After the first release under this process, release managers publish a retrospective covering queue wait times, readiness at soft freeze, SDK beta availability, emergency changes, and manager workload during the overlap. Substantive changes to this process follow the SEP workflow.

### Planning — 8 Months Before Release

Planning begins 8 months before release and runs until the CM review window opens at 6 months before release. At the start of planning, release managers publish exact milestone dates and cutoff times for the cycle.

During planning, Core Maintainers propose a roadmap, gather feedback from maintainers and Working Groups (WGs), and publish priorities covering a six-to-twelve-month horizon. Planning identifies dependencies across WGs and SDKs. Roadmap inclusion establishes review priority without guaranteeing acceptance or inclusion in a particular release.

### CM SEP Review — 6 to 2.5 Months Before Release

The CM review window opens six months before release and closes at soft freeze. It applies to Standards Track, Extensions Track, Process, and Informational SEPs. Scheduled pre-reviews and formal reviews take place within this window. Queue submissions can be made throughout the year.

WGs continue drafting, prototyping, gathering community feedback, and conducting internal reviews throughout the cycle. Specification changes for later releases remain in proposal branches or PRs until the current release is published.

Process and Informational SEPs can take effect after acceptance and completion of their implementation requirements. Extensions retain their own publication lifecycle. CM review timing for these proposals follows this SEP, while specification freezes apply to the scope of the specification release being prepared.

#### Sponsorship and Submission

SEPs require sponsorship from a Working Group or the Core Maintainer group before formal review. A named representative acts on the sponsoring group's behalf. Sponsorship supports bringing the proposal to review; formal acceptance requires a separate decision.

* **WG sponsorship:** Develop the proposal in a publicly readable WG-designated repository or fork and obtain approval through the existing [WG decision-making process](https://modelcontextprotocol.io/community/working-interest-groups#making-decisions). The WG lead records the decision and unresolved concerns, then submits the ready SEP to the [SEP review queue](https://voting.modelcontextprotocol.io/p/seps).
* **Core Maintainer group sponsorship:** The Core Maintainers agree to sponsor the proposal and designate a CM to represent the group. That representative records the sponsorship decision, consults relevant WGs, and submits the ready SEP to the same queue. No separate WG approval is required.

Before queue submission for formal review, both paths require a canonical SEP PR in the main MCP repository. Use a placeholder number until that PR supplies the SEP number, following [SEP-1850](https://modelcontextprotocol.io/seps/1850-pr-based-sep-workflow). WG-sponsored PRs link to the WG review and approval; proposals sponsored by the Core Maintainer group may start directly in the main repository. Record the sponsoring group's decision and consultation with affected WGs in the PR.

The SEP's Sponsor field names the Maintainer or Core Maintainer acting on the sponsoring group's behalf and responsible for status, labels, and implementation tracking. A qualified WG lead may fill this role; for Core Maintainer group sponsorship, the designated CM does so.

Both paths follow the same queue, review schedule, and acceptance requirements. When a SEP is selected for discussion, the release manager invites the WG lead or designated CM, as applicable, and all SEP authors to the CM meeting.

#### Review Queue and Scheduling

Release managers maintain the public [SEP review queue](https://voting.modelcontextprotocol.io/p/seps). Each entry records a link to the proposal, the sponsoring group and its representative, the named maintainer sponsor when assigned, the requested review type, the readiness date, roadmap alignment, and the target review cycle. Formal review entries link to the canonical upstream SEP PR. Pre-review entries may link to an initial proposal without an upstream SEP number or completed group approval.
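One way to picture a queue entry is as a record whose prerequisites depend on the review type. The field names, types, and sample values in this sketch are hypothetical and do not describe the actual queue's schema.

```python
from dataclasses import dataclass
from datetime import date
from enum import Enum
from typing import Optional


class ReviewType(Enum):
    FORMAL = "formal"
    PRE_REVIEW = "pre-review"


@dataclass(frozen=True)
class QueueEntry:
    """Hypothetical shape of one review queue entry."""

    proposal_link: str
    sponsoring_group: str
    representative: str
    review_type: ReviewType
    readiness_date: date
    roadmap_aligned: bool
    target_cycle: str
    maintainer_sponsor: Optional[str] = None  # Recorded when assigned.
    links_upstream_pr: bool = False  # Link points at the canonical SEP PR.
    group_approved: bool = False  # Sponsoring group's decision is recorded.


def missing_prerequisites(entry: QueueEntry) -> list[str]:
    """List what still blocks the requested review type."""
    if entry.review_type is ReviewType.PRE_REVIEW:
        return []  # Needs neither an upstream SEP number nor group approval.
    missing = []
    if not entry.links_upstream_pr:
        missing.append("canonical upstream SEP PR")
    if not entry.group_approved:
        missing.append("group sponsorship decision")
    return missing


# Placeholder values for illustration only.
draft = QueueEntry(
    proposal_link="https://example.invalid/proposal",
    sponsoring_group="Example WG",
    representative="wg-lead",
    review_type=ReviewType.FORMAL,
    readiness_date=date(2027, 10, 5),
    roadmap_aligned=True,
    target_cycle="2028-03",
    group_approved=True,
)
print(missing_prerequisites(draft))  # ['canonical upstream SEP PR']
```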

A WG lead or designated CM may request optional pre-review to discuss direction, dependencies, and major concerns before investing in a complete proposal. Pre-review provides guidance and does not grant acceptance or reserve release scope.

For each agenda, release managers prioritize ready formal reviews, then pre-reviews. Within each category, roadmap-aligned proposals come first, and proposals are then ordered by readiness date, oldest first. Release managers record the reason for any scheduling exception in the queue. A proposal returned for substantive revision receives a new readiness date when resubmitted; a ready proposal deferred solely for lack of agenda time retains its readiness date.
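These priority rules amount to a three-part sort key. A minimal sketch, assuming every entry is already ready and ignoring recorded scheduling exceptions; all names and dates are hypothetical.

```python
from dataclasses import dataclass, replace
from datetime import date


@dataclass(frozen=True)
class Entry:
    name: str
    formal: bool  # True for formal review, False for pre-review.
    roadmap_aligned: bool
    ready_on: date


def agenda_order(entries: list[Entry]) -> list[Entry]:
    """Formal first, then roadmap-aligned, then oldest readiness date."""
    # False sorts before True, so negating puts the preferred group first.
    return sorted(
        entries,
        key=lambda e: (not e.formal, not e.roadmap_aligned, e.ready_on),
    )


def requeue(entry: Entry, today: date, substantive_revision: bool) -> Entry:
    """Reset the readiness date only after a substantive revision."""
    return replace(entry, ready_on=today) if substantive_revision else entry


# Placeholder proposals for illustration only.
queue = [
    Entry("A", formal=False, roadmap_aligned=True, ready_on=date(2027, 9, 1)),
    Entry("B", formal=True, roadmap_aligned=False, ready_on=date(2027, 9, 5)),
    Entry("C", formal=True, roadmap_aligned=True, ready_on=date(2027, 10, 20)),
    Entry("D", formal=True, roadmap_aligned=True, ready_on=date(2027, 10, 1)),
]
print([e.name for e in agenda_order(queue)])  # ['D', 'C', 'B', 'A']
```

Entry `A` has waited longest but is a pre-review, so it follows every ready formal review.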

Formal reviews take place at regular Core Maintainer meetings during the review window. For each formal review:

1. **Two weeks before the meeting:** Release managers select ready proposals with Core Maintainers and publish the agenda and proposal links.
2. **During the preceding week:** Reviewers leave asynchronous comments. Authors and sponsors respond and identify questions requiring discussion.
3. **At the meeting:** The author, WG lead, or designated CM presents the proposal, remaining questions, and available implementation feedback.
4. **After the presentation:** The named maintainer sponsor opens the recorded vote described below. The outcome and required follow-up are then published on the SEP PR and in the queue.

Scheduled votes must conclude and pass before the applicable soft or hard freeze. Release-bound SEPs must be Final and merged before soft freeze; subsequent corrections must be merged before hard freeze. All applicable requirements, including conformance tests, must be met before merging. Changes after hard freeze require emergency approval. Queue placement guarantees neither review time nor release inclusion.
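The review steps and the freeze deadline together determine how late a meeting can fall. This sketch assumes the vote opens at the meeting time and runs for seven 24-hour periods in UTC; those details, the helper names, and the sample dates are assumptions.

```python
from datetime import datetime, timedelta, timezone

AGENDA_LEAD = timedelta(weeks=2)
COMMENT_PERIOD = timedelta(weeks=1)
VOTE_PERIOD = timedelta(days=7)


def review_timeline(meeting: datetime) -> dict[str, datetime]:
    """Derive the dates surrounding one formal review meeting."""
    return {
        "agenda published": meeting - AGENDA_LEAD,
        "async comments begin": meeting - COMMENT_PERIOD,
        "vote opens": meeting,  # Assumption: opened right at the meeting.
        "vote closes": meeting + VOTE_PERIOD,
    }


def vote_beats_freeze(meeting: datetime, freeze: datetime) -> bool:
    """True if the full voting period ends strictly before the freeze."""
    return review_timeline(meeting)["vote closes"] < freeze


# Hypothetical cutoff and meeting times.
soft_freeze = datetime(2028, 1, 13, tzinfo=timezone.utc)
in_time = datetime(2028, 1, 5, 17, tzinfo=timezone.utc)
too_late = datetime(2028, 1, 6, 17, tzinfo=timezone.utc)
print(vote_beats_freeze(in_time, soft_freeze))  # True
print(vote_beats_freeze(too_late, soft_freeze))  # False
```

A vote that closes in time is necessary but not sufficient: a release-bound SEP still needs room to reach Final and merge before the same cutoff.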

#### Voting and Recorded Outcomes

After presentation, the named maintainer sponsor opens a recorded seven-calendar-day vote in the maintainer Discord server and links the voting record from the SEP PR. The record identifies the proposal revision being voted on, the closing time, and eligible voters: the current Core Maintainer group, including Lead Maintainers and excluding emeritus members, as recorded when voting opens.

Acceptance requires affirmative votes from more than half of all eligible voters. Abstentions and absences do not count as approval, and a majority of only those attending a meeting is insufficient. A majority voting to reject produces a rejection; otherwise, a proposal that does not reach the acceptance threshold returns for revision or later review. The sponsor records the tally, decision, rationale, and follow-up on the SEP PR and updates its status under the existing guidelines.
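The tally can be sketched as a comparison against the voter roll recorded when voting opens. This example assumes the rejection majority is also measured against all eligible voters, which is one reading of the rule; the names and ballot labels are hypothetical.

```python
from collections import Counter
from enum import Enum


class Outcome(Enum):
    ACCEPTED = "accepted"
    REJECTED = "rejected"
    RETURNED = "returned for revision or later review"


def tally(eligible: frozenset[str], ballots: dict[str, str]) -> Outcome:
    """Decide a vote; `eligible` is the roll recorded when voting opened."""
    # Count only ballots from voters on the recorded roll.
    counts = Counter(v for voter, v in ballots.items() if voter in eligible)
    # "More than half" written in integers: 2 * votes > group size.
    if 2 * counts["approve"] > len(eligible):
        return Outcome.ACCEPTED
    # Assumption: rejection uses the same denominator as acceptance.
    if 2 * counts["reject"] > len(eligible):
        return Outcome.REJECTED
    return Outcome.RETURNED


# Hypothetical group of nine: four approve, one abstains, four are absent.
roll = frozenset(f"cm{i}" for i in range(9))
ballots = {"cm0": "approve", "cm1": "approve", "cm2": "approve",
           "cm3": "approve", "cm4": "abstain"}
print(tally(roll, ballots).value)  # returned for revision or later review
```

Four of five participants approved, but a group of nine needs five approvals, so the proposal returns rather than passing.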

The voting period remains open for all seven days, except for shortened emergency votes under [Hard Freeze](#hard-freeze-%E2%80%94-1-month-before-release). A material change to the proposal during that period returns it for review; it cannot be accepted under votes cast on the earlier revision. A vote that cannot conclude before the review window closes is deferred to the next window, and a partial result does not count as acceptance.

The rules in effect when a vote concludes apply, even if voting began before a freeze. After soft freeze, only corrections within the frozen scope can proceed; after hard freeze, changes must meet the emergency criteria and full CM voting requirements. Approval does not exempt a change from the freeze rules in effect when it is merged.
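In effect, the freeze rules are checked twice: once when the vote concludes and once when the change merges. A minimal sketch, assuming each freeze applies from its cutoff date onward and that changes fall into three simplified, hypothetical kinds:

```python
from datetime import date
from enum import Enum, auto


class Change(Enum):
    FEATURE = auto()  # New feature or substantial redesign.
    CORRECTION = auto()  # Fix or clarification within the frozen scope.
    EMERGENCY = auto()  # Meets emergency criteria, with a full CM vote.


def permitted_kinds(day: date, soft: date, hard: date) -> set[Change]:
    """Kinds of change allowed on `day` (assumption: cutoffs are inclusive)."""
    if day >= hard:
        return {Change.EMERGENCY}
    if day >= soft:
        return {Change.CORRECTION, Change.EMERGENCY}
    return set(Change)


def clears_freezes(kind: Change, vote_ends: date, merged: date,
                   soft: date, hard: date) -> bool:
    """The vote's start date is deliberately not an input."""
    return all(kind in permitted_kinds(d, soft, hard) for d in (vote_ends, merged))


# Hypothetical cutoffs: a feature approved in time but merged after soft freeze.
soft, hard = date(2028, 1, 13), date(2028, 2, 28)
print(clears_freezes(Change.FEATURE, date(2028, 1, 10), date(2028, 1, 14),
                     soft, hard))  # False
```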

Existing [Lead Maintainer authority](https://modelcontextprotocol.io/community/governance#roles) remains in effect. Where a proposal amends governance, the stricter proposal, comment-period, and approval requirements of [SEP-2085](https://modelcontextprotocol.io/seps/2085-governance-succession-and-amendment) apply.

#### Implementation After Acceptance

SDK maintainers should begin implementation as soon as a SEP is accepted. Early implementations and prereleases should feed ambiguities and interoperability findings back to the author, sponsor, relevant WGs, and Core Maintainers while changes can still be made.

SDK implementations are not required for a SEP to reach Final.

### Soft Freeze — 2.5 Months Before Release

At soft freeze, every SEP included in the specification release must be Final and its changes merged. This includes the specification text, applicable schema changes, changelog entry, completed reference implementation, and any conformance tests required by [SEP-2484](https://modelcontextprotocol.io/seps/2484-conformance-tests-required-for-final-seps). Acceptance alone does not meet the cutoff.

Release managers publish the frozen scope and deferred proposals. From soft freeze until hard freeze, changes are limited to bug fixes, polish, and clarifications within that scope. New features and substantial redesign move to a later cycle. Corrective changes follow normal review and applicable testing requirements.

An accepted proposal that misses finalization remains Accepted and is tracked for a later release. A proposal still awaiting a decision retains its existing status and returns to the queue. Deferral alone does not require repeating an acceptance vote, but a material redesign requires renewed review. Rejected proposals follow the existing rejection and resubmission process.
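The soft-freeze cutoff can be sketched as a partition of release-bound proposals into frozen scope and deferrals, with statuses left unchanged. The artifact labels, field names, and sample proposals are hypothetical.

```python
from dataclasses import dataclass

ALWAYS_REQUIRED = frozenset({"spec text", "changelog", "reference implementation"})


@dataclass(frozen=True)
class Proposal:
    name: str
    status: str  # For example "Accepted", "Final", or "Rejected".
    completed: frozenset[str]  # Artifacts finished and merged by the cutoff.
    changes_schema: bool = False
    needs_conformance_tests: bool = False  # Whether SEP-2484 requires tests.


def required_artifacts(p: Proposal) -> frozenset[str]:
    """Schema changes and conformance tests are required only when applicable."""
    extra = set()
    if p.changes_schema:
        extra.add("schema")
    if p.needs_conformance_tests:
        extra.add("conformance tests")
    return ALWAYS_REQUIRED | extra


def freeze_scope(proposals: list[Proposal]) -> tuple[list[Proposal], list[Proposal]]:
    """Return (frozen scope, deferred); deferral never rewrites a status."""
    scope, deferred = [], []
    for p in proposals:
        if p.status == "Rejected":
            continue  # Handled by the rejection and resubmission process.
        ready = p.status == "Final" and required_artifacts(p) <= p.completed
        (scope if ready else deferred).append(p)
    return scope, deferred


scope, deferred = freeze_scope([
    Proposal("X", "Final", ALWAYS_REQUIRED),
    Proposal("Y", "Accepted", ALWAYS_REQUIRED, needs_conformance_tests=True),
    Proposal("Z", "Rejected", frozenset()),
])
print([p.name for p in scope])  # ['X']
print([(p.name, p.status) for p in deferred])  # [('Y', 'Accepted')]
```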

Release inclusion in a later cycle still depends on readiness and that cycle's scope. The release date does not move to accommodate unfinished proposals.

### Next-Cycle Planning — 2 Months Before Release

Planning for the following release begins 2 months before the current release, while the current release remains in stabilization. This is 8 months before the following release. The next cycle follows the planning process above, ending planning and opening its CM review window on the current release day.

During this two-month overlap, the current secondary release manager also serves as primary for the following cycle. They support current-release stabilization while leading next-cycle planning with the incoming secondary. The outgoing primary remains accountable for the current release through publication.
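The rotation and the roles held during an overlap can be sketched as follows, assuming no manager is replaced mid-cycle. The manager names and release labels are placeholders.

```python
from dataclasses import dataclass


@dataclass(frozen=True)
class Assignment:
    release: str
    primary: str
    secondary: str


def rotate(releases: list[str], managers: list[str]) -> list[Assignment]:
    """Each cycle's secondary becomes the next cycle's primary."""
    if len(managers) != len(releases) + 1:
        raise ValueError("need one more manager than releases")
    # Assumption: `managers` is in selection order with no replacements.
    return [Assignment(r, p, s) for r, p, s in zip(releases, managers, managers[1:])]


def overlap_roles(current: Assignment, following: Assignment) -> dict[str, list[str]]:
    """Collect every role each person holds while both cycles are active."""
    roles: dict[str, list[str]] = {}
    for a in (current, following):
        roles.setdefault(a.primary, []).append(f"primary {a.release}")
        roles.setdefault(a.secondary, []).append(f"secondary {a.release}")
    return roles


march, september = rotate(["March", "September"], ["A", "B", "C"])
print(overlap_roles(march, september)["B"])
# ['secondary March', 'primary September']
```

Three people are active during the overlap, and only the current secondary holds two roles.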

### SDK Beta — 1.5 Months Before Release

Tier 1 SDKs publish beta versions supporting the frozen specification scope 1.5 months before release, giving client and server developers half a month to report issues before hard freeze. Beta release notes identify the target specification release, available functionality, known gaps, and where to report feedback. SDK maintainers provide conformance results and outstanding blockers to the release managers.

This milestone covers features required by the SDK tiering policy; it does not make experimental features or extensions mandatory for Tier 1. Other SDKs are encouraged to join the beta milestone and continue to follow their existing tier commitments.

Release managers maintain a public readiness summary with SDK versions, conformance results, gaps, owners, and expected resolution dates. Missed beta or stable milestones are escalated to Core Maintainers and the SDK WG and disclosed in release guidance. An individual SDK delay does not postpone specification publication or automatically change that SDK's tier; tier decisions remain under the existing tiering policy.
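A readiness summary row and the missed-beta check might look like the sketch below. It assumes only Tier 1 SDKs can miss the beta milestone, since other SDKs are encouraged rather than required to join; the schema, SDK names, and dates are hypothetical.

```python
from dataclasses import dataclass
from datetime import date
from typing import Optional


@dataclass(frozen=True)
class SdkReadiness:
    """Hypothetical row in the public readiness summary."""

    sdk: str
    tier: int
    owner: str
    version: Optional[str] = None
    beta_published: Optional[date] = None
    conformance_result: Optional[str] = None
    gaps: tuple[str, ...] = ()
    expected_resolution: Optional[date] = None


def missed_beta(rows: list[SdkReadiness], deadline: date, today: date) -> list[str]:
    """Tier 1 SDKs to escalate; tiers and the release date are not modified."""
    return [
        row.sdk
        for row in rows
        # An unpublished beta counts as missed once `today` passes the deadline.
        if row.tier == 1 and (row.beta_published or today) > deadline
    ]


summary = [
    SdkReadiness("sdk-a", 1, "owner-a", "1.0.0b1", date(2028, 2, 10)),
    SdkReadiness("sdk-b", 1, "owner-b", expected_resolution=date(2028, 2, 20)),
    SdkReadiness("sdk-c", 2, "owner-c"),
]
print(missed_beta(summary, date(2028, 2, 13), date(2028, 2, 14)))  # ['sdk-b']
```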

### Hard Freeze — 1 Month Before Release

Hard freeze begins 1 month before release. Every change to the frozen specification requires approval through a full Core Maintainer vote. Only changes addressing critical security vulnerabilities or release-blocking correctness or interoperability defects are eligible for a vote. Feature additions and discretionary redesign do not qualify.

The primary release manager coordinates each exception through the normal PR workflow:

1. Confirm that the proposed change meets the emergency criteria above. Document the qualifying defect, why it cannot wait, the smallest proposed correction, and its effect on SDKs and release artifacts. Changes that do not meet the criteria must not be submitted for a vote.
2. The primary release manager opens a recorded vote of the full Core Maintainer group on the corrective PR. A separate SEP, SEP sponsor, or meeting presentation is not required.
3. Obtain review from affected implementation maintainers and run relevant regression and conformance checks before merging. Where observable protocol behavior changes, update applicable conformance coverage.
4. Record the vote, decision, validation results, and any changed implementation guidance. Notify affected SDK maintainers and update the readiness summary and release notes.

Emergency votes may take place and conclude outside the CM review window. The primary release manager may shorten the seven-day voting period when needed, notifying all eligible CMs of the deadline and reason. Approval still requires affirmative votes from more than half of all eligible CMs. Voter eligibility and Lead Maintainer authority follow [Voting and Recorded Outcomes](#voting-and-recorded-outcomes).

Approval and validation must be complete before merging. If a defect cannot be corrected safely in time, removing the affected new feature and its dependent changes also requires a qualifying emergency and approval through the same full CM vote. The remaining specification proceeds on schedule.
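The exception path has two gates, one before a vote may open and one before the change may merge. This is a simplified sketch with hypothetical field names; it reduces judgment calls to flags and leaves out Lead Maintainer authority and embargo handling.

```python
from dataclasses import dataclass
from enum import Enum, auto


class Defect(Enum):
    CRITICAL_SECURITY = auto()
    BLOCKING_CORRECTNESS = auto()
    BLOCKING_INTEROPERABILITY = auto()
    OTHER = auto()  # Feature additions, discretionary redesign, and the like.


@dataclass(frozen=True)
class FreezeException:
    """Hypothetical record for one hard-freeze change."""

    defect: Defect
    documented: bool  # Defect, urgency, smallest correction, and impact.
    eligible_cms: int
    approvals: int = 0
    implementers_reviewed: bool = False
    checks_passed: bool = False  # Relevant regression and conformance checks.
    changes_behavior: bool = False  # Observable protocol behavior changes.
    coverage_updated: bool = False


def may_open_vote(req: FreezeException) -> bool:
    """Non-qualifying changes are never submitted for a vote."""
    return req.defect is not Defect.OTHER and req.documented


def may_merge(req: FreezeException) -> bool:
    """Approval and validation must both be complete."""
    # A shortened voting period does not lower the threshold.
    approved = 2 * req.approvals > req.eligible_cms
    coverage_ok = req.coverage_updated or not req.changes_behavior
    validated = req.implementers_reviewed and req.checks_passed and coverage_ok
    return may_open_vote(req) and approved and validated


# Approved by 6 of 9 hypothetical CMs, but checks have not yet passed.
pending = FreezeException(Defect.CRITICAL_SECURITY, True, 9, approvals=6,
                          implementers_reviewed=True)
print(may_open_vote(pending), may_merge(pending))  # True False
```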

Security-sensitive details follow the existing [security reporting and disclosure process](https://modelcontextprotocol.io/community/security). Keep the decision and validation record in the restricted channel during an embargo and publish it when disclosure permits.

### Release — 0 Months Before Release

Tier 1 SDKs publish stable support before specification publication, consistent with their existing feature-support commitments.

On release day, publish the dated specification, release notes, implementation and migration guidance, and SDK readiness summary using the existing release procedures. Protocol versions retain their date-based format. Complete the handoff notes with outstanding issues and follow-up owners. The incoming primary continues leading the next cycle, whose review window now opens.

### Transition and Adoption

This SEP proposes moving the release previously targeted for December 2026 to March 30, 2027, the last Tuesday of March, subject to confirmation in the transition calendar. The last specification release was July 28, 2026. The first cycle uses the planning completed in August 2026.

Within two weeks of adoption, Core Maintainers select the initial primary and secondary through the nomination and voting process above, and those managers publish the transition calendar, review meetings, and exact freeze, beta, and release deadlines. The first primary need not have served as secondary in a preceding cycle. The transition calendar opens the first review window when the process becomes operational and closes it at the March release's calculated soft freeze. Only meetings that allow the full agenda lead time and voting period are scheduled.
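That constraint bounds the first window's meetings on both sides. The sketch below assumes an agenda cannot be published before the window opens and that voting opens on the meeting day; the opening date, freeze date, and fortnightly meeting cadence are all hypothetical.

```python
from datetime import date, timedelta


def schedulable(meetings: list[date], opens: date, freeze: date) -> list[date]:
    """Keep meetings with a two-week agenda lead and a full seven-day vote."""
    earliest = opens + timedelta(weeks=2)  # Assumption: lead starts at opening.
    return [m for m in meetings if m >= earliest and m + timedelta(days=7) < freeze]


# Hypothetical dates; the transition calendar supplies the real ones.
candidates = [date(2026, 11, 4) + timedelta(weeks=2 * i) for i in range(6)]
usable = schedulable(candidates, opens=date(2026, 11, 2), freeze=date(2027, 1, 15))
print(usable[0], usable[-1])  # 2026-11-18 2026-12-30
```

Under these assumptions, the first candidate lacks agenda lead time and the last leaves no room for a full vote.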

Planning for September 2027 begins in late January 2027. Planning for March 2028 begins in late July 2027. Subsequent cycles follow the full recurring calendar.

Existing upstream SEP PRs remain valid and retain their numbers, discussions, and completed decisions. Before their next formal review, proposals obtain sponsorship from a WG or the Core Maintainer group and enter the queue; authors do not need to close and recreate their PRs in a WG repository. Already accepted proposals retain acceptance and must meet release-readiness requirements. This SEP itself is considered under the process in force before its adoption.

## Rationale

### Predictable Dates with Flexible Scope

A six-month release cadence gives implementers a regular planning horizon. Eight-month cycles allow roadmap planning to overlap stabilization, so one release can finish while priorities for the next are prepared. Expressing every release milestone in months makes the timeline easier to compare, while the published calendar provides exact deadlines.

Delaying releases for unfinished proposals would make the next release harder to plan. Deferring scope instead gives unfinished work another opportunity without treating a missed deadline as rejection.

### Review Capacity and Sponsorship

WG review brings domain feedback and prototypes into proposals before they consume CM agenda time. A public queue makes priorities and deferrals visible. Applying the same CM window to every SEP type simplifies scheduling, although it can delay process and extension proposals that are ready outside the window. Continuous WG development and optional pre-review help contributors prepare for the next opportunity.

Sponsorship by the Core Maintainer group provides a direct path for process changes, proposals spanning multiple groups, and topics without an established WG. Consultation with relevant WGs preserves domain feedback, and the same review and acceptance requirements apply to both paths. The named sponsor preserves accountability for status and implementation duties.

### Readiness Before Stabilization

Requiring Final, merged SEPs at soft freeze gives SDK maintainers a concrete specification to implement and test. Allowing merely accepted designs to enter stabilization would leave specification text or conformance work competing with bug fixes. Early SDK implementation reduces that risk without making every SDK implementation a condition of SEP finalization.

### Recorded Votes and Emergency Review

A seven-day vote allows participation across time zones and gives eligible voters who miss the meeting a defined opportunity to vote. Requiring a majority of the eligible group avoids acceptance based on a small meeting turnout, at the cost of needing enough participation before each deadline.

Full Core Maintainer votes keep changes to frozen release scope accountable to the group.

### Rotation and Transition

Serving as secondary prepares a release manager to lead the next cycle. Assigning named responsibility for each overlapping cycle avoids an ambiguous handoff. Moving the upcoming target to late March 2027 creates time to introduce the calendar and readiness milestones while crediting planning already performed.

## Backward Compatibility

This SEP changes contribution and release processes. It introduces no protocol messages, schema changes, version-negotiation changes, or new requirements for deployed clients and servers. Existing date-based specification versions remain valid.

WG-sponsored proposals gain a group approval stage, while proposals sponsored by the Core Maintainer group may proceed directly to upstream submission. Both paths use the scheduled CM review window. Existing proposal history and acceptance decisions are preserved as described in the transition procedure. This SEP updates the sponsorship and scheduling portions of SEP-1850 while retaining canonical upstream PRs, PR-based numbering, sponsor-managed statuses, and existing finalization requirements.

SDK beta and stable milestones make release expectations explicit while preserving tier assignment procedures and the existing exclusion of experimental features and extensions from mandatory tier coverage. Final SEPs remain historical records; process adoption updates the current contributor guidance rather than rewriting those records.

## Security Implications

No new protocol attack surface, authentication behavior, or handling of user data is introduced. A fixed calendar must still allow critical security corrections during freezes. The emergency process requires a full Core Maintainer vote, implementation review, and relevant validation while preserving coordinated disclosure. Public queue entries and release notes must not disclose embargoed vulnerability details prematurely.

## Reference Implementation

For this Process SEP, implementation consists of contributor documentation and operational setup. The work required before Final status is:

1. Update the current SEP guidelines and WG guidance to explain sponsorship, upstream submission, review scheduling, voting, and transition handling.
2. Publish release-cycle documentation and the first calendar, including exact UTC deadlines and review meetings.
3. Set up the public [SEP review queue](https://voting.modelcontextprotocol.io/p/seps), publish the SDK readiness summary, assign their maintainers, and record the initial release-manager appointments.
4. Publish a release checklist covering freeze scope, emergency approvals, SDK milestones, publication, and handoff.

Link the documentation changes, calendar, queue, and assignments here as they become available. Process SEPs are exempt from protocol conformance-test requirements; existing release tooling can continue to perform publication.